---
title: Tool use with Claude
url: https://platform.claude.com/docs/en/agents-and-tools/tool-use/overview
description: Connect Claude to external tools and APIs. See where tools run, when Claude calls them, and which tool fits your task.
---

Tool use (also called function calling) lets Claude call functions that you define or that Anthropic provides. Claude determines when to call a tool based on the user’s request and the tool’s description. It then returns a structured call that your application runs (client tools) or that Anthropic runs (server tools).

Here’s a minimal example using a server tool, the [Web search tool](https://platform.claude.com/docs/en/agents-and-tools/tool-use/web-search-tool), which Anthropic runs for you:

<CodeGroup>
  ```bash cURL
  curl https://api.anthropic.com/v1/messages \
    -H "x-api-key: $ANTHROPIC_API_KEY" \
    -H "anthropic-version: 2026-10-21" \
    -H "content-type: application/json" \
    -d '{
      "model": "claude-opus-5-6",
      "max_tokens": 4096,
      "tools": [{"type": "web_search_20260209", "name": "web_search"}],
      "messages": [{"role": "user", "content": "What is the latest on the Mars rover?"}]
    }'
  ```

  ```bash CLI
  ant messages create \
    --model claude-opus-5-6 \
    --max-tokens 4096 \
    --tool '{type: web_search_20260209, name: web_search}' \
    --message '{role: user, content: "What is the latest on the Mars rover?"}'
  ```

  ```python Python
  import anthropic

  client = anthropic.Anthropic()
  response = client.messages.create(
      model="claude-opus-5-6",
      max_tokens=4096,
      tools=[{"type": "web_search_20260209", "name": "web_search"}],
      messages=[{"role": "user", "content": "What is the latest on the Mars rover?"}],
  )
  print(response.content)
  ```

  ```typescript TypeScript
  import Anthropic from "@anthropic-ai/sdk";

  const client = new Anthropic();
  const response = await client.messages.create({
    model: "claude-opus-5-6",
    max_tokens: 4096,
    tools: [{ type: "web_search_20260209", name: "web_search" }],
    messages: [{ role: "user", content: "What is the latest on the Mars rover?" }]
  });
  console.log(response.content);
  ```

  ```csharp C#
  using Anthropic;
  using Anthropic.Models.Messages;

  AnthropicClient client = new();

  var parameters = new MessageCreateParams
  {
      Model = Model.ClaudeOpus5_6,
      MaxTokens = 4096,
      Tools = [new ToolUnion(new WebSearchTool20260209())],
      Messages = [new UserMessageParam { Content = "What is the latest on the Mars rover?" }]
  };

  var message = await client.Messages.Create(parameters);
  Console.WriteLine(message.Content);
  ```

  ```go Go
  package main

  import (
  	"context"
  	"fmt"
  	"log"

  	"github.com/anthropics/anthropic-sdk-go/v2"
  )

  func main() {
  	client := anthropic.NewClient()

  	response, err := client.Messages.New(context.TODO(), anthropic.MessageNewParams{
  		Model:     anthropic.ModelClaudeOpus5_6,
  		MaxTokens: 4096,
  		Tools: []anthropic.ToolUnionParam{
  			{OfWebSearchTool20260209: &anthropic.WebSearchTool20260209Param{}},
  		},
  		Messages: []anthropic.MessageParam{
  			anthropic.NewUserMessage(anthropic.NewTextBlock("What is the latest on the Mars rover?")),
  		},
  	})
  	if err != nil {
  		log.Fatal(err)
  	}
  	fmt.Println(response.Content)
  }
  ```

  ```java Java
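  import com.anthropic.client.AnthropicClient;
  import com.anthropic.client.okhttp.AnthropicOkHttpClient;
  import com.anthropic.models.messages.Message;
  import com.anthropic.models.messages.MessageCreateParams;
  import com.anthropic.models.messages.Model;
  import com.anthropic.models.messages.WebSearchTool20260209;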

  void main() {
      AnthropicClient client = AnthropicOkHttpClient.fromEnv();

      MessageCreateParams params = MessageCreateParams.builder()
          .model(Model.CLAUDE_OPUS_5_6)
          .maxTokens(4096L)
          .addTool(WebSearchTool20260209.builder().build())
          .addUserMessage("What is the latest on the Mars rover?")
          .build();

      Message response = client.messages().create(params);
      IO.println(response.content());
  }
  ```

  ```php PHP
  use Anthropic\Client;

  $client = new Client();

  $message = $client->messages->create(
      model: 'claude-opus-5-6',
      maxTokens: 4096,
      tools: [
          ['type' => 'web_search_20260209', 'name' => 'web_search'],
      ],
      messages: [
          ['role' => 'user', 'content' => 'What is the latest on the Mars rover?'],
      ],
  );

  echo $message;
  ```

  ```ruby Ruby
  require "anthropic"

  client = Anthropic::Client.new

  message = client.messages.create(
    model: Anthropic::Model::CLAUDE_OPUS_5_6,
    max_tokens: 4096,
    tools: [{ type: "web_search_20260209", name: "web_search" }],
    messages: [{ role: "user", content: "What is the latest on the Mars rover?" }]
  )
  puts message.content
  ```

  ```rust Rust
  #[tokio::main]
  async fn main() -> anthropic::Result<()> {
      let client = Client::from_env()?;

      let question = MessageParam::user("What is the latest on the Mars rover?");
      let params = MessageCreateParams::builder()
          .model(Model::ClaudeOpus5_6)
          .max_tokens(4096)
          .messages([question])
          .add_tool(WebSearchTool20260209::new())
          .build();
      let response = client.messages().create(params).await?;
      println!("{:#?}", response.content);
      Ok(())
  }
  ```
</CodeGroup>

The search runs on Anthropic’s infrastructure, and Claude returns the cited results in the same response. To have Claude call a function that you define, pass a tool with an `input_schema`, then run the call when Claude returns a `tool_use` block. The [client tool example](https://platform.claude.com/docs/en/agents-and-tools/tool-use/overview#how-tool-use-works) shows that round trip end to end. Learn more about [defining tools](https://platform.claude.com/docs/en/agents-and-tools/tool-use/define-tools) and [handling tool calls](https://platform.claude.com/docs/en/agents-and-tools/tool-use/handle-tool-calls).
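
A web search response mixes tool activity with text, so you often want only the answer and its sources. Here’s a minimal sketch that works on the JSON form of `content`. It assumes that search activity arrives in non-text blocks and that cited text blocks carry a `citations` list with a `url` field. The `collect_answer` helper and the sample data are hypothetical.

```python
def collect_answer(content: list[dict]) -> tuple[str, list[str]]:
    """Hypothetical helper: join text blocks and gather unique cited URLs."""
    parts: list[str] = []
    urls: list[str] = []
    for block in content:
        if block["type"] != "text":
            continue  # skip the search call and the raw search results
        parts.append(block["text"])
        # Assumption: cited text carries a "citations" list with "url" entries.
        for citation in block.get("citations") or []:
            url = citation.get("url")
            if url and url not in urls:
                urls.append(url)
    return "".join(parts), urls


# Placeholder data, not a real API response.
sample_content = [
    {"type": "server_tool_use", "id": "srvtoolu_example", "name": "web_search",
     "input": {"query": "Mars rover"}},
    {"type": "web_search_tool_result", "tool_use_id": "srvtoolu_example", "content": []},
    {"type": "text", "text": "Placeholder summary. "},
    {"type": "text", "text": "Placeholder cited claim.",
     "citations": [{"url": "https://example.com/rover"}]},
]

answer, sources = collect_answer(sample_content)
print(answer)
print(sources)
```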

## How tool use works

Tools differ primarily in where the code runs:

* **Client tools** (including user-defined tools and tools with Anthropic-defined schemas, such as `bash` and `text_editor`) run in your application. Claude responds with `stop_reason: "tool_use"` and one or more `tool_use` blocks. Your code runs the operation and sends back a `tool_result`.
* **Server tools** (such as `web_search`, `web_fetch`, `code_execution`, and `tool_search`) run on Anthropic’s infrastructure, and you see the results directly without handling execution. The exception is when Claude calls a server tool in the same group of parallel tool calls as one of your client tools (see [Stop reasons and fallback](https://platform.claude.com/docs/en/build-with-claude/handling-stop-reasons#tool-use)).

Here’s that round trip in full for a client tool. The first request defines a `get_weather` tool, and Claude answers the question by calling it: the response carries a `tool_use` block, your code runs the lookup, and a second request sends the result back in a `tool_result` block so Claude can reply with the answer.

<CodeGroup exclude="shell:cURL, shell:CLI">
  <CodeGroupItem language="cURL">
    This workflow needs more logic than a single shell command. Use the [Anthropic SDK](https://platform.claude.com/docs/en/cli-sdks-libraries/overview) to run it.
  </CodeGroupItem>

  <CodeGroupItem language="CLI">
    This workflow needs more logic than a single shell command. Use the [Anthropic SDK](https://platform.claude.com/docs/en/cli-sdks-libraries/overview) to run it.
  </CodeGroupItem>

  ```python Python
  import json

  import anthropic

  client = anthropic.Anthropic()

  tools = [
      {
          "name": "get_weather",
          "description": "Get the current weather for a given location.",
          "input_schema": {
              "type": "object",
              "properties": {
                  "location": {
                      "type": "string",
                      "description": "City and state, e.g. San Francisco, CA",
                  }
              },
              "required": ["location"],
          },
      }
  ]
  messages = [{"role": "user", "content": "What's the weather in San Francisco?"}]

  # Claude replies with a tool_use block naming the tool and its arguments.
  response = client.messages.create(
      model="claude-opus-5-6",
      max_tokens=1024,
      tools=tools,
      # Ask for at most one tool call in each turn.
      tool_choice={"type": "auto", "disable_parallel_tool_use": True},
      messages=messages,
  )
  tool_use = next(block for block in response.content if block.type == "tool_use")
  print(f"Claude called {tool_use.name} with {json.dumps(tool_use.input)}")

  # Run the tool, then send the result back in a tool_result block.
  weather = "15 degrees Celsius, partly cloudy"  # your weather lookup goes here
  messages += [
      {"role": "assistant", "content": response.content},
      {
          "role": "user",
          "content": [
              {"type": "tool_result", "tool_use_id": tool_use.id, "content": weather}
          ],
      },
  ]
  followup = client.messages.create(
      model="claude-opus-5-6",
      max_tokens=1024,
      tools=tools,
      tool_choice={"type": "auto", "disable_parallel_tool_use": True},
      messages=messages,
  )

  # Claude uses the result to answer the original question.
  final_text = next(block for block in followup.content if block.type == "text")
  print(final_text.text)
  ```

  ```typescript TypeScript
  import Anthropic from "@anthropic-ai/sdk";

  const client = new Anthropic();

  const tools: Anthropic.Tool[] = [
    {
      name: "get_weather",
      description: "Get the current weather for a given location.",
      input_schema: {
        type: "object",
        properties: {
          location: { type: "string", description: "City and state, e.g. San Francisco, CA" }
        },
        required: ["location"]
      }
    }
  ];
  const messages: Anthropic.MessageParam[] = [
    { role: "user", content: "What's the weather in San Francisco?" }
  ];

  // Claude replies with a tool_use block naming the tool and its arguments.
  const response = await client.messages.create({
    model: "claude-opus-5-6",
    max_tokens: 1024,
    tools,
    // Ask for at most one tool call in each turn.
    tool_choice: { type: "auto", disable_parallel_tool_use: true },
    messages
  });
  const toolUse = response.content.find((block) => block.type === "tool_use")!;
  console.log(`Claude called ${toolUse.name} with ${JSON.stringify(toolUse.input)}`);

  // Run the tool, then send the result back in a tool_result block.
  const weather = "15 degrees Celsius, partly cloudy"; // your weather lookup goes here
  messages.push(
    { role: "assistant", content: response.content },
    {
      role: "user",
      content: [{ type: "tool_result", tool_use_id: toolUse.id, content: weather }]
    }
  );
  const followup = await client.messages.create({
    model: "claude-opus-5-6",
    max_tokens: 1024,
    tools,
    tool_choice: { type: "auto", disable_parallel_tool_use: true },
    messages
  });

  // Claude uses the result to answer the original question.
  const finalText = followup.content.find((block) => block.type === "text")!;
  console.log(finalText.text);
  ```

  ```csharp C#
  using System.Text.Json;
  using Anthropic;
  using Anthropic.Models.Messages;

  AnthropicClient client = new();

  List<ToolUnion> tools =
  [
      new ToolUnion(new Tool()
      {
          Name = "get_weather",
          Description = "Get the current weather for a given location.",
          InputSchema = new InputSchema()
          {
              Properties = new Dictionary<string, JsonElement>
              {
                  ["location"] = JsonSerializer.SerializeToElement(new
                  {
                      type = "string",
                      description = "City and state, e.g. San Francisco, CA",
                  }),
              },
              Required = ["location"],
          },
      }),
  ];

  // Ask for at most one tool call in each turn.
  var toolChoice = new ToolChoice(new ToolChoiceAuto { DisableParallelToolUse = true });

  const string userPrompt = "What's the weather in San Francisco?";

  // Claude replies with a tool_use block naming the tool and its arguments.
  var response = await client.Messages.Create(new MessageCreateParams
  {
      Model = Model.ClaudeOpus5_6,
      MaxTokens = 1024,
      Tools = tools,
      ToolChoice = toolChoice,
      Messages = [new UserMessageParam { Content = userPrompt }],
  });
  ToolUseBlock? toolUse = null;
  foreach (var block in response.Content)
  {
      if (block.TryPickToolUse(out var picked))
      {
          toolUse = picked;
          break;
      }
  }
  Console.WriteLine($"Claude called {toolUse!.Name} with {JsonSerializer.Serialize(toolUse.Input)}");

  // Run the tool, then send the result back in a tool_result block.
  var weather = "15 degrees Celsius, partly cloudy";
  List<ContentBlockParam> toolResults =
  [
      new ContentBlockParam(new ToolResultBlockParam()
      {
          ToolUseID = toolUse.ID,
          Content = weather,
      }),
  ];
  var followup = await client.Messages.Create(new MessageCreateParams
  {
      Model = Model.ClaudeOpus5_6,
      MaxTokens = 1024,
      Tools = tools,
      ToolChoice = toolChoice,
      Messages =
      [
          new UserMessageParam { Content = userPrompt },
          new AssistantMessageParam { Content = response.Content.Select(block => new ContentBlockParam(block.Json)).ToList() },
          new UserMessageParam { Content = toolResults },
      ],
  });

  // Claude uses the result to answer the original question.
  foreach (var block in followup.Content)
  {
      if (block.TryPickText(out var text))
      {
          Console.WriteLine(text.Text);
      }
  }
  ```

  ```go Go
  package main

  import (
  	"context"
  	"fmt"
  	"log"

  	"github.com/anthropics/anthropic-sdk-go/v2"
  )

  func main() {
  	client := anthropic.NewClient()
  	ctx := context.Background()

  	tools := []anthropic.ToolUnionParam{
  		{OfTool: &anthropic.ToolParam{
  			Name:        "get_weather",
  			Description: anthropic.String("Get the current weather for a given location."),
  			InputSchema: anthropic.ToolInputSchemaParam{
  				Properties: map[string]any{
  					"location": map[string]any{
  						"type":        "string",
  						"description": "City and state, e.g. San Francisco, CA",
  					},
  				},
  				Required: []string{"location"},
  			},
  		}},
  	}
  	// Ask for at most one tool call in each turn.
  	toolChoice := anthropic.ToolChoiceUnionParam{
  		OfAuto: &anthropic.ToolChoiceAutoParam{DisableParallelToolUse: anthropic.Bool(true)},
  	}
  	messages := []anthropic.MessageParam{
  		anthropic.NewUserMessage(anthropic.NewTextBlock("What's the weather in San Francisco?")),
  	}

  	// Claude replies with a tool_use block naming the tool and its arguments.
  	response, err := client.Messages.New(ctx, anthropic.MessageNewParams{
  		Model:      anthropic.ModelClaudeOpus5_6,
  		MaxTokens:  1024,
  		Tools:      tools,
  		ToolChoice: toolChoice,
  		Messages:   messages,
  	})
  	if err != nil {
  		log.Fatal(err)
  	}
  	var toolUse anthropic.ContentBlockUnion
  	for _, block := range response.Content {
  		if block.Type == "tool_use" {
  			toolUse = block
  			break
  		}
  	}
  	fmt.Printf("Claude called %s with %s\n", toolUse.Name, string(toolUse.Input))

  	// Run the tool, then send the result back in a tool_result block.
  	weather := "15 degrees Celsius, partly cloudy"
  	var assistantContent []anthropic.ContentBlockParamUnion
  	for _, block := range response.Content {
  		assistantContent = append(assistantContent, block.ToParam())
  	}
  	messages = append(messages,
  		anthropic.NewAssistantMessage(assistantContent...),
  		anthropic.NewUserMessage(anthropic.NewToolResultBlock(toolUse.ID, weather, false)),
  	)
  	followup, err := client.Messages.New(ctx, anthropic.MessageNewParams{
  		Model:      anthropic.ModelClaudeOpus5_6,
  		MaxTokens:  1024,
  		Tools:      tools,
  		ToolChoice: toolChoice,
  		Messages:   messages,
  	})
  	if err != nil {
  		log.Fatal(err)
  	}

  	// Claude uses the result to answer the original question.
  	for _, block := range followup.Content {
  		if block.Type == "text" {
  			fmt.Println(block.Text)
  		}
  	}
  }
  ```

  ```java Java
  import com.anthropic.core.JsonValue;
  import com.anthropic.models.messages.ContentBlockParam;
  // ...
  import com.anthropic.models.messages.Tool;
  import com.anthropic.models.messages.Tool.InputSchema;
  import com.anthropic.models.messages.ToolChoiceAuto;
  import com.anthropic.models.messages.ToolResultBlockParam;
  import com.anthropic.models.messages.ToolUseBlock;
  // ...

  void main() {
      AnthropicClient client = AnthropicOkHttpClient.fromEnv();

      Tool weatherTool = Tool.builder()
          .name("get_weather")
          .description("Get the current weather for a given location.")
          .inputSchema(InputSchema.builder()
              .properties(JsonValue.from(Map.of(
                  "location", Map.of(
                      "type", "string",
                      "description", "City and state, e.g. San Francisco, CA"
                  )
              )))
              .required(List.of("location"))
              .build())
          .build();

      // Ask for at most one tool call in each turn.
      ToolChoiceAuto toolChoice = ToolChoiceAuto.builder()
          .disableParallelToolUse(true)
          .build();

      String userPrompt = "What's the weather in San Francisco?";

      // Claude replies with a tool_use block naming the tool and its arguments.
      Message response = client.messages().create(MessageCreateParams.builder()
          .model(Model.CLAUDE_OPUS_5_6)
          .maxTokens(1024L)
          .addTool(weatherTool)
          .toolChoice(toolChoice)
          .addUserMessage(userPrompt)
          .build());
      ToolUseBlock toolUse = response.content().stream()
          .flatMap(block -> block.toolUse().stream())
          .findFirst()
          .orElseThrow();
      IO.println("Claude called " + toolUse.name() + " with " + toolUse._input());

      // Run the tool, then send the result back in a tool_result block.
      String weather = "15 degrees Celsius, partly cloudy";
      Message followup = client.messages().create(MessageCreateParams.builder()
          .model(Model.CLAUDE_OPUS_5_6)
          .maxTokens(1024L)
          .addTool(weatherTool)
          .toolChoice(toolChoice)
          .addUserMessage(userPrompt)
          .addMessage(response)
          .addUserMessageOfContentBlockParams(List.of(ContentBlockParam.ofToolResult(
              ToolResultBlockParam.builder()
                  .toolUseId(toolUse.id())
                  .content(weather)
                  .build())))
          .build());

      // Claude uses the result to answer the original question.
      followup.content().stream()
          .flatMap(block -> block.text().stream())
          .forEach(textBlock -> IO.println(textBlock.text()));
  }
  ```

  ```php PHP
  use Anthropic\Client;
  use Anthropic\Messages\ToolChoiceAuto;

  $client = new Client();

  $tools = [
      [
          'name' => 'get_weather',
          'description' => 'Get the current weather for a given location.',
          'input_schema' => [
              'type' => 'object',
              'properties' => [
                  'location' => [
                      'type' => 'string',
                      'description' => 'City and state, e.g. San Francisco, CA',
                  ],
              ],
              'required' => ['location'],
          ],
      ],
  ];
  $userMessage = ['role' => 'user', 'content' => "What's the weather in San Francisco?"];

  // Ask for at most one tool call in each turn.
  $toolChoice = ToolChoiceAuto::with(disableParallelToolUse: true);

  // Claude replies with a tool_use block naming the tool and its arguments.
  $response = $client->messages->create(
      model: 'claude-opus-5-6',
      maxTokens: 1024,
      tools: $tools,
      toolChoice: $toolChoice,
      messages: [$userMessage],
  );
  $toolUse = null;
  foreach ($response->content as $block) {
      if ($block->type === 'tool_use') {
          $toolUse = $block;
          break;
      }
  }
  printf("Claude called %s with %s\n", $toolUse->name, json_encode($toolUse->input));

  // Run the tool, then send the result back in a tool_result block.
  $weather = '15 degrees Celsius, partly cloudy';
  $followup = $client->messages->create(
      model: 'claude-opus-5-6',
      maxTokens: 1024,
      tools: $tools,
      toolChoice: $toolChoice,
      messages: [
          $userMessage,
          ['role' => 'assistant', 'content' => $response->content],
          [
              'role' => 'user',
              'content' => [
                  [
                      'type' => 'tool_result',
                      'tool_use_id' => $toolUse->id,
                      'content' => $weather,
                  ],
              ],
          ],
      ],
  );

  // Claude uses the result to answer the original question.
  foreach ($followup->content as $block) {
      if ($block->type === 'text') {
          echo $block->text, "\n";
      }
  }
  ```

  ```ruby Ruby
  require "anthropic"
  require "json"

  client = Anthropic::Client.new

  tools = [
    {
      name: "get_weather",
      description: "Get the current weather for a given location.",
      input_schema: {
        type: "object",
        properties: {
          location: {type: "string", description: "City and state, e.g. San Francisco, CA"}
        },
        required: ["location"]
      }
    }
  ]
  messages = [{role: "user", content: "What's the weather in San Francisco?"}]

  # Claude replies with a tool_use block naming the tool and its arguments.
  response = client.messages.create(
    model: Anthropic::Model::CLAUDE_OPUS_5_6,
    max_tokens: 1024,
    tools: tools,
    # Ask for at most one tool call in each turn.
    tool_choice: {type: "auto", disable_parallel_tool_use: true},
    messages: messages
  )
  tool_use = response.content.find { |block| block.type == :tool_use }
  puts "Claude called #{tool_use.name} with #{JSON.generate(tool_use.input)}"

  # Run the tool, then send the result back in a tool_result block.
  weather = "15 degrees Celsius, partly cloudy"
  messages += [
    {role: "assistant", content: response.content},
    {
      role: "user",
      content: [
        {type: "tool_result", tool_use_id: tool_use.id, content: weather}
      ]
    }
  ]
  followup = client.messages.create(
    model: Anthropic::Model::CLAUDE_OPUS_5_6,
    max_tokens: 1024,
    tools: tools,
    tool_choice: {type: "auto", disable_parallel_tool_use: true},
    messages: messages
  )

  # Claude uses the result to answer the original question.
  final_text = followup.content.find { |block| block.type == :text }
  puts final_text.text
  ```

  ```rust Rust
  // cargo add anthropic schemars --features anthropic/schemars
  #[derive(JsonSchema)]
  struct GetWeather {
      /// City and state, e.g. San Francisco, CA
      location: String,
  }

  #[tokio::main]
  async fn main() -> anthropic::Result<()> {
      let client = Client::from_env()?;

      let tool = Tool::for_type::<GetWeather>("get_weather")
          .description("Get the current weather for a given location.");
      let question = MessageParam::user("What's the weather in San Francisco?");
      let params = MessageCreateParams::builder()
          .model(Model::ClaudeOpus5_6)
          .max_tokens(1024)
          .messages([question])
          .add_tool(tool)
          // Ask for at most one tool call in each turn.
          .tool_choice(ToolChoiceAuto::new().disable_parallel_tool_use(true))
          .build();

      // Claude replies with a tool_use block naming the tool and its arguments.
      let response = client.messages().create(&params).await?;
      let mut results = Vec::new();
      for tool_use in response.tool_uses() {
          println!("Claude called {} with {}", tool_use.name, tool_use.input);

          // Run the tool, then send the result back in a tool_result block.
          let weather = "15 degrees Celsius, partly cloudy"; // your weather lookup goes here
          results.push(tool_use.result(weather));
      }
      let params = params
          .add_message(response)
          .add_message(MessageParam::user(results));
      let followup = client.messages().create(params).await?;

      // Claude uses the result to answer the original question.
      println!("{}", followup.text());
      Ok(())
  }
  ```
</CodeGroup>

```text Output wrap
Claude called get_weather with {"location": "San Francisco, CA"}
The current weather in San Francisco is 15 degrees Celsius with partly cloudy skies.
```

[Handle tool calls](https://platform.claude.com/docs/en/agents-and-tools/tool-use/handle-tool-calls) covers each step in detail, including result formatting and error signaling; [Parallel tool use](https://platform.claude.com/docs/en/agents-and-tools/tool-use/parallel-tool-use) covers responses that call several tools at once. To skip writing this round trip yourself, use the [tool runner](https://platform.claude.com/docs/en/agents-and-tools/tool-use/tool-runner): the SDK runs your tools and sends the results back automatically.
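
To illustrate parallel calls and error signaling together, here’s a minimal sketch that answers every `tool_use` block in one user message. It works on the JSON form of `content` and marks failures with `is_error`. The `HANDLERS` table, `run_tool_calls`, and the stubbed `get_weather` are hypothetical.

```python
from collections.abc import Callable


def get_weather(location: str) -> str:
    """Hypothetical stub standing in for a real weather lookup."""
    if not location:
        raise ValueError("location must not be empty")
    return "15 degrees Celsius, partly cloudy"


# Hypothetical registry mapping tool names to local functions.
HANDLERS: dict[str, Callable[..., str]] = {"get_weather": get_weather}


def run_tool_calls(content: list[dict]) -> dict:
    """Return one user message with a tool_result for each tool_use block."""
    results = []
    for block in content:
        if block["type"] != "tool_use":
            continue
        result = {"type": "tool_result", "tool_use_id": block["id"]}
        try:
            result["content"] = HANDLERS[block["name"]](**block["input"])
        except Exception as exc:
            # Report the failure to Claude instead of dropping the result.
            result["content"] = f"{type(exc).__name__}: {exc}"
            result["is_error"] = True
        results.append(result)
    return {"role": "user", "content": results}


# Placeholder response content with two parallel calls; the second one fails.
reply = run_tool_calls([
    {"type": "tool_use", "id": "toolu_a", "name": "get_weather",
     "input": {"location": "San Francisco, CA"}},
    {"type": "tool_use", "id": "toolu_b", "name": "get_weather", "input": {"location": ""}},
])
print(reply)
```

Returning a result for the failed call keeps every `tool_use` ID paired with a `tool_result`, which lets Claude retry or explain the problem.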

For the full conceptual model, including the agentic loop and when to choose each approach, see [How tool use works](https://platform.claude.com/docs/en/agents-and-tools/tool-use/how-tool-use-works).
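
One way to picture the agentic loop is to repeat the round trip until Claude stops asking for tools. This sketch assumes a hypothetical `create_message` callable that wraps your API request and returns the response as JSON, a hypothetical `run_tool` callable, and an arbitrary `max_turns` cap. A scripted stand-in replaces the API so the example runs offline.

```python
from collections.abc import Callable


def run_agent(
    create_message: Callable[[list[dict]], dict],  # hypothetical API wrapper
    run_tool: Callable[[str, dict], str],  # hypothetical tool dispatcher
    messages: list[dict],
    max_turns: int = 10,  # assumed cap to avoid looping forever
) -> str:
    for _ in range(max_turns):
        response = create_message(messages)
        messages.append({"role": "assistant", "content": response["content"]})
        if response["stop_reason"] != "tool_use":
            # Simplification: treat any other stop reason as the final answer.
            return "".join(b["text"] for b in response["content"] if b["type"] == "text")
        results = [
            {"type": "tool_result", "tool_use_id": b["id"],
             "content": run_tool(b["name"], b["input"])}
            for b in response["content"]
            if b["type"] == "tool_use"
        ]
        messages.append({"role": "user", "content": results})
    raise RuntimeError("reached max_turns without a final answer")


# Scripted placeholder responses: one tool call, then a final answer.
script = iter([
    {"stop_reason": "tool_use", "content": [
        {"type": "tool_use", "id": "toolu_a", "name": "get_weather",
         "input": {"location": "San Francisco, CA"}}]},
    {"stop_reason": "end_turn", "content": [{"type": "text", "text": "It is partly cloudy."}]},
])
history = [{"role": "user", "content": "What's the weather in San Francisco?"}]
final = run_agent(lambda msgs: next(script), lambda name, args: "partly cloudy", history)
print(final)
```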

To connect to Model Context Protocol (MCP) servers, see the [MCP connector](https://platform.claude.com/docs/en/agents-and-tools/mcp-connector). To build your own MCP client, see the Model Context Protocol guide to [building an MCP client](https://modelcontextprotocol.io/docs/develop/build-client).

## When Claude uses tools

With the default `tool_choice` of `{"type": "auto"}`, Claude determines on each turn whether to call a tool or respond directly. It calls a tool when the request maps to that tool’s described capability and the answer isn’t already in context. It responds directly for stable knowledge, creative tasks, and conversational turns.

You can steer this boundary through your system prompt. If Claude isn’t calling tools when you expect, a light instruction such as `"Use the tools to investigate before responding."` increases tool use. A stronger form such as `"Always call a tool first before responding."` pushes further. Conversely, `"Use your judgment about whether to call a tool or respond directly."` keeps tool triggering conservative.
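
These instructions go in the top-level `system` parameter. As a minimal sketch, you might keep them in a lookup so you can compare their effect on the same question. The level names and the `build_request` helper are hypothetical.

```python
# Hypothetical level names; the instruction strings come from the paragraph above.
STEERING = {
    "conservative": "Use your judgment about whether to call a tool or respond directly.",
    "light": "Use the tools to investigate before responding.",
    "strong": "Always call a tool first before responding.",
}


def build_request(question: str, tools: list[dict], level: str) -> dict:
    """Hypothetical helper: build request parameters with a steering instruction."""
    return {
        "model": "claude-opus-5-6",
        "max_tokens": 1024,
        "system": STEERING[level],
        "tools": tools,
        "messages": [{"role": "user", "content": question}],
    }


request = build_request(
    "What is the latest on the Mars rover?",
    [{"type": "web_search_20260209", "name": "web_search"}],
    "light",
)
print(request["system"])
```

With the Python SDK, you could then send it with `client.messages.create(**request)`.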

To require a tool call rather than rely on prompting, set [`tool_choice`](https://platform.claude.com/docs/en/agents-and-tools/tool-use/define-tools#forcing-tool-use).

<Tip>
  **Follow your schema with strict tool use**

  Add `strict: true` to your custom tool definitions to make Claude’s tool calls follow your schema. See [Strict tool use](https://platform.claude.com/docs/en/agents-and-tools/tool-use/strict-tool-use).
</Tip>
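
Applied to the `get_weather` definition, a strict version might look like this sketch. The `make_strict` helper is hypothetical, and setting `additionalProperties` to `false` is an assumption to verify against the strict tool use page.

```python
import copy
import json


def make_strict(tool: dict) -> dict:
    """Hypothetical helper: return a strict copy of a custom tool definition."""
    strict_tool = copy.deepcopy(tool)  # leave the original definition unchanged
    strict_tool["strict"] = True
    # Assumption: strict schemas should reject properties they don't list.
    strict_tool["input_schema"].setdefault("additionalProperties", False)
    return strict_tool


weather_tool = {
    "name": "get_weather",
    "description": "Get the current weather for a given location.",
    "input_schema": {
        "type": "object",
        "properties": {"location": {"type": "string"}},
        "required": ["location"],
    },
}
strict_weather_tool = make_strict(weather_tool)
print(json.dumps(strict_weather_tool, indent=2))
```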

Each server tool’s page describes its own trigger boundary in more detail.

<Accordion title="When required parameters are missing">
  If the user’s prompt doesn’t include enough information to fill all the required parameters for a tool, Claude Opus is much more likely than Claude Sonnet to recognize that a parameter is missing and ask for it. Claude Sonnet might ask, especially when prompted to think before outputting a tool request, but it might also infer a reasonable value.

  For example, suppose a `get_weather` tool requires a `location` parameter and also accepts a `unit` parameter. If you ask “What’s the weather?” without specifying a location, Claude (particularly Claude Sonnet) might guess values you didn’t supply:

  ```json JSON
  {
    "type": "tool_use",
    "id": "toolu_01A09q90qw90lq917835lq9",
    "name": "get_weather",
    "input": { "location": "New York, NY", "unit": "fahrenheit" }
  }
  ```

  Neither outcome (asking or inferring a reasonable value) is guaranteed, especially for more ambiguous prompts and for less capable models.
</Accordion>
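
A guessed value still satisfies the schema, so schema validation alone won’t catch it. If guesses matter for your application, one possible safeguard is a simple word-overlap heuristic (not an API feature) that flags required values sharing no words with the user’s prompt. The `likely_guessed` helper is hypothetical.

```python
import re


def words(text: str) -> set[str]:
    """Split text into lowercase alphanumeric words."""
    return set(re.findall(r"[a-z0-9]+", text.lower()))


def likely_guessed(prompt: str, tool_input: dict, required: list[str]) -> list[str]:
    """Hypothetical heuristic: required values that share no words with the prompt."""
    prompt_words = words(prompt)
    return [
        name
        for name in required
        if not words(str(tool_input.get(name, ""))) & prompt_words
    ]


flagged = likely_guessed(
    "What's the weather?",
    {"location": "New York, NY", "unit": "fahrenheit"},
    ["location"],
)
print(flagged)  # ['location']
```

When a parameter is flagged, you might ask the user to confirm it before running the tool. The heuristic also flags legitimate inferences, such as a location taken from an earlier turn, so treat it as a prompt for confirmation rather than proof of a guess.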

## Choose a tool

For `type` strings, versions, and beta headers, see [Tool reference](https://platform.claude.com/docs/en/agents-and-tools/tool-use/tool-reference).

### Your own tools

For tools you define, you write the schema and your application runs each call.

<CardGroup cols={2}>
  <Card title="Define tools" icon="hammer" href="https://platform.claude.com/docs/en/agents-and-tools/tool-use/define-tools">
    Specify tool schemas, write descriptions, and control when Claude calls your tools.
  </Card>

  <Card title="Handle tool calls" icon="arrows-left-right" href="https://platform.claude.com/docs/en/agents-and-tools/tool-use/handle-tool-calls">
    Parse `tool_use` blocks, format `tool_result` responses, and handle errors.
  </Card>
</CardGroup>

### Anthropic-schema client tools

Anthropic publishes the schema and trains Claude on it. Your application still runs each call and returns the `tool_result`.

<CardGroup cols={2}>
  <Card title="Memory tool" icon="brain" href="https://platform.claude.com/docs/en/agents-and-tools/tool-use/memory-tool">
    Store and retrieve information across conversations in files you control.
  </Card>

  <Card title="Bash tool" icon="terminal" href="https://platform.claude.com/docs/en/agents-and-tools/tool-use/bash-tool">
    Run shell commands in a persistent session that maintains state.
  </Card>

  <Card title="Text editor tool" icon="edit" href="https://platform.claude.com/docs/en/agents-and-tools/tool-use/text-editor-tool">
    View and modify text files to debug, fix, and improve code.
  </Card>

  <Card title="Computer use tool" icon="computer" href="https://platform.claude.com/docs/en/agents-and-tools/tool-use/computer-use-tool">
    Take screenshots and control the mouse and keyboard in a desktop environment.
  </Card>

  <Card title="Browser use tool" icon="browser" href="https://platform.claude.com/docs/en/agents-and-tools/tool-use/browser-use-tool">
    Navigate, read, and interact with webpages in your own browser environment.
  </Card>
</CardGroup>

### Server tools

Server tools run on Anthropic’s infrastructure, with no handler code in your application. See [Server tools](https://platform.claude.com/docs/en/agents-and-tools/tool-use/server-tools) for the mechanics they share.

<CardGroup cols={2}>
  <Card title="Web search tool" icon="magnifying-glass" href="https://platform.claude.com/docs/en/agents-and-tools/tool-use/web-search-tool">
    Search the web for information beyond the knowledge cutoff, with cited sources.
  </Card>

  <Card title="Web fetch tool" icon="download" href="https://platform.claude.com/docs/en/agents-and-tools/tool-use/web-fetch-tool">
    Retrieve the full content of specified webpages and PDF documents.
  </Card>

  <Card title="Code execution tool" icon="code" href="https://platform.claude.com/docs/en/agents-and-tools/tool-use/code-execution-tool">
    Run Python and Bash code in a sandboxed container to analyze data and generate files.
  </Card>

  <Card title="Advisor tool" icon="lightbulb" href="https://platform.claude.com/docs/en/agents-and-tools/tool-use/advisor-tool">
    Let a faster executor model consult a higher-intelligence advisor model mid-generation.
  </Card>

  <Card title="Tool search tool" icon="library" href="https://platform.claude.com/docs/en/agents-and-tools/tool-use/tool-search-tool">
    Work with thousands of tools by discovering and loading them on demand.
  </Card>

  <Card title="MCP connector" icon="link" href="https://platform.claude.com/docs/en/agents-and-tools/mcp-connector">
    Connect to remote MCP servers from the Messages API without a separate MCP client.
  </Card>
</CardGroup>
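
To compare the three categories side by side, here’s a sketch of one `tools` array that contains each kind, plus a check for which ones need handler code. The `bash_20250124` type string is an assumption to confirm in the tool reference, and `SERVER_TOOL_NAMES` is a hypothetical, partial list.

```python
tools = [
    # Your own tool: you write the schema and run each call.
    {
        "name": "get_weather",
        "description": "Get the current weather for a given location.",
        "input_schema": {
            "type": "object",
            "properties": {"location": {"type": "string"}},
            "required": ["location"],
        },
    },
    # Anthropic-schema client tool: no input_schema, but you run each call.
    # Assumption: verify this version string in the tool reference.
    {"type": "bash_20250124", "name": "bash"},
    # Server tool: Anthropic runs it.
    {"type": "web_search_20260209", "name": "web_search"},
]

# Hypothetical, partial list of server tool names.
SERVER_TOOL_NAMES = {"web_search", "web_fetch", "code_execution"}

needs_handler = [tool["name"] for tool in tools if tool["name"] not in SERVER_TOOL_NAMES]
print(needs_handler)  # ['get_weather', 'bash']
```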

<Note>
  [Claude Managed Agents](https://platform.claude.com/docs/en/managed-agents/overview) provides a built-in toolset that Claude uses autonomously within a session. For that toolset and the Managed Agents way to add custom tools, see its [Tools](https://platform.claude.com/docs/en/managed-agents/tools) page.
</Note>

## Pricing

Tool use requests are priced based on:

1. The total number of input tokens sent to the model (including those in the `tools` parameter).
2. The number of output tokens generated.
3. For server tools, additional usage-based pricing (for example, web search charges per search performed).

Requests that use client tools are priced the same as any other Claude API request, while server tools can incur additional charges based on usage.

The additional tokens from tool use come from:

* The `tools` parameter in API requests (tool names, descriptions, and schemas)
* `tool_use` content blocks in API requests and responses
* `tool_result` content blocks in API requests

When you use `tools`, the API also automatically includes a special system prompt that enables tool use. The following table lists how many tokens that system prompt requires for each model (excluding the additional tokens listed earlier). The table assumes that you provide at least one tool. If you provide no `tools`, a tool choice of `none` uses 0 additional system prompt tokens.

| Model | Tool use system prompt tokens: auto, none | Tool use system prompt tokens: any, tool |
| :---- | :---- | :---- |
| Claude Opus 5.6 | 285 tokens |  |
| Claude Opus 5.5 | 286 tokens |  |
| Claude Opus 5 | 286 tokens | 406 tokens |
| Claude Opus 4.8 | 290 tokens | 410 tokens |
| Claude Opus 4.7 | 675 tokens | 804 tokens |
| Claude Opus 4.6 | 497 tokens | 589 tokens |
| Claude Opus 4.5 | 496 tokens | 588 tokens |
| Claude Opus 4.1 ([retired, except on Claude Models on Google Cloud (Google managed) and Bedrock](https://platform.claude.com/docs/en/about-claude/model-deprecations)) | 313 tokens | 315 tokens |
| Claude Opus 4 ([retired, except on Claude Models on Google Cloud (Google managed)](https://platform.claude.com/docs/en/about-claude/model-deprecations)) | 313 tokens | 315 tokens |
| Claude Sonnet 5.6 | 285 tokens |  |
| Claude Sonnet 5.5 | 286 tokens |  |
| Claude Sonnet 5 | 354 tokens | 474 tokens |
| Claude Sonnet 4.6 | 497 tokens | 589 tokens |
| Claude Sonnet 4.5 ([retired, except on Amazon Bedrock (bedrock-runtime)](https://platform.claude.com/docs/en/about-claude/model-deprecations)) | 496 tokens | 588 tokens |
| Claude Sonnet 4 ([retired, except on Claude Models on Google Cloud (Google managed)](https://platform.claude.com/docs/en/about-claude/model-deprecations)) | 313 tokens | 315 tokens |
| Claude Haiku 5.5 | 286 tokens | 406 tokens |
| Claude Haiku 4.5 | 496 tokens | 588 tokens |

* **auto, none:** The count when `tool_choice` is `auto` or `none`.
* **any, tool:** The count when `tool_choice` is `any` or `tool`.
* **Retired:** May still be available on other cloud platforms. See [Model deprecations](https://platform.claude.com/docs/en/about-claude/model-deprecations) for more.

These token counts are added to your normal input and output tokens to calculate the total cost of a request.
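
For a rough estimate before you send a request, you might look up the overhead and add it to your own input count. This sketch copies two rows from the table; the `system_prompt_tokens` helper and the 1,000-token input are hypothetical.

```python
# (auto/none, any/tool) counts from the table; None marks an empty cell.
OVERHEAD = {
    "Claude Opus 5.6": (285, None),
    "Claude Opus 5": (286, 406),
}


def system_prompt_tokens(model: str, tool_choice: str, has_tools: bool = True) -> int:
    """Hypothetical helper: tool use system prompt tokens for a request."""
    if not has_tools and tool_choice == "none":
        return 0
    auto_or_none, any_or_tool = OVERHEAD[model]
    count = auto_or_none if tool_choice in ("auto", "none") else any_or_tool
    if count is None:
        raise ValueError(f"no count listed for {model} with {tool_choice}")
    return count


# Assumed 1,000 tokens of messages, tool definitions, and tool results.
estimate = 1000 + system_prompt_tokens("Claude Opus 5", "any")
print(estimate)  # 1406
```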

See the [All models](https://platform.claude.com/docs/en/models/overview#all-models) table for current per-model prices.

As with any other API request, the response to a tool use request reports both input and output token counts in its `usage` metrics.

Some server tools add usage-based charges on top of tokens: see [Web search tool usage and pricing](https://platform.claude.com/docs/en/agents-and-tools/tool-use/web-search-tool#usage-and-pricing) and [Code execution tool usage and pricing](https://platform.claude.com/docs/en/agents-and-tools/tool-use/code-execution-tool#usage-and-pricing) for their rates.
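
The three pricing components can be combined from a response’s `usage` object, roughly as in this sketch. All prices and counts are placeholders, not real rates. It assumes that `input_tokens` already includes the tool use overhead and that searches are reported under `server_tool_use.web_search_requests`, and it ignores prompt caching.

```python
def request_cost(
    usage: dict,
    input_per_mtok: float,
    output_per_mtok: float,
    per_search: float,
) -> float:
    """Hypothetical helper: token cost plus web search charges."""
    token_cost = (
        usage["input_tokens"] * input_per_mtok + usage["output_tokens"] * output_per_mtok
    ) / 1_000_000
    # Assumption: search counts appear under server_tool_use.web_search_requests.
    searches = (usage.get("server_tool_use") or {}).get("web_search_requests", 0)
    return token_cost + searches * per_search


# Placeholder usage and prices; substitute current rates for your model.
usage = {
    "input_tokens": 2000,
    "output_tokens": 500,
    "server_tool_use": {"web_search_requests": 2},
}
cost = request_cost(usage, input_per_mtok=1.0, output_per_mtok=2.0, per_search=0.02)
print(f"${cost:.3f}")  # $0.043
```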

## Next steps

<CardGroup cols={3}>
  <Card href="https://platform.claude.com/docs/en/agents-and-tools/tool-use/how-tool-use-works" title="How tool use works" icon="compass">
    Understand the tool use loop, where tools run, and when to use tools instead of prose.
  </Card>

  <Card href="https://platform.claude.com/docs/en/agents-and-tools/tool-use/build-a-tool-using-agent" title="Tutorial: Build a tool-using agent" icon="graduation-cap">
    A guided walkthrough from a single tool call to a production-ready agentic loop.
  </Card>

  <Card href="https://platform.claude.com/docs/en/agents-and-tools/tool-use/tool-reference" title="Tool reference" icon="book">
    Directory of Anthropic-provided tools and reference for optional tool definition properties.
  </Card>
</CardGroup>