---
title: Advisor tool
url: https://platform.claude.com/docs/en/agents-and-tools/tool-use/advisor-tool
description: Pair a faster executor model with a higher-intelligence advisor model that provides strategic guidance mid-generation.
featureMetadata:
  status: beta
  betaHeader: advisor-tool-2026-03-01
  zdr:
    eligibility: eligible
    note: Restrictions apply to [Covered Models](https://platform.claude.com/docs/en/manage-claude/api-and-data-retention#model-specific-data-retention-requirements). Advisor model output is returned in the API response; nothing is stored server-side after the response.
  supportedModels:
    - claude-fable-5-2
    - claude-mythos-5-2
    - claude-fable-5-1
    - claude-mythos-5-1
    - claude-fable-5
    - claude-mythos-5
    - claude-mythos-preview
    - claude-opus-5-6
    - claude-opus-5-5
    - claude-opus-5
    - claude-sonnet-5-6
    - claude-sonnet-5-5
    - claude-sonnet-5
    - claude-haiku-5-5
    - claude-haiku-4-5-20251001
    - claude-opus-4-8
    - claude-opus-4-7
    - claude-opus-4-6
    - claude-sonnet-4-6
  supportedPlatforms:
    Claude API: beta
    Claude Platform on AWS: beta
    Claude Models on Google Cloud (Anthropic managed): beta
---

**API support**: Usage differs by product.

* **Messages API**: Add an advisor tool (type `advisor_20260301`) to the request’s `tools`.
* **Managed Agents**: Set `advisor` in the agent’s `multiagent` block; there are no `max_uses` or `max_tokens` options.

The advisor tool lets a faster, lower-cost **executor model** consult a higher-intelligence **advisor model** mid-generation for strategic guidance. The advisor reads the conversation and produces a plan or course correction, and the executor continues with the task.

This pattern fits long-horizon agentic workloads (coding agents, computer use, multistep research pipelines) where most turns are mechanical but the quality of the plan is crucial. You get close to the quality of running the advisor model alone, while most tokens are generated at executor-model rates. For measured results, including how the benefit shrinks as the executor’s own capability approaches the advisor’s, see [Optimizing for cost and intelligence](https://platform.claude.com/docs/en/about-claude/models/optimizing-for-cost-and-intelligence).

```mermaid
sequenceDiagram
  accTitle: How the executor model consults the advisor model
  accDescr: Your application sends a request with the advisor tool to the executor model, which begins the task. The executor emits a server_tool_use block, and Anthropic runs the advisor model server-side. The advisor reads the transcript and returns strategic guidance in an advisor_tool_result. The executor continues, informed by the advice, and returns the response to your application.
  participant U as Your application
  participant E as Executor model
  participant A as Advisor model

  U->>E: Request with advisor tool
  note over E: Executor begins the task
  E->>A: server_tool_use (server-side)
  note over A: Reads the transcript,<br/>returns strategic guidance
  A-->>E: advisor_tool_result
  note over E: Executor continues,<br/>informed by the advice
  E-->>U: Response
```

## When to use it

The advisor fits these configurations:

* **You currently use Sonnet on complex tasks:** Add a higher-tier advisor. An Opus advisor keeps total cost similar to or lower than Sonnet alone; a Claude Fable 5.2 advisor maximizes the quality gain.
* **You currently use Haiku and want a step up in intelligence:** Add an Opus or Fable advisor. Expect higher cost than Haiku alone, but lower than switching the executor to a larger model.

Results are task-dependent. Evaluate on your own workload.
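
To estimate the tradeoff for your own workload, you can price the executor and advisor tokens separately. This is a rough sketch: the rates and token counts are made-up placeholders rather than real prices or measurements, it ignores caching, and it assumes the executor uses the same number of tokens in all three configurations.

```python
def cost(input_tokens: int, output_tokens: int, rates: tuple[float, float]) -> float:
    """Cost in dollars, given (input, output) rates per million tokens."""
    return (input_tokens * rates[0] + output_tokens * rates[1]) / 1_000_000


# Assumption: placeholder rates, not real prices. Substitute current pricing.
SMALL_MODEL = (1.0, 4.0)
LARGE_MODEL = (5.0, 20.0)

# Assumption: hypothetical (input, output) token counts.
task = (200_000, 40_000)
advisor_calls = [(30_000, 1_500), (60_000, 1_500)]

small_alone = cost(*task, SMALL_MODEL)
large_alone = cost(*task, LARGE_MODEL)
# Advisor calls are billed at the advisor model's rates, on top of the executor.
with_advisor = small_alone + sum(cost(i, o, LARGE_MODEL) for i, o in advisor_calls)

print(f"{small_alone:.2f} {with_advisor:.2f} {large_alone:.2f}")  # 0.36 0.87 1.80
```

In this model, each advisor call costs more as the transcript grows, so the number and timing of calls drive the gap.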

The advisor is a weaker fit in these cases:

* Single-turn Q\&A, where there is nothing to plan.
* Pass-through model pickers, where your users already choose their own cost and quality tradeoff.
* Workloads where every turn requires the advisor model’s full capability.

## Quick start

<Note>
  The advisor tool is in beta. Include the beta header `advisor-tool-2026-03-01` in your requests.
</Note>

The following request pairs a Claude Sonnet executor with a Claude Opus advisor:

<CodeGroup>
  ```bash cURL
  curl https://api.anthropic.com/v1/messages \
    -H "x-api-key: $ANTHROPIC_API_KEY" \
    -H "anthropic-version: 2026-10-21" \
    -H "anthropic-beta: advisor-tool-2026-03-01" \
    -H "content-type: application/json" \
    -d '{
      "model": "claude-sonnet-5",
      "max_tokens": 16000,
      "tools": [
        {
          "type": "advisor_20260301",
          "name": "advisor",
          "model": "claude-opus-5-6"
        }
      ],
      "messages": [{
        "role": "user",
        "content": "Build a concurrent worker pool in Go with graceful shutdown. Keep it brief."
      }]
    }'
  ```

  ```bash CLI
  ant beta:messages create --beta advisor-tool-2026-03-01 <<'YAML'
  model: claude-sonnet-5
  max_tokens: 16000
  tools:
    - type: advisor_20260301
      name: advisor
      model: claude-opus-5-6
  messages:
    - role: user
      content: Build a concurrent worker pool in Go with graceful shutdown. Keep it brief.
  YAML
  ```

  ```python Python
  import anthropic

  client = anthropic.Anthropic()

  response = client.beta.messages.create(
      model="claude-sonnet-5",
      max_tokens=16000,
      betas=["advisor-tool-2026-03-01"],
      tools=[
          {
              "type": "advisor_20260301",
              "name": "advisor",
              "model": "claude-opus-5-6",
          }
      ],
      messages=[
          {
              "role": "user",
              "content": "Build a concurrent worker pool in Go with graceful shutdown. Keep it brief.",
          }
      ],
  )

  print(response)
  ```

  ```typescript TypeScript
  import Anthropic from "@anthropic-ai/sdk";

  const client = new Anthropic();

  const response = await client.beta.messages.create({
    model: "claude-sonnet-5",
    max_tokens: 16000,
    betas: ["advisor-tool-2026-03-01"],
    tools: [
      {
        type: "advisor_20260301",
        name: "advisor",
        model: "claude-opus-5-6"
      }
    ],
    messages: [
      {
        role: "user",
        content: "Build a concurrent worker pool in Go with graceful shutdown. Keep it brief."
      }
    ]
  });

  console.log(response);
  ```

  ```csharp C#
  using Anthropic;
  using Anthropic.Models.Beta.Messages;
  using Messages = Anthropic.Models.Messages;

  var client = new AnthropicClient();

  var parameters = new MessageCreateParams
  {
      Model = Messages::Model.ClaudeSonnet5,
      MaxTokens = 16000,
      Tools = new BetaToolUnion[]
      {
          new BetaAdvisorTool20260301
          {
              Model = Messages::Model.ClaudeOpus5_6
          }
      },
      Messages =
      [
          new BetaUserMessageParam
          {
              Content = "Build a concurrent worker pool in Go with graceful shutdown. Keep it brief."
          }
      ],
      Betas = ["advisor-tool-2026-03-01"]
  };

  var response = await client.Beta.Messages.Create(parameters);
  Console.WriteLine(response);
  ```

  ```go Go
  package main

  import (
  	"context"
  	"fmt"
  	"log"

  	"github.com/anthropics/anthropic-sdk-go/v2"
  )

  func main() {
  	client := anthropic.NewClient()

  	response, err := client.Beta.Messages.New(context.TODO(), anthropic.BetaMessageNewParams{
  		Model:     anthropic.ModelClaudeSonnet5,
  		MaxTokens: 16000,
  		Tools: []anthropic.BetaToolUnionParam{
  			{OfAdvisorTool20260301: &anthropic.BetaAdvisorTool20260301Param{
  				Model: anthropic.ModelClaudeOpus5_6,
  			}},
  		},
  		Messages: []anthropic.BetaMessageParam{
  			anthropic.NewBetaUserMessage(anthropic.NewBetaTextBlock("Build a concurrent worker pool in Go with graceful shutdown. Keep it brief.")),
  		},
  		Betas: []anthropic.AnthropicBeta{
  			anthropic.AnthropicBetaAdvisorTool2026_03_01,
  		},
  	})
  	if err != nil {
  		log.Fatal(err)
  	}
  	fmt.Println(response)
  }
  ```

  ```java Java
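  import com.anthropic.client.AnthropicClient;
  import com.anthropic.client.okhttp.AnthropicOkHttpClient;
  import com.anthropic.models.beta.messages.BetaAdvisorTool20260301;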
  import com.anthropic.models.beta.messages.BetaMessage;
  import com.anthropic.models.beta.messages.MessageCreateParams;
  import com.anthropic.models.messages.Model;

  void main() {
      AnthropicClient client = AnthropicOkHttpClient.fromEnv();

      MessageCreateParams params = MessageCreateParams.builder()
          .model(Model.CLAUDE_SONNET_5)
          .maxTokens(16000L)
          .addTool(BetaAdvisorTool20260301.builder()
              .model(Model.CLAUDE_OPUS_5_6)
              .build())
          .addUserMessage("Build a concurrent worker pool in Go with graceful shutdown. Keep it brief.")
          .addBeta("advisor-tool-2026-03-01")
          .build();

      BetaMessage response = client.beta().messages().create(params);
      IO.println(response);
  }
  ```

  ```php PHP
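  <?php

  require_once __DIR__ . '/vendor/autoload.php';

  use Anthropic\Client;
  use Anthropic\Messages\Model;

  $client = new Client();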

  $response = $client->beta->messages->create(
      maxTokens: 16000,
      messages: [
          [
              'role' => 'user',
              'content' => 'Build a concurrent worker pool in Go with graceful shutdown. Keep it brief.',
          ],
      ],
      model: Model::CLAUDE_SONNET_5,
      tools: [
          [
              'type' => 'advisor_20260301',
              'name' => 'advisor',
              'model' => Model::CLAUDE_OPUS_5_6,
          ],
      ],
      betas: ['advisor-tool-2026-03-01'],
  );

  echo $response;
  ```

  ```ruby Ruby
  require "anthropic"

  client = Anthropic::Client.new

  response = client.beta.messages.create(
    model: Anthropic::Model::CLAUDE_SONNET_5,
    max_tokens: 16000,
    tools: [
      {
        type: "advisor_20260301",
        name: "advisor",
        model: Anthropic::Model::CLAUDE_OPUS_5_6
      }
    ],
    messages: [
      {
        role: "user",
        content: "Build a concurrent worker pool in Go with graceful shutdown. Keep it brief."
      }
    ],
    betas: ["advisor-tool-2026-03-01"]
  )

  puts response
  ```

  ```rust Rust
  use anthropic::{
      Client,
      types::{
          beta::{
              AnthropicBeta,
              messages::{BetaAdvisorTool20260301, BetaMessageParam, MessageCreateParams},
          },
          messages::Model,
      },
  };

  #[tokio::main]
  async fn main() -> anthropic::Result<()> {
      let client = Client::from_env()?;

      let question = BetaMessageParam::user(
          "Build a concurrent worker pool in Go with graceful shutdown. Keep it brief.",
      );
      let params = MessageCreateParams::builder()
          .model(Model::ClaudeSonnet5)
          .max_tokens(16000)
          .messages([question])
          .add_beta(AnthropicBeta::AdvisorTool2026_03_01)
          .add_tool(BetaAdvisorTool20260301::new(Model::ClaudeOpus5_6))
          .build();
      let response = client.beta().messages().create(params).await?;
      println!("{response:#?}");
      Ok(())
  }
  ```
</CodeGroup>

The advice arrives in an `advisor_tool_result` block in the response’s `content` field (`Content` in C# and Go). The `claude-opus-5-6` advisor returns [encrypted advice](https://platform.claude.com/docs/en/agents-and-tools/tool-use/advisor-tool#result-variants), which the executor can read but your application can’t. To read the advice yourself, use `claude-opus-4-8` as the advisor. For every valid pair of models, see [Model compatibility](https://platform.claude.com/docs/en/agents-and-tools/tool-use/advisor-tool#model-compatibility).

## How it works

When you add the advisor tool to your `tools` array, the executor model determines when to call it, like any other tool. When the executor calls the advisor:

1. The executor emits a [`server_tool_use`](https://platform.claude.com/docs/en/agents-and-tools/tool-use/server-tools) block with `name: "advisor"` and an empty `input`. The executor chooses only when to ask; the server supplies the context.
2. Anthropic runs the advisor model server-side in a separate inference pass and gives it the executor’s transcript as quoted context.
3. The advisor’s response returns to the executor as an `advisor_tool_result` block.
4. The executor continues generating, informed by the advice.

All of this occurs inside a single `/v1/messages` request, with no extra round trips on your side. The exception is a turn that pauses mid-call, which you resume with a follow-up request (see [Resuming a paused turn](https://platform.claude.com/docs/en/agents-and-tools/tool-use/advisor-tool#resuming-a-paused-turn)).

The transcript that the advisor reads includes your system prompt, the tool definitions, earlier turns and tool results, and the executor’s text so far in this turn. Don’t rely on the advisor seeing the executor’s thinking blocks. A plan that appears only in thinking might not reach it.
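
One way to get a plan in front of the advisor is to ask the executor to write it as visible text before calling. This sketch builds request parameters that do that; the system prompt wording is a hypothetical example, not a recommended prompt, so test it on your own workload.

```python
# Assumption: illustrative wording. The goal is to move the plan out of
# thinking blocks and into text, which the advisor's transcript includes.
SYSTEM_PROMPT = (
    "Before you call the advisor, write your current plan and open questions "
    "as plain text in your reply."
)

params = {
    "model": "claude-sonnet-5",
    "max_tokens": 16000,
    "betas": ["advisor-tool-2026-03-01"],
    "system": SYSTEM_PROMPT,
    "tools": [
        {"type": "advisor_20260301", "name": "advisor", "model": "claude-opus-5-6"}
    ],
    "messages": [
        {
            "role": "user",
            "content": "Build a concurrent worker pool in Go with graceful shutdown.",
        }
    ],
}
```

You can then pass these parameters as `client.beta.messages.create(**params)`.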

The advisor runs under its own Anthropic-supplied system prompt, without tools or context management. The executor receives only the advice text, not the advisor’s thinking.

## Tool parameters

| Parameter | Type | Default | Description |
| ----- | ----- | ----- | ----- |
| `type` | string | *required* | Must be `"advisor_20260301"`. |
| `name` | string | *required* | Must be `"advisor"`. |
| `model` | string | *required* | The advisor model ID, such as `claude-opus-5-6`. Must form a [valid pair](https://platform.claude.com/docs/en/agents-and-tools/tool-use/advisor-tool#model-compatibility) with the executor. Advisor calls are billed at this model’s rates. |
| `max_uses` | integer | unlimited | Maximum number of advisor calls allowed in a single turn. Once the executor reaches this cap, further advisor calls return an `advisor_tool_result_error` with `error_code: "max_uses_exceeded"` and the executor continues without further advice. See [Cost control](https://platform.claude.com/docs/en/agents-and-tools/tool-use/advisor-tool#cost-control) for conversation-level limits. |
| `max_tokens` | integer | advisor model’s output cap | Caps the advisor’s total output (thinking plus text) per call. Minimum 1024. See [Capping advisor output](https://platform.claude.com/docs/en/agents-and-tools/tool-use/advisor-tool#capping-advisor-output). |
| `caching` | object \| null | `null` (off) | Enables [prompt caching](https://platform.claude.com/docs/en/build-with-claude/prompt-caching) for the advisor’s own transcript across calls within a conversation. See [Advisor prompt caching](https://platform.claude.com/docs/en/agents-and-tools/tool-use/advisor-tool#advisor-prompt-caching). |

The `max_uses` cap applies to a whole turn, and a turn can span several requests. A request continues the turn when it [resumes after `pause_turn`](https://platform.claude.com/docs/en/agents-and-tools/tool-use/advisor-tool#resuming-a-paused-turn) or when its last message contains only `tool_result` blocks. Advisor calls from earlier requests in that turn count against the cap.

Resumption tokens are an exception. If you resume a turn with a resumption token, `max_uses` applies to each request rather than to the whole turn, so the turn can make more than `max_uses` calls. For Resumable Messages, which are in beta, see [Controlling spend](https://platform.claude.com/docs/en/build-with-claude/resumption-pricing#controlling-spend) in Resumable Messages pricing.

The `caching` object has the shape `{"type": "ephemeral", "ttl": "5m" | "1h"}`. Unlike `cache_control` on content blocks, it is an on/off switch rather than a breakpoint marker. The server determines where cache boundaries go.

The advisor tool also accepts the generic properties available on any tool definition: `cache_control`, `allowed_callers`, `defer_loading`, and `strict` (covered in [Structured outputs](https://platform.claude.com/docs/en/build-with-claude/structured-outputs)). See [Tool definition properties](https://platform.claude.com/docs/en/agents-and-tools/tool-use/tool-reference#tool-definition-properties) in the Tool reference for their semantics.

## Response structure

### Successful advisor call

An advisor call adds two blocks to the assistant’s content: `server_tool_use`, then `advisor_tool_result`. This example shows the plaintext [result variant](https://platform.claude.com/docs/en/agents-and-tools/tool-use/advisor-tool#result-variants), from a Claude Opus 4.8 advisor:

```json
{
  "role": "assistant",
  "content": [
    {
      "type": "text",
      "text": "Let me consult the advisor on this."
    },
    {
      "type": "server_tool_use",
      "id": "srvtoolu_abc123",
      "name": "advisor",
      "input": {}
    },
    {
      "type": "advisor_tool_result",
      "tool_use_id": "srvtoolu_abc123",
      "content": {
        "type": "advisor_result",
        "text": "Use a channel-based coordination pattern. The tricky part is draining in-flight work during shutdown: close the input channel first, then wait on a WaitGroup..."
      }
    },
    {
      "type": "text",
      "text": "Here's the implementation. I'm using a channel-based coordination pattern to avoid writer starvation..."
    }
  ]
}
```

The `server_tool_use.input` field is always empty, so the executor can’t pass the advisor anything through it. The server builds the advisor’s view from the transcript.

### Result variants

A successful call returns either plaintext or encrypted advice, depending on the advisor model. The `content.type` field of the `advisor_tool_result` block names the variant:

| Variant | Advice | Advisor models |
| ----- | ----- | ----- |
| `advisor_result` | Plaintext, in `text` | Claude Opus 4.8, Claude Opus 4.7, Claude Opus 4.6, Claude Sonnet 5, and Claude Sonnet 4.6 |
| `advisor_redacted_result` | Encrypted, in `encrypted_content` | All other advisor models |

To read the advice yourself, choose a plaintext advisor that [your executor accepts](https://platform.claude.com/docs/en/agents-and-tools/tool-use/advisor-tool#model-compatibility). Some executors accept only advisors that return encrypted advice.

With `claude-opus-4-8` as the advisor, the advice is plaintext:

```json
{
  "type": "advisor_tool_result",
  "tool_use_id": "srvtoolu_abc123",
  "content": {
    "type": "advisor_result",
    "text": "Use a channel-based coordination pattern. The tricky part is draining in-flight work during shutdown: close the input channel first, then wait on a WaitGroup..."
  }
}
```

With `claude-opus-5-6` as the advisor, the advice is encrypted:

```json
{
  "type": "advisor_tool_result",
  "tool_use_id": "srvtoolu_abc123",
  "content": {
    "type": "advisor_redacted_result",
    "encrypted_content": "EqQBCkYIBRgCIiQ5ZjE0N2M2OC0yYWIxLTRkZTktYjA3ZC1hZTUyMzkxYjhkMmU..."
  }
}
```

Send either variant back unchanged in later requests. The server decrypts encrypted advice for the executor.

Both result variants carry a `stop_reason` field when you set [`max_tokens`](https://platform.claude.com/docs/en/agents-and-tools/tool-use/advisor-tool#capping-advisor-output) on the tool definition, and omit it when you do not. The field holds the advisor call’s stop reason: typically `"end_turn"`, or `"max_tokens"` when the advisor hits the cap. The values match the top-level Messages API [`stop_reason`](https://platform.claude.com/docs/en/build-with-claude/handling-stop-reasons).
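
This field lets you detect cut-off advice even when you can’t read the advice itself. A minimal sketch, assuming blocks parsed as plain dictionaries; the helper name and the sample values are hypothetical.

```python
def truncated_advice_ids(content: list[dict]) -> list[str]:
    """Hypothetical helper: IDs of advisor calls that hit the max_tokens cap."""
    return [
        block["tool_use_id"]
        for block in content
        if block["type"] == "advisor_tool_result"
        # .get() because stop_reason is absent when the tool sets no max_tokens.
        and block["content"].get("stop_reason") == "max_tokens"
    ]


# Assumption: sample block with a placeholder ciphertext.
content = [
    {
        "type": "advisor_tool_result",
        "tool_use_id": "srvtoolu_abc123",
        "content": {
            "type": "advisor_redacted_result",
            "encrypted_content": "placeholder",
            "stop_reason": "max_tokens",
        },
    }
]

print(truncated_advice_ids(content))  # ['srvtoolu_abc123']
```

If many calls show up as truncated, the cap might be too low for your workload.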

If you switch advisor models mid-conversation, handle both variants. A switch is an edit to `tools`, so if the conversation has thinking blocks, read [Multi-turn conversations](https://platform.claude.com/docs/en/agents-and-tools/tool-use/advisor-tool#multi-turn-conversations) first.

### Error results

If the advisor call fails, the result carries an error:

```json
{
  "type": "advisor_tool_result",
  "tool_use_id": "srvtoolu_abc123",
  "content": {
    "type": "advisor_tool_result_error",
    "error_code": "overloaded"
  }
}
```

The executor receives the error and continues without further advice. The request itself does not fail.

| `error_code` | Meaning |
| ----- | ----- |
| `max_uses_exceeded` | The turn reached the [`max_uses`](https://platform.claude.com/docs/en/agents-and-tools/tool-use/advisor-tool#tool-parameters) cap set on the tool definition. Further advisor calls in the same turn return this error. |
| `too_many_requests` | The advisor sub-inference was rate-limited. |
| `overloaded` | The advisor sub-inference hit capacity limits. |
| `prompt_too_long` | The transcript exceeded the advisor model’s context window. |
| `execution_time_exceeded` | The advisor sub-inference timed out. |
| `model_not_found` | The configured advisor model is not available. |
| `unavailable` | Any other advisor failure. |

Advisor rate limits draw from the same per-model bucket as direct calls to the advisor model. A rate limit on the advisor appears as `too_many_requests` inside the tool result. A rate limit on the executor fails the whole request with HTTP 429.
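
Because advisor failures arrive inside a successful response, code that only checks the HTTP status never sees them. The following sketch scans the content for error results. The helper name and the split into transient and other errors are assumptions, not an API-defined classification.

```python
# Assumption: treating these codes as transient is a judgment call.
TRANSIENT_CODES = {"too_many_requests", "overloaded", "execution_time_exceeded"}


def advisor_errors(content: list[dict]) -> list[tuple[str, bool]]:
    """Hypothetical helper: list (error_code, is_transient) for failed calls."""
    errors = []
    for block in content:
        if block["type"] != "advisor_tool_result":
            continue
        result = block["content"]
        if result["type"] == "advisor_tool_result_error":
            code = result["error_code"]
            errors.append((code, code in TRANSIENT_CODES))
    return errors


content = [
    {
        "type": "advisor_tool_result",
        "tool_use_id": "srvtoolu_abc123",
        "content": {"type": "advisor_tool_result_error", "error_code": "overloaded"},
    }
]

print(advisor_errors(content))  # [('overloaded', True)]
```

Executor rate limits don’t appear here; handle HTTP 429 around the request itself.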

## Multi-turn conversations

Pass the full assistant content, including `advisor_tool_result` blocks, back to the API verbatim in later requests. With `claude-opus-5-6` as the advisor, as in the following example, the result block’s `content` is the encrypted `advisor_redacted_result` variant. In the next request, the server decrypts it and renders the advice into the executor’s prompt (see [Result variants](https://platform.claude.com/docs/en/agents-and-tools/tool-use/advisor-tool#result-variants)). Your code follows the same steps for any advisor model.

<CodeGroup exclude="shell:cURL, shell:CLI">
  <CodeGroupItem language="cURL">
    This workflow needs more logic than a single shell command. Use the Anthropic SDK to run it.
  </CodeGroupItem>

  <CodeGroupItem language="CLI">
    This workflow needs more logic than a single shell command. Use the Anthropic SDK to run it.
  </CodeGroupItem>

  ```python Python
  import anthropic

  client = anthropic.Anthropic()

  tools = [
      {
          "type": "advisor_20260301",
          "name": "advisor",
          "model": "claude-opus-5-6",
      }
  ]

  messages = [
      {
          "role": "user",
          "content": "Build a concurrent worker pool in Go with graceful shutdown. Keep it brief.",
      }
  ]

  response = client.beta.messages.create(
      model="claude-sonnet-5",
      max_tokens=16000,
      betas=["advisor-tool-2026-03-01"],
      tools=tools,
      messages=messages,
  )

  # Append the full response content, including any advisor_tool_result blocks
  messages.append({"role": "assistant", "content": response.content})

  # Continue the conversation
  messages.append({"role": "user", "content": "Now add a max-in-flight limit of 10."})

  response = client.beta.messages.create(
      model="claude-sonnet-5",
      max_tokens=16000,
      betas=["advisor-tool-2026-03-01"],
      tools=tools,
      messages=messages,
  )
  ```

  ```typescript TypeScript
  import Anthropic from "@anthropic-ai/sdk";

  const client = new Anthropic();

  const tools: Anthropic.Beta.Messages.BetaToolUnion[] = [
    {
      type: "advisor_20260301",
      name: "advisor",
      model: "claude-opus-5-6"
    }
  ];

  const messages: Anthropic.Beta.Messages.BetaMessageParam[] = [
    {
      role: "user",
      content: "Build a concurrent worker pool in Go with graceful shutdown. Keep it brief."
    }
  ];

  const response = await client.beta.messages.create({
    model: "claude-sonnet-5",
    max_tokens: 16000,
    betas: ["advisor-tool-2026-03-01"],
    tools,
    messages
  });

  // Append the full response content, including any advisor_tool_result blocks
  messages.push({ role: "assistant", content: response.content });

  // Continue the conversation
  messages.push({ role: "user", content: "Now add a max-in-flight limit of 10." });

  const followUp = await client.beta.messages.create({
    model: "claude-sonnet-5",
    max_tokens: 16000,
    betas: ["advisor-tool-2026-03-01"],
    tools,
    messages
  });
  ```

  ```csharp C#
  using Anthropic;
  using Anthropic.Models.Beta.Messages;
  using Messages = Anthropic.Models.Messages;

  var client = new AnthropicClient();

  var tools = new BetaToolUnion[]
  {
      new BetaAdvisorTool20260301 { Model = Messages::Model.ClaudeOpus5_6 }
  };

  var messages = new List<BetaMessageParam>
  {
      new BetaUserMessageParam { Content = "Build a concurrent worker pool in Go with graceful shutdown. Keep it brief." }
  };

  var response = await client.Beta.Messages.Create(new MessageCreateParams
  {
      Model = Messages::Model.ClaudeSonnet5,
      MaxTokens = 16000,
      Tools = tools,
      Messages = messages,
      Betas = ["advisor-tool-2026-03-01"]
  });

  // Append the full response content, including any advisor_tool_result blocks
  messages.Add(new BetaAssistantMessageParam
  {
      Content = response.Content.Select(block => new BetaContentBlockParam(block.Json)).ToList()
  });

  // Continue the conversation
  messages.Add(new BetaUserMessageParam { Content = "Now add a max-in-flight limit of 10." });

  var followUp = await client.Beta.Messages.Create(new MessageCreateParams
  {
      Model = Messages::Model.ClaudeSonnet5,
      MaxTokens = 16000,
      Tools = tools,
      Messages = messages,
      Betas = ["advisor-tool-2026-03-01"]
  });
  ```

  ```go Go
  package main

  import (
  	"context"
  	"log"

  	"github.com/anthropics/anthropic-sdk-go/v2"
  )

  func main() {
  	client := anthropic.NewClient()

  	tools := []anthropic.BetaToolUnionParam{
  		{OfAdvisorTool20260301: &anthropic.BetaAdvisorTool20260301Param{
  			Model: anthropic.ModelClaudeOpus5_6,
  		}},
  	}

  	messages := []anthropic.BetaMessageParam{
  		anthropic.NewBetaUserMessage(anthropic.NewBetaTextBlock("Build a concurrent worker pool in Go with graceful shutdown. Keep it brief.")),
  	}

  	response, err := client.Beta.Messages.New(context.TODO(), anthropic.BetaMessageNewParams{
  		Model:     anthropic.ModelClaudeSonnet5,
  		MaxTokens: 16000,
  		Tools:     tools,
  		Messages:  messages,
  		Betas: []anthropic.AnthropicBeta{
  			anthropic.AnthropicBetaAdvisorTool2026_03_01,
  		},
  	})
  	if err != nil {
  		log.Fatal(err)
  	}

  	// Append the full response content, including any advisor_tool_result blocks
  	messages = append(messages, response.ToParam())

  	// Continue the conversation
  	messages = append(messages, anthropic.NewBetaUserMessage(anthropic.NewBetaTextBlock("Now add a max-in-flight limit of 10.")))

  	response, err = client.Beta.Messages.New(context.TODO(), anthropic.BetaMessageNewParams{
  		Model:     anthropic.ModelClaudeSonnet5,
  		MaxTokens: 16000,
  		Tools:     tools,
  		Messages:  messages,
  		Betas: []anthropic.AnthropicBeta{
  			anthropic.AnthropicBetaAdvisorTool2026_03_01,
  		},
  	})
  	if err != nil {
  		log.Fatal(err)
  	}
  }
  ```

  ```java Java
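  import com.anthropic.client.AnthropicClient;
  import com.anthropic.client.okhttp.AnthropicOkHttpClient;
  import com.anthropic.models.beta.messages.BetaAdvisorTool20260301;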
  import com.anthropic.models.beta.messages.BetaMessage;
  import com.anthropic.models.beta.messages.BetaMessageParam;
  import com.anthropic.models.beta.messages.BetaToolUnion;
  import com.anthropic.models.beta.messages.MessageCreateParams;
  import com.anthropic.models.messages.Model;

  void main() {
      AnthropicClient client = AnthropicOkHttpClient.fromEnv();

      List<BetaToolUnion> tools = List.of(
          BetaToolUnion.ofAdvisorTool20260301(
              BetaAdvisorTool20260301.builder()
                  .model(Model.CLAUDE_OPUS_5_6)
                  .build()));

      List<BetaMessageParam> messages = new ArrayList<>();
      messages.add(BetaMessageParam.ofUser(
          "Build a concurrent worker pool in Go with graceful shutdown. Keep it brief."));

      BetaMessage response = client.beta().messages().create(MessageCreateParams.builder()
          .model(Model.CLAUDE_SONNET_5)
          .maxTokens(16000L)
          .tools(tools)
          .messages(messages)
          .addBeta("advisor-tool-2026-03-01")
          .build());

      // Append the full response content, including any advisor_tool_result blocks
      messages.add(response.toParam());

      // Continue the conversation
      messages.add(BetaMessageParam.ofUser("Now add a max-in-flight limit of 10."));

      BetaMessage followUp = client.beta().messages().create(MessageCreateParams.builder()
          .model(Model.CLAUDE_SONNET_5)
          .maxTokens(16000L)
          .tools(tools)
          .messages(messages)
          .addBeta("advisor-tool-2026-03-01")
          .build());
  }
  ```

  ```php PHP
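  <?php

  require_once __DIR__ . '/vendor/autoload.php';

  use Anthropic\Client;
  use Anthropic\Messages\Model;

  $client = new Client();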

  $tools = [
      [
          'type' => 'advisor_20260301',
          'name' => 'advisor',
          'model' => Model::CLAUDE_OPUS_5_6,
      ],
  ];

  $messages = [
      [
          'role' => 'user',
          'content' => 'Build a concurrent worker pool in Go with graceful shutdown. Keep it brief.',
      ],
  ];

  $response = $client->beta->messages->create(
      maxTokens: 16000,
      messages: $messages,
      model: Model::CLAUDE_SONNET_5,
      tools: $tools,
      betas: ['advisor-tool-2026-03-01'],
  );

  // Append the full response content, including any advisor_tool_result blocks
  $messages[] = ['role' => 'assistant', 'content' => $response->content];

  // Continue the conversation
  $messages[] = ['role' => 'user', 'content' => 'Now add a max-in-flight limit of 10.'];

  $response = $client->beta->messages->create(
      maxTokens: 16000,
      messages: $messages,
      model: Model::CLAUDE_SONNET_5,
      tools: $tools,
      betas: ['advisor-tool-2026-03-01'],
  );
  ```

  ```ruby Ruby
  require "anthropic"

  client = Anthropic::Client.new

  tools = [
    {
      type: "advisor_20260301",
      name: "advisor",
      model: Anthropic::Model::CLAUDE_OPUS_5_6
    }
  ]

  messages = [
    {
      role: "user",
      content: "Build a concurrent worker pool in Go with graceful shutdown. Keep it brief."
    }
  ]

  response = client.beta.messages.create(
    model: Anthropic::Model::CLAUDE_SONNET_5,
    max_tokens: 16000,
    tools: tools,
    messages: messages,
    betas: ["advisor-tool-2026-03-01"]
  )

  # Append the full response content, including any advisor_tool_result blocks
  messages << { role: "assistant", content: response.content }

  # Continue the conversation
  messages << { role: "user", content: "Now add a max-in-flight limit of 10." }

  response = client.beta.messages.create(
    model: Anthropic::Model::CLAUDE_SONNET_5,
    max_tokens: 16000,
    tools: tools,
    messages: messages,
    betas: ["advisor-tool-2026-03-01"]
  )
  ```

  ```rust Rust
  use anthropic::{
      Client,
      types::{
          beta::{
              AnthropicBeta,
              messages::{BetaAdvisorTool20260301, BetaMessageParam, MessageCreateParams},
          },
          messages::Model,
      },
  };

  #[tokio::main]
  async fn main() -> anthropic::Result<()> {
      let client = Client::from_env()?;

      let question = BetaMessageParam::user(
          "Build a concurrent worker pool in Go with graceful shutdown. Keep it brief.",
      );
      let params = MessageCreateParams::builder()
          .model(Model::ClaudeSonnet5)
          .max_tokens(16000)
          .messages([question])
          .add_beta(AnthropicBeta::AdvisorTool2026_03_01)
          .add_tool(BetaAdvisorTool20260301::new(Model::ClaudeOpus5_6))
          .build();
      let response = client.beta().messages().create(&params).await?;

      let params = params
          // Append the full response content, including any advisor_tool_result blocks
          .add_message(response)
          // Continue the conversation
          .add_message(BetaMessageParam::user(
              "Now add a max-in-flight limit of 10.",
          ));
      let response = client.beta().messages().create(params).await?;
      Ok(())
  }
  ```
</CodeGroup>

You can drop the advisor tool from `tools` in a follow-up request while the message history still contains `advisor_tool_result` blocks. The API accepts the request and keeps the historical blocks, but the model cannot call the advisor in that request. Two conditions apply:

* **No advisor call is still pending.** See [Resuming a paused turn](https://platform.claude.com/docs/en/agents-and-tools/tool-use/advisor-tool#resuming-a-paused-turn).
* **You still send the `advisor-tool-2026-03-01` beta header.** The API needs it to accept those history blocks. That header covers the `advisor_tool_result` blocks, not thinking blocks.
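
Both conditions can be checked before you send the follow-up request. A minimal sketch, assuming request parameters and messages held as plain dictionaries; the helper names are hypothetical.

```python
ADVISOR_BETA = "advisor-tool-2026-03-01"


def has_pending_advisor_call(messages: list[dict]) -> bool:
    """Hypothetical helper: is any advisor call still missing its result?"""
    called, answered = set(), set()
    for message in messages:
        if isinstance(message["content"], str):
            continue
        for block in message["content"]:
            if block["type"] == "server_tool_use" and block["name"] == "advisor":
                called.add(block["id"])
            elif block["type"] == "advisor_tool_result":
                answered.add(block["tool_use_id"])
    return bool(called - answered)


def without_advisor(params: dict) -> dict:
    """Hypothetical helper: copy params, minus the tool, plus the beta header."""
    if has_pending_advisor_call(params["messages"]):
        raise ValueError("resume the pending advisor call before removing the tool")
    betas = list(params.get("betas", []))
    if ADVISOR_BETA not in betas:
        betas.append(ADVISOR_BETA)  # Still needed for the history blocks.
    tools = [t for t in params["tools"] if t.get("type") != "advisor_20260301"]
    return {**params, "tools": tools, "betas": betas}
```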

**Exception: a history that also contains thinking blocks.** Removing the advisor tool is an [edit to `tools`](https://platform.claude.com/docs/en/build-with-claude/preserved-thinking/prefix-checks#what-counts-as-an-edit). So is changing its `model`, `max_uses`, `max_tokens`, or `caching`. An edit to `tools` invalidates the thinking blocks already in the history.

* **What happens:** If the executor model [runs the prefix check](https://platform.claude.com/docs/en/build-with-claude/preserved-thinking/prefix-checks#enforcement), the request can get a [400 error](https://platform.claude.com/docs/en/api/errors#thinking-block-conversation-mismatch).
* **How to continue:** Set `thinking.block_binding.prefix_mismatch_behavior` to `"drop_block"` on that request and on every later request in the conversation. The API then drops those thinking blocks. This setting is in beta and needs the `thinking-binding-controls-2026-08-01` beta header.
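
The following sketch shows one way to shape that follow-up request. It assumes the request is a plain dict of parameters, that the dotted setting name maps to nested objects under `thinking`, and that the executor uses adaptive thinking when no `thinking` value is set. The `without_advisor` helper is hypothetical.

```python
ADVISOR_BETA = "advisor-tool-2026-03-01"
BINDING_BETA = "thinking-binding-controls-2026-08-01"


def without_advisor(request):
    """Hypothetical helper: copy a request, remove the advisor, and opt in to drop_block."""
    updated = dict(request)
    updated["tools"] = [
        tool for tool in request.get("tools", []) if tool.get("type") != "advisor_20260301"
    ]
    # Assumption: the dotted setting name maps to nested objects, and the
    # executor uses adaptive thinking if the request does not say otherwise.
    thinking = dict(request.get("thinking", {"type": "adaptive"}))
    thinking["block_binding"] = {"prefix_mismatch_behavior": "drop_block"}
    updated["thinking"] = thinking
    # Keep the advisor header for the history blocks and add the binding
    # header. dict.fromkeys removes duplicates while preserving order.
    betas = [*request.get("betas", []), ADVISOR_BETA, BINDING_BETA]
    updated["betas"] = list(dict.fromkeys(betas))
    return updated
```

Reuse the returned parameters for every later request in the conversation, so the `"drop_block"` setting and both headers stay in place.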

<Note>
  The advisor tool has no built-in conversation-level cap. To limit advisor calls across a conversation, count them client-side. When you reach your ceiling, remove the advisor tool from your `tools` array. You do not need to strip `advisor_tool_result` blocks from your message history. If your history also contains thinking blocks, read the preceding exception first. In that case, unless you set `"drop_block"`, the request can get a [400 error](https://platform.claude.com/docs/en/api/errors#thinking-block-conversation-mismatch).
</Note>
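
A client-side cap can be sketched as follows. The sketch assumes content blocks are stored as plain dicts and that each `advisor_tool_result` block carries a `tool_use_id` matching the `id` of its `server_tool_use` block. The helper names and the ceiling of 3 are hypothetical.

```python
MAX_ADVISOR_CALLS = 3  # hypothetical conversation-level ceiling


def advisor_state(messages):
    """Hypothetical helper: return (number of advisor calls, whether one is pending)."""
    calls, results = set(), set()
    for message in messages:
        if isinstance(message["content"], str):
            continue  # plain-text messages contain no tool blocks
        for block in message["content"]:
            if block["type"] == "server_tool_use" and block["name"] == "advisor":
                calls.add(block["id"])
            elif block["type"] == "advisor_tool_result":
                # Assumption: results link back to their call through tool_use_id.
                results.add(block["tool_use_id"])
    return len(calls), bool(calls - results)


def tools_for_next_request(messages, tools, limit=MAX_ADVISOR_CALLS):
    """Hypothetical helper: remove the advisor at the limit, unless a call is pending."""
    count, pending = advisor_state(messages)
    if count >= limit and not pending:
        return [tool for tool in tools if tool.get("type") != "advisor_20260301"]
    return tools
```

The check runs only between requests, so the total may pass the ceiling if one response contains several advisor calls.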

### Resuming a paused turn

A response can end with `stop_reason: "pause_turn"` while an advisor call is still pending. When that occurs, the response contains the advisor’s `server_tool_use` block with no `advisor_tool_result` for it.

To resume, append that assistant message to `messages` with its content unchanged, keeping the `server_tool_use` block, and send the request again with the same advisor tool and beta header. You do not need to add a user message or a `tool_result` block. The API runs the pending advisor call and continues the executor’s turn in the new response. A resumed turn can pause again. If it does, repeat the same step.

Omitting the advisor tool from the resume request returns a 400 `invalid_request_error`, because the pending `server_tool_use` block has no tool definition to run against; include the tool whenever a call is pending.

If instead the executor called one of your tools in the same turn, the response ends with `stop_reason: "tool_use"` while the advisor call is still pending. Send the `tool_result` blocks as usual, and the pending advisor call runs at the start of that next request. See [Mixing server tools and client tools in one turn](https://platform.claude.com/docs/en/agents-and-tools/tool-use/server-tools#mixing-server-tools-and-client-tools-in-one-turn).

If the request enables Resumable Messages, which are in beta, continue a `pause_turn` response with its resumption token. A continuation request that enables Resumable Messages and has no token can return a 400 error. For the steps, see [Server tools](https://platform.claude.com/docs/en/build-with-claude/resumption-special-cases#server-tools) in Resumable Messages with other features.
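
For a request that does not enable Resumable Messages, the resume step can be sketched as a short loop. The `run_until_unpaused` helper and its `max_resumes` limit are hypothetical, and `create` is assumed to be a callable such as `client.beta.messages.create`.

```python
def run_until_unpaused(create, request, max_resumes=5):
    """Hypothetical helper: re-send the request until it stops pausing.

    Assumes Resumable Messages is off. The tools and betas in `request`
    are sent unchanged on every attempt, so the advisor stays defined.
    """
    messages = list(request["messages"])
    for _ in range(max_resumes + 1):
        response = create(**{**request, "messages": list(messages)})
        # Append the content unchanged, including any pending server_tool_use block.
        messages.append({"role": "assistant", "content": response.content})
        if response.stop_reason != "pause_turn":
            return response, messages
    raise RuntimeError("turn still paused after max_resumes attempts")
```

The caller still handles the final stop reason, such as running client tools on `tool_use`.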

### Mid-conversation nudge for under-calling executors

If a Haiku executor has not called the advisor in its first assistant turn, add a short reminder. Send it as another user message before the second assistant turn. In Anthropic’s testing, the effect of this nudge on task pass rates depended on the executor:

* **Claude Haiku 4.5:** Pass rates rose by roughly 7 percentage points.
* **Sonnet:** Pass rates didn’t measurably change. If you nudge a Sonnet executor, follow the timing advice later in this section.
* **Opus:** Pass rates fell slightly, so don’t nudge Opus executors.

The following example sets `NUDGE_TURN`, the assistant turn that the reminder precedes, to a default of 2. At that value, the reminder typically arrives after the model has oriented itself on the task but before it has committed to an approach.

<CodeGroup exclude="shell:cURL, shell:CLI">
  <CodeGroupItem language="cURL">
    This workflow needs more logic than a single shell command. Use the Anthropic SDK to run it.
  </CodeGroupItem>

  <CodeGroupItem language="CLI">
    This workflow needs more logic than a single shell command. Use the Anthropic SDK to run it.
  </CodeGroupItem>

  ```python Python
  import anthropic

  client = anthropic.Anthropic()

  NUDGE_TURN = 2  # inject before this assistant turn if no advisor call yet
  NUDGE_TEXT = (
      "You have not consulted the advisor yet. If the task has a non-obvious "
      "design decision or a failure mode you haven't ruled out, call advisor "
      "now before committing to an approach."
  )
  MAX_TURNS = 10  # agent loop cap


  def run_your_tools(content):
      # Replace with your tool dispatch. Returns one tool_result block for each tool_use block.
      return [
          {
              "type": "tool_result",
              "tool_use_id": block.id,
              "content": "Replace with your tool output.",
          }
          for block in content
          if block.type == "tool_use"
      ]


  tools = [
      {
          "type": "advisor_20260301",
          "name": "advisor",
          "model": "claude-opus-5-6",
      },
      # ... your other tools
  ]
  task = "Build a concurrent worker pool in Go with graceful shutdown."
  messages = [{"role": "user", "content": task}]
  advisor_called = False

  for turn in range(1, MAX_TURNS + 1):
      response = client.beta.messages.create(
          model="claude-haiku-5-5",
          max_tokens=4096,
          betas=["advisor-tool-2026-03-01"],
          tools=tools,
          messages=messages,
      )
      messages.append({"role": "assistant", "content": response.content})
      advisor_called = advisor_called or any(
          block.type == "server_tool_use" and block.name == "advisor"
          for block in response.content
      )
      if response.stop_reason == "pause_turn":
          continue  # server tool pending; re-send to let the API complete it
      if response.stop_reason != "tool_use":
          # end_turn, or a stop such as max_tokens that needs handling
          # (explained after this example)
          break

      results = run_your_tools(response.content)  # list of tool_result blocks
      if results:
          messages.append({"role": "user", "content": results})
      # Skip this if your system prompt already tells the model to call sparingly.
      if turn == NUDGE_TURN - 1 and not advisor_called:
          messages.append({"role": "user", "content": NUDGE_TEXT})
  ```

  ```typescript TypeScript
  import Anthropic from "@anthropic-ai/sdk";

  const client = new Anthropic();

  const NUDGE_TURN = 2; // inject before this assistant turn if no advisor call yet
  const NUDGE_TEXT =
    "You have not consulted the advisor yet. If the task has a non-obvious " +
    "design decision or a failure mode you haven't ruled out, call advisor " +
    "now before committing to an approach.";
  const MAX_TURNS = 10; // agent loop cap

  function runYourTools(
    content: Anthropic.Beta.Messages.BetaContentBlock[]
  ): Anthropic.Beta.Messages.BetaToolResultBlockParam[] {
    // Replace with your tool dispatch. Returns one tool_result block for each tool_use block.
    return content
      .filter((block) => block.type === "tool_use")
      .map((block) => ({
        type: "tool_result" as const,
        tool_use_id: block.id,
        content: "Replace with your tool output."
      }));
  }

  const tools: Anthropic.Beta.Messages.BetaToolUnion[] = [
    { type: "advisor_20260301", name: "advisor", model: "claude-opus-5-6" }
    // ... your other tools
  ];
  const task = "Build a concurrent worker pool in Go with graceful shutdown.";
  const messages: Anthropic.Beta.Messages.BetaMessageParam[] = [{ role: "user", content: task }];
  let advisorCalled = false;

  for (let turn = 1; turn <= MAX_TURNS; turn++) {
    const response = await client.beta.messages.create({
      model: "claude-haiku-5-5",
      max_tokens: 4096,
      betas: ["advisor-tool-2026-03-01"],
      tools,
      messages
    });
    messages.push({ role: "assistant", content: response.content });
    advisorCalled =
      advisorCalled ||
      response.content.some(
        (block) => block.type === "server_tool_use" && block.name === "advisor"
      );
    if (response.stop_reason === "pause_turn") {
      continue; // server tool pending; re-send to let the API complete it
    }
    if (response.stop_reason !== "tool_use") {
      // end_turn, or a stop such as max_tokens that needs handling
      // (explained after this example)
      break;
    }

    const results = runYourTools(response.content); // list of tool_result blocks
    if (results.length > 0) {
      messages.push({ role: "user", content: results });
    }
    // Skip this if your system prompt already tells the model to call sparingly.
    if (turn === NUDGE_TURN - 1 && !advisorCalled) {
      messages.push({ role: "user", content: NUDGE_TEXT });
    }
  }
  ```

  ```csharp C#
  using Anthropic;
  using Anthropic.Models.Beta.Messages;
  using Messages = Anthropic.Models.Messages;

  var client = new AnthropicClient();

  const int NudgeTurn = 2; // inject before this assistant turn if no advisor call yet
  const string NudgeText =
      "You have not consulted the advisor yet. If the task has a non-obvious "
      + "design decision or a failure mode you haven't ruled out, call advisor "
      + "now before committing to an approach.";
  const int MaxTurns = 10; // agent loop cap

  // Replace with your tool dispatch. Returns one tool_result block for each tool_use block.
  List<BetaContentBlockParam> RunYourTools(IReadOnlyList<BetaContentBlock> content)
  {
      List<BetaContentBlockParam> results = [];
      foreach (var block in content)
      {
          if (block.TryPickToolUse(out var toolUse))
          {
              results.Add(new BetaToolResultBlockParam
              {
                  ToolUseID = toolUse.ID,
                  Content = "Replace with your tool output."
              });
          }
      }
      return results;
  }

  var tools = new BetaToolUnion[]
  {
      new BetaAdvisorTool20260301 { Model = Messages::Model.ClaudeOpus5_6 }
      // ... your other tools
  };
  var task = "Build a concurrent worker pool in Go with graceful shutdown.";
  var messages = new List<BetaMessageParam> { new BetaUserMessageParam { Content = task } };
  var advisorCalled = false;

  for (var turn = 1; turn <= MaxTurns; turn++)
  {
      var response = await client.Beta.Messages.Create(new MessageCreateParams
      {
          Model = Messages::Model.ClaudeHaiku5_5,
          MaxTokens = 4096,
          Tools = tools,
          Messages = messages,
          Betas = ["advisor-tool-2026-03-01"]
      });
      messages.Add(new BetaAssistantMessageParam
      {
          Content = response.Content.Select(block => new BetaContentBlockParam(block.Json)).ToList()
      });
      advisorCalled =
          advisorCalled
          || response.Content.Any(block =>
              block.TryPickServerToolUse(out var serverToolUse)
              && serverToolUse.Name.Value() == Name.Advisor
          );
      if (response.StopReason == BetaStopReason.PauseTurn)
      {
          continue; // server tool pending; re-send to let the API complete it
      }
      if (response.StopReason != BetaStopReason.ToolUse)
      {
          // end_turn, or a stop such as max_tokens that needs handling
          // (explained after this example)
          break;
      }

      var results = RunYourTools(response.Content); // list of tool_result blocks
      if (results.Count > 0)
      {
          messages.Add(new BetaUserMessageParam { Content = results });
      }
      // Skip this if your system prompt already tells the model to call sparingly.
      if (turn == NudgeTurn - 1 && !advisorCalled)
      {
          messages.Add(new BetaUserMessageParam { Content = NudgeText });
      }
  }
  ```

  ```go Go
  package main

  import (
  	"context"
  	"log"

  	"github.com/anthropics/anthropic-sdk-go/v2"
  )

  const (
  	nudgeTurn = 2 // inject before this assistant turn if no advisor call yet
  	nudgeText = "You have not consulted the advisor yet. If the task has a non-obvious " +
  		"design decision or a failure mode you haven't ruled out, call advisor " +
  		"now before committing to an approach."
  	maxTurns = 10 // agent loop cap
  )

  // Replace with your tool dispatch. Returns one tool_result block for each tool_use block.
  func runYourTools(content []anthropic.BetaContentBlockUnion) []anthropic.BetaContentBlockParamUnion {
  	var results []anthropic.BetaContentBlockParamUnion
  	for _, block := range content {
  		if block.Type == "tool_use" {
  			results = append(results, anthropic.NewBetaToolResultBlock(block.ID, "Replace with your tool output.", false))
  		}
  	}
  	return results
  }

  func main() {
  	client := anthropic.NewClient()

  	tools := []anthropic.BetaToolUnionParam{
  		{OfAdvisorTool20260301: &anthropic.BetaAdvisorTool20260301Param{
  			Model: anthropic.ModelClaudeOpus5_6,
  		}},
  		// ... your other tools
  	}
  	task := "Build a concurrent worker pool in Go with graceful shutdown."
  	messages := []anthropic.BetaMessageParam{
  		anthropic.NewBetaUserMessage(anthropic.NewBetaTextBlock(task)),
  	}
  	advisorCalled := false

  	for turn := 1; turn <= maxTurns; turn++ {
  		response, err := client.Beta.Messages.New(context.TODO(), anthropic.BetaMessageNewParams{
  			Model:     anthropic.ModelClaudeHaiku5_5,
  			MaxTokens: 4096,
  			Tools:     tools,
  			Messages:  messages,
  			Betas: []anthropic.AnthropicBeta{
  				anthropic.AnthropicBetaAdvisorTool2026_03_01,
  			},
  		})
  		if err != nil {
  			log.Fatal(err)
  		}

  		messages = append(messages, response.ToParam())

  		for _, block := range response.Content {
  			if block.Type == "server_tool_use" && block.Name == "advisor" {
  				advisorCalled = true
  			}
  		}
  		if response.StopReason == anthropic.BetaStopReasonPauseTurn {
  			continue // server tool pending; re-send to let the API complete it
  		}
  		if response.StopReason != anthropic.BetaStopReasonToolUse {
  			// end_turn, or a stop such as max_tokens that needs handling
  			// (explained after this example)
  			break
  		}

  		results := runYourTools(response.Content) // list of tool_result blocks
  		if len(results) > 0 {
  			messages = append(messages, anthropic.NewBetaUserMessage(results...))
  		}
  		// Skip this if your system prompt already tells the model to call sparingly.
  		if turn == nudgeTurn-1 && !advisorCalled {
  			messages = append(messages, anthropic.NewBetaUserMessage(anthropic.NewBetaTextBlock(nudgeText)))
  		}
  	}
  }
  ```

  ```java Java
  import com.anthropic.client.AnthropicClient;
  import com.anthropic.client.okhttp.AnthropicOkHttpClient;
  import com.anthropic.models.beta.messages.BetaAdvisorTool20260301;
  import com.anthropic.models.beta.messages.BetaContentBlock;
  import com.anthropic.models.beta.messages.BetaContentBlockParam;
  import com.anthropic.models.beta.messages.BetaMessage;
  import com.anthropic.models.beta.messages.BetaMessageParam;
  import com.anthropic.models.beta.messages.BetaServerToolUseBlock;
  import com.anthropic.models.beta.messages.BetaStopReason;
  import com.anthropic.models.beta.messages.BetaToolResultBlockParam;
  import com.anthropic.models.beta.messages.BetaToolUnion;
  import com.anthropic.models.beta.messages.MessageCreateParams;
  import com.anthropic.models.messages.Model;
  import java.util.ArrayList;
  import java.util.List;

  static final int NUDGE_TURN = 2; // inject before this assistant turn if no advisor call yet
  static final String NUDGE_TEXT =
      "You have not consulted the advisor yet. If the task has a non-obvious "
          + "design decision or a failure mode you haven't ruled out, call advisor "
          + "now before committing to an approach.";
  static final int MAX_TURNS = 10; // agent loop cap

  // Replace with your tool dispatch. Returns one tool_result block for each tool_use block.
  List<BetaContentBlockParam> runYourTools(List<BetaContentBlock> content) {
      List<BetaContentBlockParam> results = new ArrayList<>();
      for (BetaContentBlock block : content) {
          if (block.isToolUse()) {
              results.add(BetaContentBlockParam.ofToolResult(
                  BetaToolResultBlockParam.builder()
                      .toolUseId(block.asToolUse().id())
                      .content("Replace with your tool output.")
                      .build()));
          }
      }
      return results;
  }

  void main() {
      AnthropicClient client = AnthropicOkHttpClient.fromEnv();

      List<BetaToolUnion> tools = List.of(
          BetaToolUnion.ofAdvisorTool20260301(
              BetaAdvisorTool20260301.builder()
                  .model(Model.CLAUDE_OPUS_5_6)
                  .build())
          // ... your other tools
      );
      String task = "Build a concurrent worker pool in Go with graceful shutdown.";
      List<BetaMessageParam> messages = new ArrayList<>();
      messages.add(BetaMessageParam.ofUser(task));
      boolean advisorCalled = false;

      for (int turn = 1; turn <= MAX_TURNS; turn++) {
          BetaMessage response = client.beta().messages().create(MessageCreateParams.builder()
              .model(Model.CLAUDE_HAIKU_5_5)
              .maxTokens(4096L)
              .tools(tools)
              .messages(messages)
              .addBeta("advisor-tool-2026-03-01")
              .build());
          messages.add(response.toParam());
          advisorCalled = advisorCalled
              || response.content().stream().anyMatch(block ->
                  block.isServerToolUse()
                      && block.asServerToolUse().name().equals(BetaServerToolUseBlock.Name.ADVISOR));
          BetaStopReason stopReason = response.stopReason().orElse(null);
          if (BetaStopReason.PAUSE_TURN.equals(stopReason)) {
              continue; // server tool pending; re-send to let the API complete it
          }
          if (!BetaStopReason.TOOL_USE.equals(stopReason)) {
              // end_turn, or a stop such as max_tokens that needs handling
              // (explained after this example)
              break;
          }

          List<BetaContentBlockParam> results = runYourTools(response.content()); // list of tool_result blocks
          if (!results.isEmpty()) {
              messages.add(BetaMessageParam.ofUserOfContentBlockParams(results));
          }
          // Skip this if your system prompt already tells the model to call sparingly.
          if (turn == NUDGE_TURN - 1 && !advisorCalled) {
              messages.add(BetaMessageParam.ofUser(NUDGE_TEXT));
          }
      }
  }
  ```

  ```php PHP
  use Anthropic\Client;
  use Anthropic\Messages\Model;

  $client = new Client();

  const NUDGE_TURN = 2; // inject before this assistant turn if no advisor call yet
  const NUDGE_TEXT = 'You have not consulted the advisor yet. If the task has a non-obvious '
      . "design decision or a failure mode you haven't ruled out, call advisor "
      . 'now before committing to an approach.';
  const MAX_TURNS = 10; // agent loop cap

  // Replace with your tool dispatch. Returns one tool_result block for each tool_use block.
  function runYourTools(array $content): array
  {
      $results = [];
      foreach ($content as $block) {
          if ($block instanceof \Anthropic\Beta\Messages\BetaToolUseBlock) {
              $results[] = [
                  'type' => 'tool_result',
                  'tool_use_id' => $block->id,
                  'content' => 'Replace with your tool output.',
              ];
          }
      }
      return $results;
  }

  $tools = [
      ['type' => 'advisor_20260301', 'name' => 'advisor', 'model' => Model::CLAUDE_OPUS_5_6],
      // ... your other tools
  ];
  $task = 'Build a concurrent worker pool in Go with graceful shutdown.';
  $messages = [['role' => 'user', 'content' => $task]];
  $advisorCalled = false;

  for ($turn = 1; $turn <= MAX_TURNS; $turn++) {
      $response = $client->beta->messages->create(
          maxTokens: 4096,
          messages: $messages,
          model: Model::CLAUDE_HAIKU_5_5,
          tools: $tools,
          betas: ['advisor-tool-2026-03-01'],
      );
      $messages[] = ['role' => 'assistant', 'content' => $response->content];
      foreach ($response->content as $block) {
          if ($block instanceof \Anthropic\Beta\Messages\BetaServerToolUseBlock && $block->name === 'advisor') {
              $advisorCalled = true;
          }
      }
      if ($response->stopReason === 'pause_turn') {
          continue; // server tool pending; re-send to let the API complete it
      }
      if ($response->stopReason !== 'tool_use') {
          // end_turn, or a stop such as max_tokens that needs handling
          // (explained after this example)
          break;
      }

      $results = runYourTools($response->content); // list of tool_result blocks
      if ($results !== []) {
          $messages[] = ['role' => 'user', 'content' => $results];
      }
      // Skip this if your system prompt already tells the model to call sparingly.
      if ($turn === NUDGE_TURN - 1 && !$advisorCalled) {
          $messages[] = ['role' => 'user', 'content' => NUDGE_TEXT];
      }
  }
  ```

  ```ruby Ruby
  require "anthropic"

  client = Anthropic::Client.new

  NUDGE_TURN = 2 # inject before this assistant turn if no advisor call yet
  NUDGE_TEXT =
    "You have not consulted the advisor yet. If the task has a non-obvious " \
    "design decision or a failure mode you haven't ruled out, call advisor " \
    "now before committing to an approach."
  MAX_TURNS = 10 # agent loop cap

  # Replace with your tool dispatch. Returns one tool_result block for each tool_use block.
  def run_your_tools(content)
    content.filter_map do |block|
      next unless block.type == :tool_use
      { type: "tool_result", tool_use_id: block.id, content: "Replace with your tool output." }
    end
  end

  tools = [
    { type: "advisor_20260301", name: "advisor", model: Anthropic::Model::CLAUDE_OPUS_5_6 }
    # ... your other tools
  ]
  task = "Build a concurrent worker pool in Go with graceful shutdown."
  messages = [{ role: "user", content: task }]
  advisor_called = false

  (1..MAX_TURNS).each do |turn|
    response = client.beta.messages.create(
      model: Anthropic::Model::CLAUDE_HAIKU_5_5,
      max_tokens: 4096,
      tools: tools,
      messages: messages,
      betas: ["advisor-tool-2026-03-01"]
    )
    messages << { role: "assistant", content: response.content }
    advisor_called ||= response.content.any? do |block|
      block.type == :server_tool_use && block.name == :advisor
    end
    next if response.stop_reason == :pause_turn # server tool pending; re-send to let the API complete it
    # end_turn, or a stop such as max_tokens that needs handling
    # (explained after this example)
    break unless response.stop_reason == :tool_use

    results = run_your_tools(response.content) # list of tool_result blocks
    messages << { role: "user", content: results } unless results.empty?
    # Skip this if your system prompt already tells the model to call sparingly.
    messages << { role: "user", content: NUDGE_TEXT } if turn == NUDGE_TURN - 1 && !advisor_called
  end
  ```

  ```rust Rust
  use anthropic::{
      Client,
      types::{
          beta::{
              AnthropicBeta,
              messages::{
                  BetaAdvisorTool20260301, BetaContentBlock, BetaMessage, BetaMessageParam,
                  BetaServerToolUseBlockName, BetaStopReason, BetaToolResultBlockParam,
                  MessageCreateParams,
              },
          },
          messages::Model,
      },
  };

  // Replace with your tool dispatch. Returns one tool_result block for each tool_use block.
  fn run_your_tools(response: &BetaMessage) -> Vec<BetaToolResultBlockParam> {
      response
          .tool_uses()
          .map(|call| call.result("Replace with your tool output."))
          .collect()
  }

  #[tokio::main]
  async fn main() -> anthropic::Result<()> {
      const NUDGE_TURN: u32 = 2; // inject before this assistant turn if no advisor call yet
      const NUDGE_TEXT: &str = "You have not consulted the advisor yet. If the task has a \
          non-obvious design decision or a failure mode you haven't ruled out, call advisor \
          now before committing to an approach.";
      const MAX_TURNS: u32 = 10; // agent loop cap

      let client = Client::from_env()?;

      let task =
          BetaMessageParam::user("Build a concurrent worker pool in Go with graceful shutdown.");
      let mut params = MessageCreateParams::builder()
          .model(Model::ClaudeHaiku5_5)
          .max_tokens(4096)
          .messages([task])
          .add_tool(BetaAdvisorTool20260301::new(Model::ClaudeOpus5_6))
          // ... your other tools
          .add_beta(AnthropicBeta::AdvisorTool2026_03_01)
          .build();
      let mut advisor_called = false;

      for turn in 1..=MAX_TURNS {
          let response = client.beta().messages().create(&params).await?;
          params = params.add_message(response.clone());
          advisor_called |= response.content.iter().any(|block| {
              matches!(
                  block,
                  BetaContentBlock::ServerToolUse(call)
                      if call.name == BetaServerToolUseBlockName::Advisor
              )
          });

          match response.stop_reason {
              Some(BetaStopReason::ToolUse) => {}
              // Server tool pending; re-send to let the API complete it
              Some(BetaStopReason::PauseTurn) => continue,
              // end_turn, or a stop such as max_tokens that needs handling
              // (explained after this example)
              _ => break,
          }

          let results = run_your_tools(&response);
          if !results.is_empty() {
              params = params.add_message(BetaMessageParam::user(results));
          }
          // Skip this if your system prompt already tells the model to call sparingly.
          if turn == NUDGE_TURN - 1 && !advisor_called {
              params = params.add_message(BetaMessageParam::user(NUDGE_TEXT));
          }
      }
      Ok(())
  }
  ```
</CodeGroup>

The loop ends on any stop reason other than `tool_use` or `pause_turn`. If `max_tokens` cuts a response off, drop the truncated assistant turn from `messages` and [retry with a higher `max_tokens`](https://platform.claude.com/docs/en/build-with-claude/handling-stop-reasons#max-tokens). When that turn contains no `tool_use` block, you can instead keep it and [continue the response](https://platform.claude.com/docs/en/build-with-claude/handling-stop-reasons#ensuring-complete-responses) with a new user message. Re-sending the truncated assistant turn as the last message is a [prefill](https://platform.claude.com/docs/en/api/errors#prefill-not-supported), which Claude 4.6 and later models reject.
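
The choice between retrying and continuing can be sketched as follows. It assumes content blocks are plain dicts and that `messages` ends with the truncated assistant turn. The helper name, the doubling factor, and the follow-up wording are hypothetical.

```python
def recover_from_max_tokens(messages, max_tokens):
    """Hypothetical helper: return (messages, max_tokens) for the next request."""
    truncated = messages[-1]  # assumed to be the cut-off assistant turn
    if any(block["type"] == "tool_use" for block in truncated["content"]):
        # Drop the truncated turn and retry with more room (doubling is arbitrary).
        return messages[:-1], max_tokens * 2
    # No tool_use block: keep the turn and continue with a new user message.
    follow_up = {"role": "user", "content": "Continue from where you left off."}
    return [*messages, follow_up], max_tokens
```

Neither branch leaves the truncated assistant turn as the last message, which avoids the prefill error.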

Append the nudge as its own user message after the tool results rather than as a sibling block in the same message. Consecutive user messages are valid. In Anthropic’s testing on Claude Haiku 4.5 and Sonnet executors, a separate message behaved equivalently to a sibling block. A separate message also keeps the reminder clearly distinct from tool output.

**Trade-offs:** The nudge raises the call rate, which can push trivially simple tasks into an unnecessary consult. If your workload mixes simple and complex tasks, consider raising `NUDGE_TURN` to 3 so two-turn tasks complete before the nudge fires, or gate the nudge on a task-complexity signal you already compute. If your system prompt already contains restraint language (“reserve the advisor for genuine uncertainty”), skip the nudge entirely, because the two instructions conflict.
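
These conditions can be collected into a single gate that replaces the turn check in the loop. This is a minimal sketch: `should_nudge`, `is_complex`, and `prompt_has_restraint` are hypothetical names, and `model_line` is the executor's `line` field from the Models API.

```python
def should_nudge(turn, advisor_called, model_line, is_complex, prompt_has_restraint, nudge_turn=3):
    """Hypothetical helper: decide whether to append the nudge after this turn."""
    if advisor_called or prompt_has_restraint:
        return False  # already consulted, or the two instructions would conflict
    if model_line == "opus":
        return False  # don't nudge Opus executors
    # Fire once, just before the nudge turn, and only for complex tasks.
    return is_complex and turn == nudge_turn - 1
```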

**Timing:** A nudge can trigger a call before the executor has read the problem or gathered context. That call can displace a better-timed one. Before you add the nudge, measure when your executor first calls the advisor. If it already calls reliably, typically starting at turn N, set `NUDGE_TURN` greater than N.
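
One way to turn that measurement into a setting is sketched here. It assumes you logged the turn of the first advisor call for each un-nudged run, with `None` when no call occurred. Using the median as N and an 80 percent call rate as the bar for “reliably” are assumptions, and `pick_nudge_turn` is a hypothetical name.

```python
from statistics import median_high


def pick_nudge_turn(first_call_turns, default=2, min_call_rate=0.8):
    """Hypothetical helper: choose NUDGE_TURN from baseline (un-nudged) runs."""
    called = [turn for turn in first_call_turns if turn is not None]
    # Assumption: below min_call_rate, the executor counts as under-calling.
    if not called or len(called) / len(first_call_turns) < min_call_rate:
        return default
    # Assumption: the median first-call turn stands in for N; nudge after it.
    return median_high(called) + 1
```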

Anthropic’s tests of a nudge at turn 2 had these results:

* Most nudged attempts called the advisor immediately: 74 percent on Sonnet and 98 percent on Claude Haiku 4.5.
* On workloads whose first call normally came at turn 7 or later, the nudge correlated with a 3 to 4 percentage-point drop in task performance.
* On a browse workload with a baseline call rate of 86 percent, the nudge raised advisor use at no cost to task performance.

### Forcing an advisor call

To force an advisor call on a request, set `tool_choice` (Java, PHP: `toolChoice`; C#, Go: `ToolChoice`) to `{"type": "tool", "name": "advisor"}`. The API returns a 400 `invalid_request_error` in either of these cases:

* The executor is a [model that rejects forced tool use](https://platform.claude.com/docs/en/agents-and-tools/tool-use/define-tools#forcing-tool-use).
* The request uses manual [extended thinking](https://platform.claude.com/docs/en/build-with-claude/extended-thinking) (`thinking: {type: "enabled"}`) rather than [adaptive thinking](https://platform.claude.com/docs/en/build-with-claude/thinking/adaptive).

If you can’t force a call, prompt for one. For an Opus executor, follow [Increasing advisor calls on Opus executors](https://platform.claude.com/docs/en/agents-and-tools/tool-use/advisor-tool#increasing-advisor-calls-on-opus-executors). For other executors, use the [mid-conversation nudge](https://platform.claude.com/docs/en/agents-and-tools/tool-use/advisor-tool#mid-conversation-nudge-for-under-calling-executors). A prompt doesn’t guarantee a call, so measure how often your executor makes one.
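
A forced call can be sketched as a small wrapper over the request parameters, assumed here to be a plain dict. The `force_advisor` helper is hypothetical. It catches the manual-thinking case before sending, but it does not check whether the executor model accepts forced tool use.

```python
def force_advisor(request):
    """Hypothetical helper: copy a request and force an advisor call on it."""
    if request.get("thinking", {}).get("type") == "enabled":
        # Manual extended thinking plus a forced tool returns a 400 error.
        raise ValueError("use adaptive thinking or prompt for the call instead")
    return {**request, "tool_choice": {"type": "tool", "name": "advisor"}}
```

The helper returns a copy, so in an agent loop you can force the call on one request and send the original parameters on the others.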

## Streaming

The advisor sub-inference does not stream. The executor’s stream pauses while the advisor runs; then the full result arrives in a single event.

The `server_tool_use` block with `name: "advisor"` signals that an advisor call is starting. The pause starts when that block closes (`content_block_stop`). During the pause, the stream is quiet except for standard SSE `ping` keepalives emitted roughly every 30 seconds. Short advisor calls might show no pings.

When the advisor call completes, the `advisor_tool_result` arrives fully formed in a single `content_block_start` event (no deltas). Executor output then resumes streaming.

A `message_delta` event follows with the updated `usage.iterations` array reflecting the advisor’s token counts.
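
The event sequence can be tracked with a small generator, for example to show a waiting indicator during the pause. This sketch assumes the stream events are already parsed into dicts with the standard `type`, `index`, and `content_block` fields. The `advisor_status` helper and its labels are hypothetical.

```python
def advisor_status(events):
    """Hypothetical helper: yield (label, payload) pairs for advisor-related events."""
    advisor_index = None  # index of the open advisor server_tool_use block
    for event in events:
        kind = event["type"]
        if kind == "content_block_start":
            block = event["content_block"]
            if block["type"] == "server_tool_use" and block["name"] == "advisor":
                advisor_index = event["index"]
            elif block["type"] == "advisor_tool_result":
                yield "advisor_done", block  # arrives complete, with no deltas
        elif kind == "content_block_stop" and event["index"] == advisor_index:
            advisor_index = None
            yield "advisor_waiting", None  # the pause starts here
        elif kind == "message_delta":
            yield "usage", event.get("usage", {}).get("iterations", [])
        # ping and all other events are ignored
```

If your client enforces an idle timeout on the stream, set it longer than the ping interval so that a running advisor call is not mistaken for a dead connection.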

## Usage and billing

Advisor calls run as a separate sub-inference billed at the advisor model’s rates. Usage is reported in the `usage.iterations[]` array:

```json
{
  "usage": {
    "input_tokens": 1760,
    "cache_read_input_tokens": 412,
    "cache_creation_input_tokens": 0,
    "output_tokens": 531,
    "iterations": [
      {
        "type": "message",
        "input_tokens": 412,
        "cache_read_input_tokens": 0,
        "cache_creation_input_tokens": 0,
        "output_tokens": 89
      },
      {
        "type": "advisor_message",
        "model": "claude-opus-5-6",
        "input_tokens": 823,
        "cache_read_input_tokens": 0,
        "cache_creation_input_tokens": 0,
        "output_tokens": 1612
      },
      {
        "type": "message",
        "input_tokens": 1348,
        "cache_read_input_tokens": 412,
        "cache_creation_input_tokens": 0,
        "output_tokens": 442
      }
    ]
  }
}
```

Top-level `usage` fields reflect executor tokens only. Advisor tokens are not rolled into the top-level totals because they are billed at a different rate. Iterations with `type: "advisor_message"` are billed at the advisor model’s rates, and iterations with `type: "message"` are billed at the executor model’s rates.

Every top-level `usage` field is the sum of that field across all executor iterations, including `input_tokens`, `output_tokens`, and `cache_read_input_tokens`. Because each executor iteration re-sends the growing conversation, later iterations’ inputs include earlier iterations’ output, so summed `input_tokens` exceeds the size of any single prompt. Use `usage.iterations` for a full per-iteration breakdown when building cost-tracking logic.
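
A minimal cost-tracking sketch groups iterations by `type` and prices each group separately. It assumes `usage` is a plain dict shaped like the preceding JSON and that one advisor model is in use. The helper names and the `rates` structure (price per million tokens, which you supply) are hypothetical.

```python
FIELDS = (
    "input_tokens",
    "cache_read_input_tokens",
    "cache_creation_input_tokens",
    "output_tokens",
)


def tokens_by_type(usage):
    """Hypothetical helper: sum each token field per iteration type."""
    totals = {}
    for iteration in usage["iterations"]:
        bucket = totals.setdefault(iteration["type"], dict.fromkeys(FIELDS, 0))
        for field in FIELDS:
            bucket[field] += iteration.get(field, 0)
    return totals


def estimate_cost(usage, rates):
    """Hypothetical helper: rates[type][field] is your price per million tokens."""
    return sum(
        count * rates[kind][field] / 1_000_000
        for kind, bucket in tokens_by_type(usage).items()
        for field, count in bucket.items()
    )
```

For the example response, the `message` group sums to 1,760 input tokens (412 + 1,348) and 531 output tokens (89 + 442), matching the top-level fields. The advisor’s 823 input and 1,612 output tokens appear only in the `advisor_message` group.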

Advisor output is typically 400 to 700 text tokens, or 1,400 to 1,800 tokens total including thinking. The cost savings come from the division of labor: the executor, not the advisor, generates your full final output, and it does so at its lower rate.

The top-level `max_tokens` applies to executor output only. It does not bound advisor sub-inference tokens. To cap advisor output directly, set [`max_tokens` on the tool definition](https://platform.claude.com/docs/en/agents-and-tools/tool-use/advisor-tool#capping-advisor-output). The advisor’s tokens also do not draw from any [task budget](https://platform.claude.com/docs/en/build-with-claude/task-budgets) applied to the executor.
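
The following sketch shows where the two independent limits sit in the request parameters. The value 4096 is illustrative, and 2048 is the recommended starting point for the advisor cap.

```python
request = {
    "model": "claude-haiku-5-5",
    "max_tokens": 4096,  # executor output only (illustrative value)
    "betas": ["advisor-tool-2026-03-01"],
    "tools": [
        {
            "type": "advisor_20260301",
            "name": "advisor",
            "model": "claude-opus-5-6",
            "max_tokens": 2048,  # advisor output only (recommended starting point)
        }
    ],
    "messages": [{"role": "user", "content": "Build a concurrent worker pool in Go."}],
}
```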

[Priority Tier](https://platform.claude.com/docs/en/api/service-tiers) applies to each model independently. A Priority Tier commitment on the executor model does not extend to the advisor. Advisor calls run at Priority Tier only if your organization also holds a commitment on the advisor model.

## Advisor prompt caching

There are two independent caching layers: one for the executor’s prompt and one for the advisor’s own transcript.

### Executor-side caching

The `advisor_tool_result` block is cacheable like any other content block, so a `cache_control` breakpoint placed after it in a later request produces a cache hit. The executor’s prompt always contains the plaintext advice, whether your client received `text` or `encrypted_content`, so caching behavior is identical for both result variants.
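
One way to place such a breakpoint is to mark the last block of the newest message, which puts any earlier `advisor_tool_result` inside the cached prefix. In this sketch, `with_breakpoint` is a hypothetical helper, and the conversation text is invented for illustration.

```python
import copy


def with_breakpoint(messages):
    """Hypothetical helper: return a copy with a breakpoint on the final block."""
    messages = copy.deepcopy(messages)
    last = messages[-1]
    # cache_control attaches to a content block, so expand plain strings first.
    if isinstance(last["content"], str):
        last["content"] = [{"type": "text", "text": last["content"]}]
    last["content"][-1]["cache_control"] = {"type": "ephemeral"}
    return messages


# Illustrative history containing one completed advisor call.
history = [
    {"role": "user", "content": "Plan the migration."},
    {
        "role": "assistant",
        "content": [
            {"type": "server_tool_use", "id": "srvtoolu_abc123", "name": "advisor", "input": {}},
            {
                "type": "advisor_tool_result",
                "tool_use_id": "srvtoolu_abc123",
                "content": {"type": "advisor_result", "text": "Migrate the schema first."},
            },
            {"type": "text", "text": "I will start with the schema."},
        ],
    },
    {"role": "user", "content": "Go ahead."},
]

request_messages = with_breakpoint(history)
```

Working on a copy keeps breakpoints from accumulating in the stored history as the conversation grows.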

### Advisor-side caching

Set `caching` on the tool definition to enable prompt caching for the advisor’s own transcript across calls within the same conversation:

<CodeGroup exclude="shell">
  ```python Python
  tools = [
      {
          "type": "advisor_20260301",
          "name": "advisor",
          "model": "claude-opus-5-6",
          "caching": {"type": "ephemeral", "ttl": "5m"},
      }
  ]
  ```

  ```typescript TypeScript
  import Anthropic from "@anthropic-ai/sdk";

  const tools: Anthropic.Beta.Messages.BetaToolUnion[] = [
    {
      type: "advisor_20260301",
      name: "advisor",
      model: "claude-opus-5-6",
      caching: { type: "ephemeral", ttl: "5m" }
    }
  ];
  ```

  ```csharp C#
  using Anthropic.Models.Beta.Messages;
  using Messages = Anthropic.Models.Messages;

  var tools = new BetaToolUnion[]
  {
      new BetaAdvisorTool20260301
      {
          Model = Messages::Model.ClaudeOpus5_6,
          Caching = new BetaCacheControlEphemeral { Ttl = Ttl.Ttl5m }
      }
  };
  ```

  ```go Go
  tools := []anthropic.BetaToolUnionParam{
  	{OfAdvisorTool20260301: &anthropic.BetaAdvisorTool20260301Param{
  		Model:   anthropic.ModelClaudeOpus5_6,
  		Caching: anthropic.BetaCacheControlEphemeralParam{TTL: anthropic.BetaCacheControlEphemeralTTLTTL5m},
  	}},
  }
  ```

  ```java Java
  import com.anthropic.models.beta.messages.BetaAdvisorTool20260301;
  import com.anthropic.models.beta.messages.BetaCacheControlEphemeral;
  import com.anthropic.models.beta.messages.BetaToolUnion;
  import com.anthropic.models.messages.Model;
  import java.util.List;

  List<BetaToolUnion> tools = List.of(
      BetaToolUnion.ofAdvisorTool20260301(BetaAdvisorTool20260301.builder()
          .model(Model.CLAUDE_OPUS_5_6)
          .caching(BetaCacheControlEphemeral.builder()
              .ttl(BetaCacheControlEphemeral.Ttl.TTL_5M)
              .build())
          .build()));
  ```

  ```php PHP
  use Anthropic\Messages\Model;

  $tools = [
      [
          'type' => 'advisor_20260301',
          'name' => 'advisor',
          'model' => Model::CLAUDE_OPUS_5_6,
          'caching' => ['type' => 'ephemeral', 'ttl' => '5m'],
      ],
  ];
  ```

  ```ruby Ruby
  require "anthropic"

  tools = [
    {
      type: "advisor_20260301",
      name: "advisor",
      model: Anthropic::Model::CLAUDE_OPUS_5_6,
      caching: { type: "ephemeral", ttl: "5m" }
    }
  ]
  ```

  ```rust Rust
  use anthropic::types::{
      beta::messages::{
          BetaAdvisorTool20260301, BetaCacheControlEphemeral, BetaCacheControlEphemeralTtl,
      },
      messages::Model,
  };

  #[tokio::main]
  async fn main() -> anthropic::Result<()> {
      let advisor = BetaAdvisorTool20260301::new(Model::ClaudeOpus5_6)
          .caching(BetaCacheControlEphemeral::new().ttl(BetaCacheControlEphemeralTtl::FiveMinutes));
      let tools = [advisor];
      Ok(())
  }
  ```
</CodeGroup>

The advisor’s prompt on the Nth call is the (N-1)th call’s prompt with one more segment appended, so the prefix is stable across calls. With `caching` enabled, each advisor call writes a cache entry, and the next call reads up to that point and pays only for the delta. You’ll see `cache_read_input_tokens` become non-zero on the second and later `advisor_message` iterations.
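
To confirm that advisor-side caching is working, you can check this field across a conversation. The sketch assumes you keep each response’s `usage` object as a dictionary, in order. The function name and token counts are hypothetical.

```python
def advisor_cache_misses(usages):
    """Hypothetical helper: return 1-based numbers of advisor calls with no cache read."""
    calls = [
        iteration
        for usage in usages
        for iteration in usage["iterations"]
        if iteration["type"] == "advisor_message"
    ]
    # The first call has no earlier entry to read, so it is never counted as a miss.
    return [
        number
        for number, call in enumerate(calls, start=1)
        if number > 1 and not call.get("cache_read_input_tokens")
    ]


# Invented counts: calls 1 and 3 read nothing from the cache, call 2 does.
usages = [
    {"iterations": [{"type": "advisor_message", "cache_read_input_tokens": 0}]},
    {"iterations": [{"type": "advisor_message", "cache_read_input_tokens": 5000}]},
    {"iterations": [{"type": "advisor_message", "cache_read_input_tokens": 0}]},
]
misses = advisor_cache_misses(usages)  # [3]
```

A reported miss can mean that the cache entry expired before the next call or that the advisor’s prefix changed between calls.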

**When to enable it:** When the advisor is called two or fewer times in a conversation, the cache writes cost more than the reads save. Caching breaks even at roughly three advisor calls and saves more with each additional call. Enable it for long agent loops, and keep it off for short tasks.

**Keep it consistent:** Set `caching` once and leave it unchanged for the whole conversation. Toggling it mid-conversation causes cache misses. Each toggle is also an edit to `tools`, which can make the next request return a 400 error. [Multi-turn conversations](https://platform.claude.com/docs/en/agents-and-tools/tool-use/advisor-tool#multi-turn-conversations) explains when this happens and what to set.
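
Both rules can be followed by deciding on `caching` once, when the conversation starts. In this sketch, `make_advisor_tool` and `expected_calls` are hypothetical names, and the estimate of how many advisor calls a task needs is assumed to come from your own application.

```python
CACHING_BREAK_EVEN_CALLS = 3  # approximate break-even point described above


def make_advisor_tool(expected_calls, model="claude-opus-5-6"):
    """Hypothetical helper: build the advisor tool definition for one conversation."""
    tool = {"type": "advisor_20260301", "name": "advisor", "model": model}
    if expected_calls >= CACHING_BREAK_EVEN_CALLS:
        tool["caching"] = {"type": "ephemeral", "ttl": "5m"}
    return tool


# Build the list once, then send this same value with every request.
tools = [make_advisor_tool(expected_calls=6)]
```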

<Warning>
  [`clear_thinking`](https://platform.claude.com/docs/en/build-with-claude/context-editing) with a `keep` value other than `"all"` shifts the advisor’s quoted transcript each turn, causing advisor-side cache misses. This raises cost only; advice quality is unaffected. When thinking is on and `clear_thinking` is not configured explicitly, Opus models before Claude Opus 4.5, Sonnet models before Claude Sonnet 4.6, and Haiku models through Claude Haiku 4.5 default to `keep: {type: "thinking_turns", value: 1}`, which triggers these misses. Claude Opus 4.5 and later Opus models, Claude Sonnet 4.6 and later Sonnet models, Claude Haiku 5.5, and Claude Fable and Claude Mythos models keep all turns by default. Set `keep: "all"` to keep the advisor cache stable.
</Warning>
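
As a sketch, the request fields for `keep: "all"` might look like this. The `context_management` and `edits` keys and the versioned type string `clear_thinking_20251015` are assumptions not stated on this page, so check them, along with any required beta header, against the context editing guide.

```python
# Assumption: field names and the version suffix follow the context editing guide.
context_management = {
    "edits": [
        {
            "type": "clear_thinking_20251015",
            # Keep every thinking turn so the advisor's quoted transcript is stable.
            "keep": "all",
        }
    ]
}
```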

## Combining with other tools

The advisor tool composes with other server-side and client-side tools. Add them all to the same `tools` array:

<CodeGroup exclude="shell">
  ```python Python
  tools = [
      {
          "type": "web_search_20250305",
          "name": "web_search",
          "max_uses": 5,
      },
      {
          "type": "advisor_20260301",
          "name": "advisor",
          "model": "claude-opus-5-6",
      },
      {
          "name": "run_bash",
          "description": "Run a bash command",
          "input_schema": {
              "type": "object",
              "properties": {"command": {"type": "string"}},
          },
      },
  ]
  ```

  ```typescript TypeScript
  import Anthropic from "@anthropic-ai/sdk";

  const tools: Anthropic.Beta.Messages.BetaToolUnion[] = [
    {
      type: "web_search_20250305",
      name: "web_search",
      max_uses: 5
    },
    {
      type: "advisor_20260301",
      name: "advisor",
      model: "claude-opus-5-6"
    },
    {
      name: "run_bash",
      description: "Run a bash command",
      input_schema: {
        type: "object",
        properties: { command: { type: "string" } }
      }
    }
  ];
  ```

  ```csharp C#
  using System.Collections.Generic;
  using System.Text.Json;
  using Anthropic.Models.Beta.Messages;
  using Messages = Anthropic.Models.Messages;

  var tools = new BetaToolUnion[]
  {
      new BetaWebSearchTool20250305 { MaxUses = 5 },
      new BetaAdvisorTool20260301 { Model = Messages::Model.ClaudeOpus5_6 },
      new BetaTool
      {
          Name = "run_bash",
          Description = "Run a bash command",
          InputSchema = new()
          {
              Properties = new Dictionary<string, JsonElement>
              {
                  ["command"] = JsonSerializer.SerializeToElement(new { type = "string" })
              }
          }
      }
  };
  ```

  ```go Go
  tools := []anthropic.BetaToolUnionParam{
  	{OfWebSearchTool20250305: &anthropic.BetaWebSearchTool20250305Param{
  		MaxUses: anthropic.Int(5),
  	}},
  	{OfAdvisorTool20260301: &anthropic.BetaAdvisorTool20260301Param{
  		Model: anthropic.ModelClaudeOpus5_6,
  	}},
  	{OfTool: &anthropic.BetaToolParam{
  		Name:        "run_bash",
  		Description: anthropic.String("Run a bash command"),
  		InputSchema: anthropic.BetaToolInputSchemaParam{
  			Properties: map[string]any{
  				"command": map[string]any{"type": "string"},
  			},
  		},
  	}},
  }
  ```

  ```java Java
  import com.anthropic.core.JsonValue;
  import com.anthropic.models.beta.messages.BetaAdvisorTool20260301;
  import com.anthropic.models.beta.messages.BetaTool;
  import com.anthropic.models.beta.messages.BetaToolUnion;
  import com.anthropic.models.beta.messages.BetaWebSearchTool20250305;
  import com.anthropic.models.messages.Model;
  import java.util.List;
  import java.util.Map;

  List<BetaToolUnion> tools = List.of(
      BetaToolUnion.ofWebSearchTool20250305(BetaWebSearchTool20250305.builder()
          .maxUses(5L)
          .build()),
      BetaToolUnion.ofAdvisorTool20260301(BetaAdvisorTool20260301.builder()
          .model(Model.CLAUDE_OPUS_5_6)
          .build()),
      BetaToolUnion.ofBetaTool(BetaTool.builder()
          .name("run_bash")
          .description("Run a bash command")
          .inputSchema(BetaTool.InputSchema.builder()
              .properties(JsonValue.from(Map.of(
                  "command", Map.of("type", "string"))))
              .build())
          .build()));
  ```

  ```php PHP
  use Anthropic\Messages\Model;

  $tools = [
      [
          'type' => 'web_search_20250305',
          'name' => 'web_search',
          'max_uses' => 5,
      ],
      [
          'type' => 'advisor_20260301',
          'name' => 'advisor',
          'model' => Model::CLAUDE_OPUS_5_6,
      ],
      [
          'name' => 'run_bash',
          'description' => 'Run a bash command',
          'input_schema' => [
              'type' => 'object',
              'properties' => ['command' => ['type' => 'string']],
          ],
      ],
  ];
  ```

  ```ruby Ruby
  require "anthropic"

  tools = [
    {
      type: "web_search_20250305",
      name: "web_search",
      max_uses: 5
    },
    {
      type: "advisor_20260301",
      name: "advisor",
      model: Anthropic::Model::CLAUDE_OPUS_5_6
    },
    {
      name: "run_bash",
      description: "Run a bash command",
      input_schema: {
        type: "object",
        properties: { command: { type: "string" } }
      }
    }
  ]
  ```

  ```rust Rust
  // cargo add anthropic schemars --features anthropic/schemars
  use anthropic::types::{
      beta::messages::{BetaAdvisorTool20260301, BetaTool, BetaToolUnion, BetaWebSearchTool20250305},
      messages::Model,
  };
  use schemars::JsonSchema;

  #[derive(JsonSchema)]
  struct RunBash {
      command: Option<String>,
  }

  #[tokio::main]
  async fn main() -> anthropic::Result<()> {
      let run_bash = BetaTool::for_type::<RunBash>("run_bash").description("Run a bash command");

      let tools: Vec<BetaToolUnion> = vec![
          BetaWebSearchTool20250305::new().max_uses(5).into(),
          BetaAdvisorTool20260301::new(Model::ClaudeOpus5_6).into(),
          run_bash.into(),
      ];
      Ok(())
  }
  ```
</CodeGroup>

The executor can search the web, call the advisor, and use your custom tools in the same turn. The advisor’s plan can inform which tools the executor uses next.

The following table summarizes how the advisor tool interacts with other API features:

| Feature | Interaction |
| ----- | ----- |
| [Batch processing](https://platform.claude.com/docs/en/build-with-claude/batch-processing) | Supported. `usage.iterations` is reported per item. |
| [Token counting](https://platform.claude.com/docs/en/build-with-claude/token-counting) | Returns the executor’s first-iteration input tokens only. For a rough advisor estimate, call `client.beta.messages.count_tokens()` (typescript: `client.beta.messages.countTokens()`; go, csharp: `client.Beta.Messages.CountTokens()`; java: `client.beta().messages().countTokens()`; php: `$client->beta->messages->countTokens()`; cli: `ant beta:messages count-tokens`; curl: `POST /v1/messages/count_tokens`; rust: `client.beta().messages().count_tokens()`) with `model` set to the advisor model and the same messages. |
| [Context editing](https://platform.claude.com/docs/en/build-with-claude/context-editing) | `clear_tool_uses` is not fully compatible with advisor tool blocks. For `clear_thinking`, see the warning in [Advisor-side caching](https://platform.claude.com/docs/en/agents-and-tools/tool-use/advisor-tool#advisor-side-caching). |
| `pause_turn` | If an advisor call is still pending and no client `tool_use` block in the same turn is awaiting your result, the response ends with `stop_reason: "pause_turn"` and a `server_tool_use` block that has no result. The advisor runs when you resume. If the executor also called one of your tools in that turn, the response ends with `stop_reason: "tool_use"` instead, and the pending advisor call runs at the start of your next request, after you send the `tool_result` blocks. See [Resuming a paused turn](https://platform.claude.com/docs/en/agents-and-tools/tool-use/advisor-tool#resuming-a-paused-turn), [Mixing server tools and client tools in one turn](https://platform.claude.com/docs/en/agents-and-tools/tool-use/server-tools#mixing-server-tools-and-client-tools-in-one-turn), and [The server-side loop and pause\_turn](https://platform.claude.com/docs/en/agents-and-tools/tool-use/server-tools#the-server-side-loop-and-pause-turn). |
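
The two stop reasons in the `pause_turn` row can be handled in one loop. This minimal sketch assumes two hypothetical callables: `send`, which makes the API request and returns the response as a dictionary, and `run_tool`, which executes one of your client tools and returns a string. The scripted responses stand in for real API calls.

```python
def run_until_done(send, run_tool, messages, max_requests=10):
    """Hypothetical agent loop that resumes paused turns and answers client tools."""
    for _ in range(max_requests):
        response = send(messages)
        # Send the content back unchanged, including any pending server_tool_use block.
        messages.append({"role": "assistant", "content": response["content"]})

        if response["stop_reason"] == "pause_turn":
            continue  # the pending advisor call runs when the turn resumes
        if response["stop_reason"] != "tool_use":
            return response

        # Answer client tool_use blocks only; server_tool_use blocks run on the server.
        results = [
            {
                "type": "tool_result",
                "tool_use_id": block["id"],
                "content": run_tool(block["name"], block["input"]),
            }
            for block in response["content"]
            if block["type"] == "tool_use"
        ]
        messages.append({"role": "user", "content": results})
    raise RuntimeError("request limit reached before the turn finished")


# Scripted stand-ins for API responses: paused, mixed tools, then finished.
advisor_call = {"type": "server_tool_use", "name": "advisor", "input": {}}
script = iter([
    {"stop_reason": "pause_turn", "content": [{**advisor_call, "id": "srv_1"}]},
    {
        "stop_reason": "tool_use",
        "content": [
            {**advisor_call, "id": "srv_2"},
            {"type": "tool_use", "id": "tu_1", "name": "run_bash", "input": {"command": "ls"}},
        ],
    },
    {"stop_reason": "end_turn", "content": [{"type": "text", "text": "Done."}]},
])

history = [{"role": "user", "content": "List the files."}]
final = run_until_done(lambda messages: next(script), lambda name, args: "ok", history)
```

The `max_requests` limit is a safeguard against a loop that never reaches a final stop reason.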

## Best practices

### Prompting for coding and agent tasks

The advisor tool ships with a built-in description that nudges the executor to call it near the start of complex tasks and when it hits difficulty. For research tasks, no additional prompting is typically needed.

On coding and agent tasks, the advisor improves result quality at similar cost when its guidance reduces total tool calls and conversation length. Two well-timed calls drive this improvement:

1. An early first advisor call, after a few exploratory reads are in the transcript.
2. For difficult tasks, a final advisor call after file writes and test outputs are in the transcript.

If your agent exposes other planner-like tools (for example, a todo list tool), prompt the model to call the advisor before those tools so the advisor’s plan feeds into them. The [suggested system prompt](https://platform.claude.com/docs/en/agents-and-tools/tool-use/advisor-tool#suggested-system-prompt-for-coding-tasks) reinforces the early-call pattern. Add a sentence of your own that names your planner tools and tells the executor to call the advisor before using them.

#### Suggested system prompt for coding tasks

Without system-prompt steering, the executor tends to under-call the advisor in some domains, particularly coding. If you want consistent advisor timing and around two to three calls per coding task, prepend the following blocks to your executor system prompt, ahead of any other sentences that mention the advisor.

Timing guidance:

```text wrap
You have access to an `advisor` tool backed by a stronger reviewer model. It takes NO parameters — when you call advisor(), your entire conversation history is automatically forwarded. They see the task, every tool call you've made, every result you've seen.

Call advisor BEFORE substantive work — before writing, before committing to an interpretation, before building on an assumption. If the task requires orientation first (finding files, fetching a source, seeing what's there), do that, then call advisor. Orientation is not substantive work. Writing, editing, and declaring an answer are.

Also call advisor:
- When you believe the task is complete. BEFORE this call, make your deliverable durable: write the file, save the result, commit the change. The advisor call takes time; if the session ends during it, a durable result persists and an unwritten one doesn't.
- When stuck — errors recurring, approach not converging, results that don't fit.
- When considering a change of approach.

On tasks longer than a few steps, call advisor at least once before committing to an approach and once before declaring done. On short reactive tasks where the next action is dictated by tool output you just read, you don't need to keep calling — the advisor adds most of its value on the first call, before the approach crystallizes.
```

How the executor should treat the advice (place directly after the timing block):

```text wrap
Give the advice serious weight. If you follow a step and it fails empirically, or you have primary-source evidence that contradicts a specific claim (the file says X, the paper states Y), adapt. A passing self-test is not evidence the advice is wrong — it's evidence your test doesn't check what the advice is checking.

If you've already retrieved data pointing one way and the advisor points another: don't silently switch. Surface the conflict in one more advisor call — "I found X, you suggest Y, which constraint breaks the tie?" The advisor saw your evidence but may have underweighted it; a reconcile call is cheaper than committing to the wrong branch.
```

#### Alternative system prompt for Haiku on coding workloads

Claude Haiku 4.5 applies the default advisor guidance conservatively. That keeps its call rate appropriately low on research and lookup workloads but gives up quality on coding workloads, where an early advisor consult is reliably worth its cost. On an internal coding benchmark, a close variant of the following block (the read-only carve-out in the Hard rule was added after measurement) raised Haiku pass rates by roughly 7.5 percentage points over the built-in default.

Use this block in place of the earlier timing and advice blocks when your Haiku executor runs predominantly coding or write-task workloads:

```text wrap
Consult a stronger reviewer who sees your full conversation transcript.

No parameters. When you call advisor(), your entire history (task, every tool call and result) is automatically forwarded. The advisor sees exactly what you've done.

Call advisor BEFORE substantive work -- before writing, before committing to an interpretation, before building on an assumption. If the task requires orientation first (finding files, fetching a source, seeing what's there), do that, then call advisor. Orientation is not substantive work. Writing, editing, and declaring an answer are.

Also call advisor:
- When you believe the task is complete. BEFORE this call, make your deliverable durable: write the file, save the result, commit the change. The advisor call takes time; if the session ends during it, a durable result persists and an unwritten one doesn't.
- When stuck -- errors recurring, approach not converging, results that don't fit.
- When considering a change of approach.

On tasks longer than a few steps, call advisor at least once before committing to an approach and once before declaring done. On short reactive tasks where the next action is dictated by tool output you just read, you don't need to keep calling -- the advisor adds most of its value on the first call, before the approach crystallizes.

Give the advice serious weight. If you follow a step and it fails empirically, or you have primary-source evidence that contradicts a specific claim (the file says X, the paper states Y), adapt. A passing self-test is not evidence the advice is wrong -- it's evidence your test doesn't check what the advice is checking.

If you've already retrieved data pointing one way and the advisor points another: don't silently switch. Surface the conflict in one more advisor call -- "I found X, you suggest Y, which constraint breaks the tie?" The advisor saw your evidence but may have underweighted it; a reconcile call is cheaper than committing to the wrong branch.

Call advisor for design, architecture, and risk questions where you won't touch a file. If your response would be analysis or a recommendation with no other tool calls, call advisor first -- that judgment call is exactly where a second opinion is highest-value.

Hard rule: your first write_file, edit_file, or state-changing bash call on a task must be preceded by an advisor call in the same or an earlier turn. Read-only orientation commands (ls, cat, grep, find) are not state-changing. This is a checkpoint, not a difficulty judgment. It applies to one-line edits too.
```

**Caveat:** On an internal browse-comprehension benchmark (n = 1,266), a close variant of this block cost roughly 4 percentage points of accuracy relative to the built-in default. If your workload mixes coding with substantial lookup or retrieval, stay with the [suggested blocks](https://platform.claude.com/docs/en/agents-and-tools/tool-use/advisor-tool#suggested-system-prompt-for-coding-tasks), or gate the swap on a workload-type signal you already compute.
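
Gating the swap might look like the following sketch. The three constants are placeholders for the prompt blocks in this section, and `build_system_prompt`, the `workload` labels, and the model-name check are hypothetical. Use whatever workload signal your application already computes.

```python
# Placeholders: paste in the full text of each prompt block.
TIMING_BLOCK = "<timing guidance block>"
ADVICE_BLOCK = "<how to treat the advice block>"
HAIKU_CODING_BLOCK = "<alternative Haiku block>"


def build_system_prompt(base_prompt, executor_model, workload):
    """Hypothetical helper: prepend the advisor guidance to your own prompt."""
    # Assumption: the executor's model ID identifies it as a Haiku model.
    if "haiku" in executor_model and workload == "coding":
        blocks = [HAIKU_CODING_BLOCK]  # replaces both suggested blocks
    else:
        blocks = [TIMING_BLOCK, ADVICE_BLOCK]  # advice goes directly after timing
    return "\n\n".join(blocks + [base_prompt])


system = build_system_prompt("You are a coding agent.", "claude-haiku-4-5-20251001", "coding")
```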

#### Increasing advisor calls on Opus executors

Opus executors typically call the advisor at an appropriate rate without additional prompting. If your Opus executor is under-calling on your workload, add the following checkpoint to your system prompt:

```text wrap
Call advisor for design, architecture, and risk questions where you won't touch a file. If your response would be analysis or a recommendation with no other tool calls, call advisor first. That judgment call is exactly where a second opinion is highest-value. (This does not apply to simple factual lookups or arithmetic; those you answer directly.)

Hard rule: your first write_file, edit_file, or state-changing bash call on a task must be preceded by an advisor call in the same or an earlier turn. Read-only orientation commands (ls, cat, grep, find) are not state-changing. This is a checkpoint, not a difficulty judgment. It applies to one-line edits too.
```

**Caveat:** In Anthropic’s testing, a close variant of this block (the read-only carve-out in the Hard rule was added after measurement) raised pass rates on under-calling tasks by roughly 7 to 10 percentage points but caused Opus to over-call on tasks whose first action needs no planning. The net effect was roughly flat on a mixed workload. Only add it if you have observed Opus skipping the advisor on tasks where a consult would have helped. Do not add it as a default.

#### Trimming advisor output length

Advisor output is the advisor’s largest cost driver, and the top-level `max_tokens` does not bound it. The advisor receives both your system prompt and your user messages as quoted context about the executor’s task, so instructions that address the advisor directly are followed much more reliably than third-person descriptions. The most effective placement Anthropic tested is a line in the user message:

```text wrap
(Advisor: please keep your guidance under 80 words. I need a focused starting point, not a comprehensive plan.)
```

Your agent framework can prepend this line to the user message once and leave it in place. The word limit is a soft constraint that the advisor can exceed, so ask for roughly 80 percent of your true ceiling.
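
For example, a true ceiling of 100 words leads to a request for 80. The following sketch derives the number and prepends the line; `with_brevity_request` and the sample task are hypothetical.

```python
def with_brevity_request(task, word_ceiling):
    """Hypothetical helper: prepend the advisor-directed line to the task text."""
    requested = word_ceiling * 4 // 5  # 80 percent of the ceiling, rounded down
    line = (
        f"(Advisor: please keep your guidance under {requested} words. "
        "I need a focused starting point, not a comprehensive plan.)"
    )
    return f"{line}\n\n{task}"


# Build the message once and keep it unchanged in the history.
first_message = {
    "role": "user",
    "content": with_brevity_request("Fix the failing test.", word_ceiling=100),
}
```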

<Note>
  In Anthropic’s testing, this line also increased how often the executor consulted the advisor, but the net effect was still lower total cost (more consults, each shorter).
</Note>

Pair this approach with the timing guidance in [Suggested system prompt for coding tasks](https://platform.claude.com/docs/en/agents-and-tools/tool-use/advisor-tool#suggested-system-prompt-for-coding-tasks) (or the [alternative Haiku block](https://platform.claude.com/docs/en/agents-and-tools/tool-use/advisor-tool#alternative-system-prompt-for-haiku-on-coding-workloads) if you swapped it in) for the strongest cost-versus-quality tradeoff. For a hard ceiling rather than a soft request, see [Capping advisor output](https://platform.claude.com/docs/en/agents-and-tools/tool-use/advisor-tool#capping-advisor-output).

### Capping advisor output

Set `max_tokens` on the tool definition to cap the advisor’s total output (thinking plus text) for each call:

<CodeGroup exclude="shell">
  ```python Python
  tools = [
      {
          "type": "advisor_20260301",
          "name": "advisor",
          "model": "claude-opus-5-6",
          "max_tokens": 2048,
      }
  ]
  ```

  ```typescript TypeScript
  import Anthropic from "@anthropic-ai/sdk";

  const tools: Anthropic.Beta.Messages.BetaToolUnion[] = [
    {
      type: "advisor_20260301",
      name: "advisor",
      model: "claude-opus-5-6",
      max_tokens: 2048
    }
  ];
  ```

  ```csharp C#
  using Anthropic.Models.Beta.Messages;
  using Messages = Anthropic.Models.Messages;

  var tools = new BetaToolUnion[]
  {
      new BetaAdvisorTool20260301
      {
          Model = Messages::Model.ClaudeOpus5_6,
          MaxTokens = 2048
      }
  };
  ```

  ```go Go
  tools := []anthropic.BetaToolUnionParam{
  	{OfAdvisorTool20260301: &anthropic.BetaAdvisorTool20260301Param{
  		Model:     anthropic.ModelClaudeOpus5_6,
  		MaxTokens: anthropic.Int(2048),
  	}},
  }
  ```

  ```java Java
  import com.anthropic.models.beta.messages.BetaAdvisorTool20260301;
  import com.anthropic.models.beta.messages.BetaToolUnion;
  import com.anthropic.models.messages.Model;
  import java.util.List;

  List<BetaToolUnion> tools = List.of(
      BetaToolUnion.ofAdvisorTool20260301(BetaAdvisorTool20260301.builder()
          .model(Model.CLAUDE_OPUS_5_6)
          .maxTokens(2048L)
          .build()));
  ```

  ```php PHP
  use Anthropic\Messages\Model;

  $tools = [
      [
          'type' => 'advisor_20260301',
          'name' => 'advisor',
          'model' => Model::CLAUDE_OPUS_5_6,
          'max_tokens' => 2048,
      ],
  ];
  ```

  ```ruby Ruby
  require "anthropic"

  tools = [
    {
      type: "advisor_20260301",
      name: "advisor",
      model: Anthropic::Model::CLAUDE_OPUS_5_6,
      max_tokens: 2048
    }
  ]
  ```

  ```rust Rust
  use anthropic::types::{beta::messages::BetaAdvisorTool20260301, messages::Model};

  #[tokio::main]
  async fn main() -> anthropic::Result<()> {
      let tools = [BetaAdvisorTool20260301::new(Model::ClaudeOpus5_6).max_tokens(2048)];
      Ok(())
  }
  ```
</CodeGroup>

The minimum value is 1024. Setting `max_tokens` above the advisor model’s own output cap returns a 400 error. The cap applies to each advisor call independently and is not shared across calls in the same request.
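
Because the cap is per call, the worst-case advisor output grows with the number of calls. This sketch computes that bound; `advisor_output_bound` is a hypothetical helper, and the call count is assumed to be a limit you enforce yourself.

```python
MIN_ADVISOR_MAX_TOKENS = 1024  # documented minimum for the tool's max_tokens


def advisor_output_bound(max_tokens, max_calls):
    """Hypothetical helper: upper bound on total advisor output tokens."""
    if max_tokens < MIN_ADVISOR_MAX_TOKENS:
        raise ValueError("advisor max_tokens must be at least 1024")
    # The cap is not shared, so each call can use the full amount.
    return max_tokens * max_calls


worst_case = advisor_output_bound(max_tokens=2048, max_calls=3)  # 6144
```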

The cap does more than truncate output. The server also passes the advisor its remaining-token budget, so the advisor shapes its response to fit.

**Recommended starting point:** `max_tokens: 2048`. In Anthropic’s testing on a hard reasoning benchmark (n = 40 for each configuration), this value reduced mean advisor output by roughly 7x compared with leaving the cap unset, with near-zero truncation and no detectable quality degradation. The minimum value of 1024 reduced output by roughly 10x but truncated around 10 percent of calls. Accuracy differences across all configurations were within noise at this sample size, so validate on your own workload.

| `max_tokens` | Mean advisor output tokens | Calls truncated |
| ----- | ----- | ----- |
| unset | \~4,200 to 5,900 | n/a |
| 2048 | \~630 to 840 | \~0% |
| 1024 | \~370 to 480 | \~10% |

Hard reasoning tasks elicit substantially longer advisor output than the [typical 1,400 to 1,800 tokens](https://platform.claude.com/docs/en/agents-and-tools/tool-use/advisor-tool#usage-and-billing) quoted earlier for lighter workloads. Use this table to size the savings ratio, not as a universal baseline for advisor output.

When the advisor hits the cap, the result block carries `stop_reason: "max_tokens"` on both [result variants](https://platform.claude.com/docs/en/agents-and-tools/tool-use/advisor-tool#result-variants), whichever advisor model you use. Use `stop_reason` to detect truncated advice and decide whether to raise the cap or let the executor proceed with partial guidance.

The API also appends `[Advisor output truncated at max_tokens=2048.]` (naming your cap) to the advice text, so the executor receives the truncation notice in its own context. With a plaintext `advisor_result`, your client sees that marker as well. Both signals appear only when you set `max_tokens` on the tool definition.

```json
{
  "type": "advisor_tool_result",
  "tool_use_id": "srvtoolu_abc123",
  "content": {
    "type": "advisor_redacted_result",
    "encrypted_content": "EqQBCkYIBRgCIiQ3YTAwMjY1Mi1mZjM5LTQ1NGUtODgxNC1kNjNjNTk1ZWI3Y...",
    "stop_reason": "max_tokens"
  }
}
```

Check `output_tokens` on the corresponding `advisor_message` entry in `usage.iterations` to see how close each call came to its cap.
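
The two signals can be combined into one report. This sketch assumes the response is a dictionary. The function name and sample values are hypothetical.

```python
RESULT_VARIANTS = {"advisor_result", "advisor_redacted_result"}


def advisor_cap_report(response, cap):
    """Hypothetical helper: show how much of the cap each advisor call used."""
    results = [
        block["content"]
        for block in response["content"]
        if block["type"] == "advisor_tool_result"
        and block["content"]["type"] in RESULT_VARIANTS
    ]
    calls = [
        iteration
        for iteration in response["usage"]["iterations"]
        if iteration["type"] == "advisor_message"
    ]
    return {
        "fraction_of_cap": [call["output_tokens"] / cap for call in calls],
        "truncated": [result.get("stop_reason") == "max_tokens" for result in results],
    }


# Invented response with one truncated advisor call.
response = {
    "content": [
        {
            "type": "advisor_tool_result",
            "content": {"type": "advisor_redacted_result", "stop_reason": "max_tokens"},
        }
    ],
    "usage": {"iterations": [{"type": "advisor_message", "output_tokens": 2048}]},
}
report = advisor_cap_report(response, cap=2048)
```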

Compared with the [prompt-based approach](https://platform.claude.com/docs/en/agents-and-tools/tool-use/advisor-tool#trimming-advisor-output-length), `max_tokens` is a hard ceiling rather than a soft request. Use `max_tokens` when you need a guaranteed bound for cost or latency. Use the prompt-based approach (or both together) when you want to bias toward brevity without risking a mid-thought cut.

### Pairing with effort settings

Lower [effort](https://platform.claude.com/docs/en/build-with-claude/effort) can make the executor [call the advisor less often](https://platform.claude.com/docs/en/about-claude/models/optimizing-for-cost-and-intelligence#advisor-strategy-escalate-hard-decisions). Compare effort levels on your own models and workload, with and without the advisor.
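
One way to set up that comparison is to generate a request configuration for each combination. In this sketch, effort is set with the `output_config.effort` field, and the model pair is only an example.

```python
from itertools import product

ADVISOR_TOOL = {"type": "advisor_20260301", "name": "advisor", "model": "claude-opus-5-6"}
EFFORT_LEVELS = ("low", "medium", "high")  # three of the five levels Claude Sonnet 5.6 supports

# One configuration for each effort level, with and without the advisor.
configs = [
    {
        "model": "claude-sonnet-5-6",  # example executor
        "output_config": {"effort": effort},
        "tools": [ADVISOR_TOOL] if use_advisor else [],
    }
    for effort, use_advisor in product(EFFORT_LEVELS, (True, False))
]
```

Run the same task set under each configuration and record quality, cost, and the number of `advisor_message` iterations.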

### Cost control

* For conversation-level budgets, count advisor calls client-side. When you reach your cap, remove the advisor tool from `tools`. You do not need to strip `advisor_tool_result` blocks from your message history. If you send earlier thinking blocks back, removing the tool can return a 400 error. To avoid it, set `prefix_mismatch_behavior` to `"drop_block"`, as [Multi-turn conversations](https://platform.claude.com/docs/en/agents-and-tools/tool-use/advisor-tool#multi-turn-conversations) explains.
* Enable `caching` only for conversations where you expect three or more advisor calls.
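
A conversation-level budget can be sketched as a small counter. `AdvisorBudget` and its methods are hypothetical, and the sketch assumes that counting `advisor_message` iterations is an adequate measure of advisor calls. It does not set `prefix_mismatch_behavior`, which you still need to handle if you send earlier thinking blocks back.

```python
class AdvisorBudget:
    """Hypothetical client-side cap on advisor calls for one conversation."""

    def __init__(self, max_calls):
        self.max_calls = max_calls
        self.calls = 0

    def record(self, usage):
        # Call this with the usage object from every response.
        self.calls += sum(
            1 for iteration in usage["iterations"] if iteration["type"] == "advisor_message"
        )

    def tools_for_next_request(self, tools):
        if self.calls < self.max_calls:
            return tools
        # Drop only the tool definition; the message history stays unchanged.
        return [tool for tool in tools if tool.get("type") != "advisor_20260301"]


tools = [
    {"type": "advisor_20260301", "name": "advisor", "model": "claude-opus-5-6"},
    {"type": "web_search_20250305", "name": "web_search"},
]
budget = AdvisorBudget(max_calls=1)
budget.record({"iterations": [{"type": "message"}, {"type": "advisor_message"}]})
next_tools = budget.tools_for_next_request(tools)
```

The check runs between requests, so a single request that makes several advisor calls can still overshoot the cap.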

## Model compatibility

The executor model (the top-level `model` field) and the advisor model (the `model` field inside the tool definition) must form a valid pair. Otherwise, the API returns a `400 invalid_request_error` that names the pair.
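
If models are configurable in your application, a pre-flight check can catch an invalid pair before you send a request. This sketch uses a hypothetical `is_supported_pair` helper and a partial table copied from two of the lists in this section. The API remains the source of truth.

```python
# Partial, hand-maintained copy of the compatibility lists; extend as needed.
SUPPORTED_ADVISORS = {
    "claude-fable-5-2": {"claude-mythos-5-2", "claude-fable-5-2"},
    "claude-opus-5-6": {
        "claude-mythos-5-2", "claude-fable-5-2",
        "claude-mythos-5-1", "claude-fable-5-1",
        "claude-mythos-5", "claude-fable-5",
        "claude-opus-5-6", "claude-opus-5-5", "claude-opus-5",
    },
}


def is_supported_pair(executor, advisor):
    """Hypothetical helper: True or False if known, None if the executor is not listed."""
    advisors = SUPPORTED_ADVISORS.get(executor)
    return None if advisors is None else advisor in advisors
```

Returning `None` for unlisted executors lets the request proceed, so an outdated local table does not block a newly added executor model.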

In general, the advisor must be at least as capable as both the executor and Claude Sonnet 4.6. Look up your executor model to see exactly which advisors it accepts:

**[Claude Fable 5.2](https://platform.claude.com/docs/en/models/fable-5-2/overview) & [Claude Mythos 5.2](https://platform.claude.com/docs/en/models/mythos-5-2/overview)** — *For demanding reasoning and long-horizon agentic work*

**Supported advisor models**

* [Claude Mythos 5.2](https://platform.claude.com/docs/en/models/mythos-5-2/overview) (claude-mythos-5-2)
* [Claude Fable 5.2](https://platform.claude.com/docs/en/models/fable-5-2/overview) (claude-fable-5-2)

**[Claude Opus 5.6](https://platform.claude.com/docs/en/models/opus-5-6/overview)** — *For long-running agentic coding and knowledge work*

**Supported advisor models**

* [Claude Mythos 5.2](https://platform.claude.com/docs/en/models/mythos-5-2/overview) (claude-mythos-5-2)
* [Claude Fable 5.2](https://platform.claude.com/docs/en/models/fable-5-2/overview) (claude-fable-5-2)
* [Claude Mythos 5.1](https://platform.claude.com/docs/en/models/mythos-5-1/overview) (claude-mythos-5-1)
* [Claude Fable 5.1](https://platform.claude.com/docs/en/models/fable-5-1/overview) (claude-fable-5-1)
* [Claude Mythos 5](https://platform.claude.com/docs/en/models/mythos-5/overview) (claude-mythos-5)
* [Claude Fable 5](https://platform.claude.com/docs/en/models/fable-5/overview) (claude-fable-5)
* [Claude Opus 5.6](https://platform.claude.com/docs/en/models/opus-5-6/overview) (claude-opus-5-6)
* [Claude Opus 5.5](https://platform.claude.com/docs/en/models/opus-5-5/overview) (claude-opus-5-5)
* [Claude Opus 5](https://platform.claude.com/docs/en/models/opus-5/overview) (claude-opus-5)

**[Claude Sonnet 5.6](https://platform.claude.com/docs/en/models/sonnet-5-6/overview)** — *The best combination of speed and intelligence*

**Supported advisor models**

* [Claude Mythos 5.2](https://platform.claude.com/docs/en/models/mythos-5-2/overview) (claude-mythos-5-2)
* [Claude Fable 5.2](https://platform.claude.com/docs/en/models/fable-5-2/overview) (claude-fable-5-2)
* [Claude Mythos 5.1](https://platform.claude.com/docs/en/models/mythos-5-1/overview) (claude-mythos-5-1)
* [Claude Fable 5.1](https://platform.claude.com/docs/en/models/fable-5-1/overview) (claude-fable-5-1)
* [Claude Mythos 5](https://platform.claude.com/docs/en/models/mythos-5/overview) (claude-mythos-5)
* [Claude Fable 5](https://platform.claude.com/docs/en/models/fable-5/overview) (claude-fable-5)
* [Claude Opus 5.6](https://platform.claude.com/docs/en/models/opus-5-6/overview) (claude-opus-5-6)
* [Claude Opus 5.5](https://platform.claude.com/docs/en/models/opus-5-5/overview) (claude-opus-5-5)
* [Claude Opus 5](https://platform.claude.com/docs/en/models/opus-5/overview) (claude-opus-5)
* [Claude Sonnet 5.6](https://platform.claude.com/docs/en/models/sonnet-5-6/overview) (claude-sonnet-5-6)

**[Claude Haiku 5.5](https://platform.claude.com/docs/en/models/haiku-5-5/overview)**: *For high-volume, latency-sensitive tasks such as classification, extraction, and routing*

**Supported advisor models**

* [Claude Mythos 5.2](https://platform.claude.com/docs/en/models/mythos-5-2/overview) (claude-mythos-5-2)
* [Claude Fable 5.2](https://platform.claude.com/docs/en/models/fable-5-2/overview) (claude-fable-5-2)
* [Claude Mythos 5.1](https://platform.claude.com/docs/en/models/mythos-5-1/overview) (claude-mythos-5-1)
* [Claude Fable 5.1](https://platform.claude.com/docs/en/models/fable-5-1/overview) (claude-fable-5-1)
* [Claude Mythos 5](https://platform.claude.com/docs/en/models/mythos-5/overview) (claude-mythos-5)
* [Claude Fable 5](https://platform.claude.com/docs/en/models/fable-5/overview) (claude-fable-5)
* [Claude Opus 5.6](https://platform.claude.com/docs/en/models/opus-5-6/overview) (claude-opus-5-6)
* [Claude Opus 5.5](https://platform.claude.com/docs/en/models/opus-5-5/overview) (claude-opus-5-5)
* [Claude Opus 5](https://platform.claude.com/docs/en/models/opus-5/overview) (claude-opus-5)
* [Claude Opus 4.8](https://platform.claude.com/docs/en/models/opus-4-8/overview) (claude-opus-4-8)
* [Claude Opus 4.7](https://platform.claude.com/docs/en/models/opus-4-7/overview) (claude-opus-4-7)
* [Claude Sonnet 5.6](https://platform.claude.com/docs/en/models/sonnet-5-6/overview) (claude-sonnet-5-6)
* [Claude Sonnet 5.5](https://platform.claude.com/docs/en/models/sonnet-5-5/overview) (claude-sonnet-5-5)
* [Claude Sonnet 5](https://platform.claude.com/docs/en/models/sonnet-5/overview) (claude-sonnet-5)
* [Claude Haiku 5.5](https://platform.claude.com/docs/en/models/haiku-5-5/overview) (claude-haiku-5-5)

**[Claude Fable 5.1](https://platform.claude.com/docs/en/models/fable-5-1/overview) & [Claude Mythos 5.1](https://platform.claude.com/docs/en/models/mythos-5-1/overview)**

**Supported advisor models**

* [Claude Mythos 5.2](https://platform.claude.com/docs/en/models/mythos-5-2/overview) (claude-mythos-5-2)
* [Claude Fable 5.2](https://platform.claude.com/docs/en/models/fable-5-2/overview) (claude-fable-5-2)
* [Claude Mythos 5.1](https://platform.claude.com/docs/en/models/mythos-5-1/overview) (claude-mythos-5-1)
* [Claude Fable 5.1](https://platform.claude.com/docs/en/models/fable-5-1/overview) (claude-fable-5-1)

**[Claude Fable 5](https://platform.claude.com/docs/en/models/fable-5/overview) & [Claude Mythos 5](https://platform.claude.com/docs/en/models/mythos-5/overview)**

**Supported advisor models**

* [Claude Mythos 5.2](https://platform.claude.com/docs/en/models/mythos-5-2/overview) (claude-mythos-5-2)
* [Claude Fable 5.2](https://platform.claude.com/docs/en/models/fable-5-2/overview) (claude-fable-5-2)
* [Claude Mythos 5.1](https://platform.claude.com/docs/en/models/mythos-5-1/overview) (claude-mythos-5-1)
* [Claude Fable 5.1](https://platform.claude.com/docs/en/models/fable-5-1/overview) (claude-fable-5-1)
* [Claude Mythos 5](https://platform.claude.com/docs/en/models/mythos-5/overview) (claude-mythos-5)
* [Claude Fable 5](https://platform.claude.com/docs/en/models/fable-5/overview) (claude-fable-5)
* [Claude Opus 5.6](https://platform.claude.com/docs/en/models/opus-5-6/overview) (claude-opus-5-6)
* [Claude Opus 5.5](https://platform.claude.com/docs/en/models/opus-5-5/overview) (claude-opus-5-5)
* [Claude Opus 5](https://platform.claude.com/docs/en/models/opus-5/overview) (claude-opus-5)

**[Claude Opus 5.5](https://platform.claude.com/docs/en/models/opus-5-5/overview)**

**Supported advisor models**

* [Claude Mythos 5.2](https://platform.claude.com/docs/en/models/mythos-5-2/overview) (claude-mythos-5-2)
* [Claude Fable 5.2](https://platform.claude.com/docs/en/models/fable-5-2/overview) (claude-fable-5-2)
* [Claude Mythos 5.1](https://platform.claude.com/docs/en/models/mythos-5-1/overview) (claude-mythos-5-1)
* [Claude Fable 5.1](https://platform.claude.com/docs/en/models/fable-5-1/overview) (claude-fable-5-1)
* [Claude Mythos 5](https://platform.claude.com/docs/en/models/mythos-5/overview) (claude-mythos-5)
* [Claude Fable 5](https://platform.claude.com/docs/en/models/fable-5/overview) (claude-fable-5)
* [Claude Opus 5.6](https://platform.claude.com/docs/en/models/opus-5-6/overview) (claude-opus-5-6)
* [Claude Opus 5.5](https://platform.claude.com/docs/en/models/opus-5-5/overview) (claude-opus-5-5)
* [Claude Opus 5](https://platform.claude.com/docs/en/models/opus-5/overview) (claude-opus-5)

**[Claude Opus 5](https://platform.claude.com/docs/en/models/opus-5/overview)**

**Supported advisor models**

* [Claude Mythos 5.2](https://platform.claude.com/docs/en/models/mythos-5-2/overview) (claude-mythos-5-2)
* [Claude Fable 5.2](https://platform.claude.com/docs/en/models/fable-5-2/overview) (claude-fable-5-2)
* [Claude Mythos 5.1](https://platform.claude.com/docs/en/models/mythos-5-1/overview) (claude-mythos-5-1)
* [Claude Fable 5.1](https://platform.claude.com/docs/en/models/fable-5-1/overview) (claude-fable-5-1)
* [Claude Mythos 5](https://platform.claude.com/docs/en/models/mythos-5/overview) (claude-mythos-5)
* [Claude Fable 5](https://platform.claude.com/docs/en/models/fable-5/overview) (claude-fable-5)
* [Claude Opus 5.6](https://platform.claude.com/docs/en/models/opus-5-6/overview) (claude-opus-5-6)
* [Claude Opus 5.5](https://platform.claude.com/docs/en/models/opus-5-5/overview) (claude-opus-5-5)
* [Claude Opus 5](https://platform.claude.com/docs/en/models/opus-5/overview) (claude-opus-5)

**[Claude Opus 4.8](https://platform.claude.com/docs/en/models/opus-4-8/overview)**

**Supported advisor models**

* [Claude Mythos 5.2](https://platform.claude.com/docs/en/models/mythos-5-2/overview) (claude-mythos-5-2)
* [Claude Fable 5.2](https://platform.claude.com/docs/en/models/fable-5-2/overview) (claude-fable-5-2)
* [Claude Mythos 5.1](https://platform.claude.com/docs/en/models/mythos-5-1/overview) (claude-mythos-5-1)
* [Claude Fable 5.1](https://platform.claude.com/docs/en/models/fable-5-1/overview) (claude-fable-5-1)
* [Claude Mythos 5](https://platform.claude.com/docs/en/models/mythos-5/overview) (claude-mythos-5)
* [Claude Fable 5](https://platform.claude.com/docs/en/models/fable-5/overview) (claude-fable-5)
* [Claude Opus 5.6](https://platform.claude.com/docs/en/models/opus-5-6/overview) (claude-opus-5-6)
* [Claude Opus 5.5](https://platform.claude.com/docs/en/models/opus-5-5/overview) (claude-opus-5-5)
* [Claude Opus 5](https://platform.claude.com/docs/en/models/opus-5/overview) (claude-opus-5)
* [Claude Opus 4.8](https://platform.claude.com/docs/en/models/opus-4-8/overview) (claude-opus-4-8)
* [Claude Opus 4.7](https://platform.claude.com/docs/en/models/opus-4-7/overview) (claude-opus-4-7)
* [Claude Sonnet 5.6](https://platform.claude.com/docs/en/models/sonnet-5-6/overview) (claude-sonnet-5-6)
* [Claude Sonnet 5.5](https://platform.claude.com/docs/en/models/sonnet-5-5/overview) (claude-sonnet-5-5)

**[Claude Opus 4.7](https://platform.claude.com/docs/en/models/opus-4-7/overview)**

**Supported advisor models**

* [Claude Mythos 5.2](https://platform.claude.com/docs/en/models/mythos-5-2/overview) (claude-mythos-5-2)
* [Claude Fable 5.2](https://platform.claude.com/docs/en/models/fable-5-2/overview) (claude-fable-5-2)
* [Claude Mythos 5.1](https://platform.claude.com/docs/en/models/mythos-5-1/overview) (claude-mythos-5-1)
* [Claude Fable 5.1](https://platform.claude.com/docs/en/models/fable-5-1/overview) (claude-fable-5-1)
* [Claude Mythos 5](https://platform.claude.com/docs/en/models/mythos-5/overview) (claude-mythos-5)
* [Claude Fable 5](https://platform.claude.com/docs/en/models/fable-5/overview) (claude-fable-5)
* [Claude Opus 5.6](https://platform.claude.com/docs/en/models/opus-5-6/overview) (claude-opus-5-6)
* [Claude Opus 5.5](https://platform.claude.com/docs/en/models/opus-5-5/overview) (claude-opus-5-5)
* [Claude Opus 5](https://platform.claude.com/docs/en/models/opus-5/overview) (claude-opus-5)
* [Claude Opus 4.8](https://platform.claude.com/docs/en/models/opus-4-8/overview) (claude-opus-4-8)
* [Claude Opus 4.7](https://platform.claude.com/docs/en/models/opus-4-7/overview) (claude-opus-4-7)
* [Claude Sonnet 5.6](https://platform.claude.com/docs/en/models/sonnet-5-6/overview) (claude-sonnet-5-6)
* [Claude Sonnet 5.5](https://platform.claude.com/docs/en/models/sonnet-5-5/overview) (claude-sonnet-5-5)

**[Claude Opus 4.6](https://platform.claude.com/docs/en/models/opus-4-6/overview)**

**Supported advisor models**

* [Claude Mythos 5.2](https://platform.claude.com/docs/en/models/mythos-5-2/overview) (claude-mythos-5-2)
* [Claude Fable 5.2](https://platform.claude.com/docs/en/models/fable-5-2/overview) (claude-fable-5-2)
* [Claude Mythos 5.1](https://platform.claude.com/docs/en/models/mythos-5-1/overview) (claude-mythos-5-1)
* [Claude Fable 5.1](https://platform.claude.com/docs/en/models/fable-5-1/overview) (claude-fable-5-1)
* [Claude Mythos 5](https://platform.claude.com/docs/en/models/mythos-5/overview) (claude-mythos-5)
* [Claude Fable 5](https://platform.claude.com/docs/en/models/fable-5/overview) (claude-fable-5)
* [Claude Opus 5.6](https://platform.claude.com/docs/en/models/opus-5-6/overview) (claude-opus-5-6)
* [Claude Opus 5.5](https://platform.claude.com/docs/en/models/opus-5-5/overview) (claude-opus-5-5)
* [Claude Opus 5](https://platform.claude.com/docs/en/models/opus-5/overview) (claude-opus-5)
* [Claude Opus 4.8](https://platform.claude.com/docs/en/models/opus-4-8/overview) (claude-opus-4-8)
* [Claude Opus 4.7](https://platform.claude.com/docs/en/models/opus-4-7/overview) (claude-opus-4-7)
* [Claude Opus 4.6](https://platform.claude.com/docs/en/models/opus-4-6/overview) (claude-opus-4-6)
* [Claude Sonnet 5.6](https://platform.claude.com/docs/en/models/sonnet-5-6/overview) (claude-sonnet-5-6)
* [Claude Sonnet 5.5](https://platform.claude.com/docs/en/models/sonnet-5-5/overview) (claude-sonnet-5-5)
* [Claude Sonnet 5](https://platform.claude.com/docs/en/models/sonnet-5/overview) (claude-sonnet-5)
* [Claude Haiku 5.5](https://platform.claude.com/docs/en/models/haiku-5-5/overview) (claude-haiku-5-5)

**[Claude Sonnet 5.5](https://platform.claude.com/docs/en/models/sonnet-5-5/overview)**

**Supported advisor models**

* [Claude Mythos 5.2](https://platform.claude.com/docs/en/models/mythos-5-2/overview) (claude-mythos-5-2)
* [Claude Fable 5.2](https://platform.claude.com/docs/en/models/fable-5-2/overview) (claude-fable-5-2)
* [Claude Mythos 5.1](https://platform.claude.com/docs/en/models/mythos-5-1/overview) (claude-mythos-5-1)
* [Claude Fable 5.1](https://platform.claude.com/docs/en/models/fable-5-1/overview) (claude-fable-5-1)
* [Claude Mythos 5](https://platform.claude.com/docs/en/models/mythos-5/overview) (claude-mythos-5)
* [Claude Fable 5](https://platform.claude.com/docs/en/models/fable-5/overview) (claude-fable-5)
* [Claude Opus 5.6](https://platform.claude.com/docs/en/models/opus-5-6/overview) (claude-opus-5-6)
* [Claude Opus 5.5](https://platform.claude.com/docs/en/models/opus-5-5/overview) (claude-opus-5-5)
* [Claude Opus 5](https://platform.claude.com/docs/en/models/opus-5/overview) (claude-opus-5)
* [Claude Sonnet 5.6](https://platform.claude.com/docs/en/models/sonnet-5-6/overview) (claude-sonnet-5-6)
* [Claude Sonnet 5.5](https://platform.claude.com/docs/en/models/sonnet-5-5/overview) (claude-sonnet-5-5)

**[Claude Sonnet 5](https://platform.claude.com/docs/en/models/sonnet-5/overview)**

**Supported advisor models**

* [Claude Mythos 5.2](https://platform.claude.com/docs/en/models/mythos-5-2/overview) (claude-mythos-5-2)
* [Claude Fable 5.2](https://platform.claude.com/docs/en/models/fable-5-2/overview) (claude-fable-5-2)
* [Claude Mythos 5.1](https://platform.claude.com/docs/en/models/mythos-5-1/overview) (claude-mythos-5-1)
* [Claude Fable 5.1](https://platform.claude.com/docs/en/models/fable-5-1/overview) (claude-fable-5-1)
* [Claude Mythos 5](https://platform.claude.com/docs/en/models/mythos-5/overview) (claude-mythos-5)
* [Claude Fable 5](https://platform.claude.com/docs/en/models/fable-5/overview) (claude-fable-5)
* [Claude Opus 5.6](https://platform.claude.com/docs/en/models/opus-5-6/overview) (claude-opus-5-6)
* [Claude Opus 5.5](https://platform.claude.com/docs/en/models/opus-5-5/overview) (claude-opus-5-5)
* [Claude Opus 5](https://platform.claude.com/docs/en/models/opus-5/overview) (claude-opus-5)
* [Claude Opus 4.8](https://platform.claude.com/docs/en/models/opus-4-8/overview) (claude-opus-4-8)
* [Claude Opus 4.7](https://platform.claude.com/docs/en/models/opus-4-7/overview) (claude-opus-4-7)
* [Claude Sonnet 5.6](https://platform.claude.com/docs/en/models/sonnet-5-6/overview) (claude-sonnet-5-6)
* [Claude Sonnet 5.5](https://platform.claude.com/docs/en/models/sonnet-5-5/overview) (claude-sonnet-5-5)
* [Claude Sonnet 5](https://platform.claude.com/docs/en/models/sonnet-5/overview) (claude-sonnet-5)
* [Claude Haiku 5.5](https://platform.claude.com/docs/en/models/haiku-5-5/overview) (claude-haiku-5-5)

**[Claude Sonnet 4.6](https://platform.claude.com/docs/en/models/sonnet-4-6/overview)**

**Supported advisor models**

* [Claude Mythos 5.2](https://platform.claude.com/docs/en/models/mythos-5-2/overview) (claude-mythos-5-2)
* [Claude Fable 5.2](https://platform.claude.com/docs/en/models/fable-5-2/overview) (claude-fable-5-2)
* [Claude Mythos 5.1](https://platform.claude.com/docs/en/models/mythos-5-1/overview) (claude-mythos-5-1)
* [Claude Fable 5.1](https://platform.claude.com/docs/en/models/fable-5-1/overview) (claude-fable-5-1)
* [Claude Mythos 5](https://platform.claude.com/docs/en/models/mythos-5/overview) (claude-mythos-5)
* [Claude Fable 5](https://platform.claude.com/docs/en/models/fable-5/overview) (claude-fable-5)
* [Claude Opus 5.6](https://platform.claude.com/docs/en/models/opus-5-6/overview) (claude-opus-5-6)
* [Claude Opus 5.5](https://platform.claude.com/docs/en/models/opus-5-5/overview) (claude-opus-5-5)
* [Claude Opus 5](https://platform.claude.com/docs/en/models/opus-5/overview) (claude-opus-5)
* [Claude Opus 4.8](https://platform.claude.com/docs/en/models/opus-4-8/overview) (claude-opus-4-8)
* [Claude Opus 4.7](https://platform.claude.com/docs/en/models/opus-4-7/overview) (claude-opus-4-7)
* [Claude Opus 4.6](https://platform.claude.com/docs/en/models/opus-4-6/overview) (claude-opus-4-6)
* [Claude Sonnet 5.6](https://platform.claude.com/docs/en/models/sonnet-5-6/overview) (claude-sonnet-5-6)
* [Claude Sonnet 5.5](https://platform.claude.com/docs/en/models/sonnet-5-5/overview) (claude-sonnet-5-5)
* [Claude Sonnet 5](https://platform.claude.com/docs/en/models/sonnet-5/overview) (claude-sonnet-5)
* [Claude Sonnet 4.6](https://platform.claude.com/docs/en/models/sonnet-4-6/overview) (claude-sonnet-4-6)
* [Claude Haiku 5.5](https://platform.claude.com/docs/en/models/haiku-5-5/overview) (claude-haiku-5-5)

**[Claude Haiku 4.5](https://platform.claude.com/docs/en/models/haiku-4-5/overview)**

**Supported advisor models**

* [Claude Mythos 5.2](https://platform.claude.com/docs/en/models/mythos-5-2/overview) (claude-mythos-5-2)
* [Claude Fable 5.2](https://platform.claude.com/docs/en/models/fable-5-2/overview) (claude-fable-5-2)
* [Claude Mythos 5.1](https://platform.claude.com/docs/en/models/mythos-5-1/overview) (claude-mythos-5-1)
* [Claude Fable 5.1](https://platform.claude.com/docs/en/models/fable-5-1/overview) (claude-fable-5-1)
* [Claude Mythos 5](https://platform.claude.com/docs/en/models/mythos-5/overview) (claude-mythos-5)
* [Claude Fable 5](https://platform.claude.com/docs/en/models/fable-5/overview) (claude-fable-5)
* [Claude Opus 5.6](https://platform.claude.com/docs/en/models/opus-5-6/overview) (claude-opus-5-6)
* [Claude Opus 5.5](https://platform.claude.com/docs/en/models/opus-5-5/overview) (claude-opus-5-5)
* [Claude Opus 5](https://platform.claude.com/docs/en/models/opus-5/overview) (claude-opus-5)
* [Claude Opus 4.8](https://platform.claude.com/docs/en/models/opus-4-8/overview) (claude-opus-4-8)
* [Claude Opus 4.7](https://platform.claude.com/docs/en/models/opus-4-7/overview) (claude-opus-4-7)
* [Claude Opus 4.6](https://platform.claude.com/docs/en/models/opus-4-6/overview) (claude-opus-4-6)
* [Claude Sonnet 5.6](https://platform.claude.com/docs/en/models/sonnet-5-6/overview) (claude-sonnet-5-6)
* [Claude Sonnet 5.5](https://platform.claude.com/docs/en/models/sonnet-5-5/overview) (claude-sonnet-5-5)
* [Claude Sonnet 5](https://platform.claude.com/docs/en/models/sonnet-5/overview) (claude-sonnet-5)
* [Claude Sonnet 4.6](https://platform.claude.com/docs/en/models/sonnet-4-6/overview) (claude-sonnet-4-6)
* [Claude Haiku 5.5](https://platform.claude.com/docs/en/models/haiku-5-5/overview) (claude-haiku-5-5)
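
If your application picks models at runtime, you can check a pairing against the lists above before sending a request. The following is a minimal sketch that copies the lists for four executors by hand. The names `SUPPORTED_ADVISORS` and `is_supported_pair` are hypothetical and aren’t part of any SDK.

```python
# Advisors listed for Claude Opus 5.5, reused below as a shared base set.
OPUS_5_5_ADVISORS = frozenset({
    "claude-mythos-5-2", "claude-fable-5-2",
    "claude-mythos-5-1", "claude-fable-5-1",
    "claude-mythos-5", "claude-fable-5",
    "claude-opus-5-6", "claude-opus-5-5", "claude-opus-5",
})

# Hypothetical lookup table: executor model ID -> listed advisor model IDs.
# Only a subset of executors is included; extend it from the lists as needed.
SUPPORTED_ADVISORS = {
    "claude-fable-5-1": frozenset({
        "claude-mythos-5-2", "claude-fable-5-2",
        "claude-mythos-5-1", "claude-fable-5-1",
    }),
    "claude-opus-5-5": OPUS_5_5_ADVISORS,
    "claude-sonnet-5-6": OPUS_5_5_ADVISORS | {"claude-sonnet-5-6"},
    "claude-sonnet-5-5": OPUS_5_5_ADVISORS | {"claude-sonnet-5-6", "claude-sonnet-5-5"},
}


def is_supported_pair(executor: str, advisor: str) -> bool:
    """Hypothetical helper: return True if `advisor` is listed for `executor`."""
    if executor not in SUPPORTED_ADVISORS:
        # Fail loudly so a missing table entry isn't mistaken for "unsupported".
        raise ValueError(f"No compatibility entry for executor: {executor}")
    return advisor in SUPPORTED_ADVISORS[executor]


print(is_supported_pair("claude-sonnet-5-5", "claude-sonnet-5-6"))  # True
print(is_supported_pair("claude-sonnet-5-6", "claude-sonnet-5-5"))  # False
```

The table is keyed by executor because the relationship isn’t symmetric: Claude Sonnet 5.6 is listed as an advisor for Claude Sonnet 5.5, but not the reverse.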

### Advisor data retention requirements

[Covered Models](https://platform.claude.com/docs/en/manage-claude/api-and-data-retention#model-specific-data-retention-requirements), such as Claude Opus 5.6, require 30-day data retention unless your organization qualifies to use them with zero data retention. This requirement also applies when a Covered Model is the advisor. If your organization or workspace doesn’t meet it, the request fails. For the error and your options, see [Data retention required](https://platform.claude.com/docs/en/api/errors#data-retention-required).

If you can’t meet the requirement for Claude Opus 5.6, use Claude Opus 5.5 as the advisor instead. Claude Opus 5.5 isn’t a Covered Model, and it can advise the same executors.
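
One way to apply this fallback in code is sketched below. It assumes your application already knows whether the organization or workspace meets the retention requirement; the `meets_retention_requirement` flag, the `RETENTION_FALLBACKS` map, and `choose_advisor` are hypothetical names for illustration.

```python
# Hypothetical map from a Covered Model to a non-covered substitute.
# It holds only the substitution documented here.
RETENTION_FALLBACKS = {"claude-opus-5-6": "claude-opus-5-5"}


def choose_advisor(preferred: str, meets_retention_requirement: bool) -> str:
    """Hypothetical helper: return the advisor model ID to send."""
    if meets_retention_requirement:
        return preferred
    # Models without a known substitute are returned unchanged.
    return RETENTION_FALLBACKS.get(preferred, preferred)


print(choose_advisor("claude-opus-5-6", True))   # claude-opus-5-6
print(choose_advisor("claude-opus-5-6", False))  # claude-opus-5-5
```

Any other Covered Model passes through this helper unchanged, so a request that uses one still fails if the requirement isn’t met.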

### Platform availability

The advisor tool is available in beta on the Claude API, on [Claude Platform on AWS](https://platform.claude.com/docs/en/build-with-claude/claude-platform-on-aws), and on [Claude Models on Google Cloud (Anthropic managed)](https://platform.claude.com/docs/en/build-with-claude/claude-models-on-google-cloud/anthropic-managed).

## Advisor on Claude Managed Agents

[Claude Managed Agents](https://platform.claude.com/docs/en/managed-agents/overview) sessions also support an advisor, which you configure as part of the agent rather than as a tool definition. Set `"advisor": {"type": "enabled", "model": ...}` in the agent’s `multiagent` block, and the session’s primary thread can consult that model mid-turn.

The setting takes no `max_uses`, `max_tokens`, or `caching` options. Advice arrives as thread events on the session’s event stream rather than as `advisor_tool_result` blocks in the response. See [Give the session an advisor](https://platform.claude.com/docs/en/managed-agents/multiagent-orchestration#give-the-session-an-advisor).
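
The following minimal sketch shows where the setting sits in the agent definition. It builds only the advisor fragment and the `multiagent` block's `type`, and omits every other agent and `multiagent` field. `model` takes a plain model ID string; the helper name `advisor_fragment` and the choice of `claude-opus-5-5` are illustrative.

```python
import json


def advisor_fragment(model: str) -> dict:
    """Hypothetical helper: build only the advisor part of an agent definition."""
    return {
        "multiagent": {
            "type": "multiagent_20261001",
            # No max_uses, max_tokens, or caching keys: this setting doesn't take them.
            # `model` is a plain model ID string.
            "advisor": {"type": "enabled", "model": model},
        }
    }


# Illustrative model choice.
fragment = advisor_fragment("claude-opus-5-5")
print(json.dumps(fragment, indent=2))
```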

## Next steps

<CardGroup cols={2}>
  <Card title="Memory tool" icon="brain" href="https://platform.claude.com/docs/en/agents-and-tools/tool-use/memory-tool">
    Store and retrieve information across conversations with a client-side memory directory.
  </Card>

  <Card title="Server tools" icon="tool" href="https://platform.claude.com/docs/en/agents-and-tools/tool-use/server-tools">
    Work with tools that Anthropic runs: `server_tool_use` blocks, `pause_turn` continuation, and domain filtering.
  </Card>

  <Card title="Tool reference" icon="book" href="https://platform.claude.com/docs/en/agents-and-tools/tool-use/tool-reference">
    Directory of Anthropic-provided tools and reference for optional tool definition properties.
  </Card>

  <Card title="Effort" icon="gauge" href="https://platform.claude.com/docs/en/build-with-claude/effort">
    Use the `effort` parameter to control how many tokens Claude spends on a response, trading off thoroughness against token efficiency.
  </Card>
</CardGroup>

## Availability

The advisor tool is in beta on select models and is eligible for zero data retention, with restrictions for Covered Models.

### API support

* **[Messages API](https://platform.claude.com/docs/en/build-with-claude/working-with-messages)**: Add an advisor tool (type `advisor_20260301`) that specifies the advisor model to the request’s `tools`. The tool accepts `max_uses`, `max_tokens`, and `caching` options.
* **[Managed Agents](https://platform.claude.com/docs/en/managed-agents/overview)**: Set `advisor` to `{"type": "enabled", "model": …}` in the agent’s `multiagent` block. There are no `max_uses`, `max_tokens`, or `caching` options, and advice arrives as thread events on the session’s event stream.
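
For the Messages API, the request body might look like the sketch below: the executor is the top-level `model`, and the advisor is an entry in `tools`. The top-level `max_tokens` value, the `max_uses` value, and the helper `build_advisor_body` are illustrative. Caching options are left out.

```python
import json


def build_advisor_body(executor: str, advisor: str, prompt: str) -> dict:
    """Hypothetical helper: build a Messages API body with an advisor tool."""
    return {
        "model": executor,   # The executor generates most of the tokens.
        "max_tokens": 4096,  # Illustrative top-level output limit.
        "tools": [
            {
                "type": "advisor_20260301",
                "name": "advisor",   # Tool name.
                "model": advisor,    # The advisor model ID.
                "max_uses": 3,       # Illustrative value.
                "max_tokens": 2048,  # Recommended starting point.
            }
        ],
        "messages": [{"role": "user", "content": prompt}],
    }


body = build_advisor_body(
    executor="claude-sonnet-5-6",
    advisor="claude-opus-5-5",
    prompt="Plan and implement a retry policy for the upload job.",
)
print(json.dumps(body, indent=2))
```

Note that `max_tokens` appears twice: once as the request’s own parameter and once as an option inside the advisor tool definition.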

#### Claude API

| API | Status | Models |
| ----- | ----- | ----- |
| [Messages API](https://platform.claude.com/docs/en/build-with-claude/working-with-messages) | Beta | [Claude Fable 5.2](https://platform.claude.com/docs/en/models/fable-5-2/overview), [Claude Mythos 5.2](https://platform.claude.com/docs/en/models/mythos-5-2/overview), [Claude Fable 5.1](https://platform.claude.com/docs/en/models/fable-5-1/overview), [Claude Mythos 5.1](https://platform.claude.com/docs/en/models/mythos-5-1/overview), [Claude Fable 5](https://platform.claude.com/docs/en/models/fable-5/overview), [Claude Mythos 5](https://platform.claude.com/docs/en/models/mythos-5/overview), Claude Mythos Preview, [Claude Opus 5.6](https://platform.claude.com/docs/en/models/opus-5-6/overview), [Claude Opus 5.5](https://platform.claude.com/docs/en/models/opus-5-5/overview), [Claude Opus 5](https://platform.claude.com/docs/en/models/opus-5/overview), [Claude Opus 4.8](https://platform.claude.com/docs/en/models/opus-4-8/overview), [Claude Opus 4.7](https://platform.claude.com/docs/en/models/opus-4-7/overview), [Claude Opus 4.6](https://platform.claude.com/docs/en/models/opus-4-6/overview), [Claude Sonnet 5.6](https://platform.claude.com/docs/en/models/sonnet-5-6/overview), [Claude Sonnet 5.5](https://platform.claude.com/docs/en/models/sonnet-5-5/overview), [Claude Sonnet 5](https://platform.claude.com/docs/en/models/sonnet-5/overview), [Claude Sonnet 4.6](https://platform.claude.com/docs/en/models/sonnet-4-6/overview), [Claude Haiku 5.5](https://platform.claude.com/docs/en/models/haiku-5-5/overview), [Claude Haiku 4.5](https://platform.claude.com/docs/en/models/haiku-4-5/overview) |
| [Managed Agents](https://platform.claude.com/docs/en/managed-agents/overview) | Beta | Claude Fable 5.2, Claude Mythos 5.2, Claude Fable 5.1, Claude Mythos 5.1, Claude Fable 5, Claude Mythos 5, Claude Mythos Preview, Claude Opus 5.6, Claude Opus 5.5, Claude Opus 5, Claude Opus 4.8, Claude Opus 4.7, Claude Opus 4.6, Claude Sonnet 5.6, Claude Sonnet 5.5, Claude Sonnet 5, Claude Sonnet 4.6, Claude Haiku 5.5, Claude Haiku 4.5 |

#### [Claude Platform on AWS](https://platform.claude.com/docs/en/build-with-claude/claude-platform-on-aws)

| API | Status | Models |
| ----- | ----- | ----- |
| [Messages API](https://platform.claude.com/docs/en/build-with-claude/working-with-messages) | Beta | Claude Fable 5.2, Claude Fable 5.1, Claude Fable 5, Claude Opus 5.6, Claude Opus 5.5, Claude Opus 5, Claude Opus 4.8, Claude Opus 4.7, Claude Opus 4.6, Claude Sonnet 5.6, Claude Sonnet 5.5, Claude Sonnet 5, Claude Sonnet 4.6, Claude Haiku 5.5, Claude Haiku 4.5 |
| [Managed Agents](https://platform.claude.com/docs/en/managed-agents/overview) | Beta | Claude Fable 5.2, Claude Fable 5.1, Claude Fable 5, Claude Opus 5.6, Claude Opus 5.5, Claude Opus 5, Claude Opus 4.8, Claude Opus 4.7, Claude Opus 4.6, Claude Sonnet 5.6, Claude Sonnet 5.5, Claude Sonnet 5, Claude Sonnet 4.6, Claude Haiku 5.5, Claude Haiku 4.5 |

#### [Claude Models on Google Cloud (Anthropic managed)](https://platform.claude.com/docs/en/build-with-claude/claude-models-on-google-cloud/anthropic-managed)

| API | Status | Models |
| ----- | ----- | ----- |
| [Messages API](https://platform.claude.com/docs/en/build-with-claude/working-with-messages) | Beta | Claude Fable 5.2, Claude Mythos 5.2, Claude Fable 5.1, Claude Mythos 5.1, Claude Fable 5, Claude Mythos 5, Claude Opus 5.6, Claude Opus 5.5, Claude Opus 5, Claude Opus 4.8, Claude Opus 4.7, Claude Opus 4.6, Claude Sonnet 5.6, Claude Sonnet 5.5, Claude Sonnet 5, Claude Sonnet 4.6, Claude Haiku 5.5, Claude Haiku 4.5 |
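
The three tables above differ only in which Claude Mythos models and which APIs they list. The sketch below encodes them as a lookup, which may help if you deploy to more than one platform. It uses the display names from the tables; the platform and API keys and the helper `is_listed` are hypothetical.

```python
# Models listed in every row of the availability tables.
COMMON = frozenset({
    "Claude Fable 5.2", "Claude Fable 5.1", "Claude Fable 5",
    "Claude Opus 5.6", "Claude Opus 5.5", "Claude Opus 5",
    "Claude Opus 4.8", "Claude Opus 4.7", "Claude Opus 4.6",
    "Claude Sonnet 5.6", "Claude Sonnet 5.5", "Claude Sonnet 5",
    "Claude Sonnet 4.6", "Claude Haiku 5.5", "Claude Haiku 4.5",
})
MYTHOS = frozenset({"Claude Mythos 5.2", "Claude Mythos 5.1", "Claude Mythos 5"})
CLAUDE_API_MODELS = COMMON | MYTHOS | {"Claude Mythos Preview"}

# Hypothetical keys: (platform, API) -> models listed for that row.
AVAILABILITY = {
    ("claude-api", "messages"): CLAUDE_API_MODELS,
    ("claude-api", "managed-agents"): CLAUDE_API_MODELS,
    ("aws", "messages"): COMMON,
    ("aws", "managed-agents"): COMMON,
    ("google-cloud", "messages"): COMMON | MYTHOS,
}


def is_listed(platform: str, api: str, model: str) -> bool:
    """Hypothetical helper: return True if the model appears in the matching row."""
    # A missing row (such as Managed Agents on Google Cloud) lists no models.
    return model in AVAILABILITY.get((platform, api), frozenset())


print(is_listed("aws", "messages", "Claude Mythos 5"))           # False
print(is_listed("google-cloud", "messages", "Claude Mythos 5"))  # True
```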

### Required beta headers

[Beta headers overview](https://platform.claude.com/docs/en/api/beta-headers)

Beta headers let you access experimental features and new model capabilities before they become part of the standard API. The advisor tool requires the following header:

| Header | APIs |
| ----- | ----- |
| `advisor-tool-2026-03-01` | [Messages API](https://platform.claude.com/docs/en/build-with-claude/working-with-messages) |
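
As a minimal sketch for raw HTTP calls to the Claude API, the value goes in the `anthropic-beta` header. The example builds the request without sending it. The helper `build_request` is the example's own, and other platforms may authenticate differently.

```python
import json
import os
import urllib.request

ADVISOR_BETA = "advisor-tool-2026-03-01"


def build_request(body: dict, api_key: str) -> urllib.request.Request:
    """Hypothetical helper: prepare a Messages API POST with the advisor beta header."""
    return urllib.request.Request(
        "https://api.anthropic.com/v1/messages",
        data=json.dumps(body).encode("utf-8"),
        headers={
            "content-type": "application/json",
            "x-api-key": api_key,
            "anthropic-version": "2026-10-21",
            "anthropic-beta": ADVISOR_BETA,
        },
        method="POST",
    )


# Placeholder body; a real request also needs messages, max_tokens, and the advisor tool.
request = build_request(
    {"model": "claude-sonnet-5-6"},
    os.environ.get("ANTHROPIC_API_KEY", ""),
)

# urllib stores header names with only the first letter capitalized.
print(request.get_header("Anthropic-beta"))  # advisor-tool-2026-03-01
```

To send a complete request, pass it to `urllib.request.urlopen`.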

### Data handling

[Data handling overview](https://platform.claude.com/docs/en/manage-claude/api-and-data-retention#feature-eligibility)

| Item | Zero data retention | HIPAA |
| ----- | ----- | ----- |
| Status | Eligible (restrictions apply to [Covered Models](https://platform.claude.com/docs/en/manage-claude/api-and-data-retention#model-specific-data-retention-requirements)) | Not eligible |
| Details | Advisor model output is returned in the API response; nothing is stored server-side after the response. | — |

Applicable endpoints:

* `/v1/messages` with the `advisor` tool