---
title: Bash tool
url: https://platform.claude.com/docs/en/agents-and-tools/tool-use/bash-tool
description: Let Claude request shell commands that your application runs in a persistent bash session and returns as tool results.
featureMetadata:
  status: stable
  zdr:
    eligibility: eligible
    note: Restrictions apply to [Covered Models](https://platform.claude.com/docs/en/manage-claude/api-and-data-retention#model-specific-data-retention-requirements). Client-side tool run in your environment.
  supportedModels:
    - claude-fable-5-2
    - claude-mythos-5-2
    - claude-fable-5-1
    - claude-mythos-5-1
    - claude-fable-5
    - claude-mythos-5
    - claude-mythos-preview
    - claude-opus-5-6
    - claude-opus-5-5
    - claude-opus-5
    - claude-sonnet-5-6
    - claude-sonnet-5-5
    - claude-sonnet-5
    - claude-haiku-5-5
    - claude-haiku-4-5-20251001
    - claude-opus-4-8
    - claude-opus-4-7
    - claude-opus-4-6
    - claude-sonnet-4-6
    - claude-opus-4-5-20251101
  supportedPlatforms:
    Claude API: stable
    Amazon Bedrock: stable
    Amazon Bedrock (bedrock-runtime): stable
    Claude Platform on AWS: stable
    Claude Models on Google Cloud (Anthropic managed): stable
    Claude Models on Google Cloud (Google managed): stable
    Microsoft Foundry: stable
---

The bash tool is a [client tool](https://platform.claude.com/docs/en/agents-and-tools/tool-use/how-tool-use-works): Claude doesn’t run commands itself. When you include the tool in a request, Claude replies with a `tool_use` block that names the command to run. Your application runs that command in a bash session it owns and returns the output in a `tool_result` block.

Your application keeps one bash process alive across tool calls, so state persists between commands. The working directory, environment variables, and any files a command creates are still there for the next command.
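
A minimal sketch of why the process has to stay alive, assuming `bash` is on your `PATH`. The `run_in_new_shell` helper and the `DEMO_GREETING` variable are illustrative names, not part of the API.

```python
import subprocess


def run_in_new_shell(script):
    """Hypothetical helper: start a new bash process, feed it a script, return stdout."""
    result = subprocess.run(["bash"], input=script, capture_output=True, text=True)
    return result.stdout


# Two processes: the variable disappears when the first shell exits
run_in_new_shell("export DEMO_GREETING=hello\n")
separate = run_in_new_shell('echo "${DEMO_GREETING:-unset}"\n')

# One process: the second command sees what the first one set
shared = run_in_new_shell('export DEMO_GREETING=hello\necho "${DEMO_GREETING:-unset}"\n')

print(separate, end="")  # unset
print(shared, end="")  # hello
```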

The current version of the tool is `bash_20250124`. For model support, beta headers, and the earlier version, see [Tool versions](https://platform.claude.com/docs/en/agents-and-tools/tool-use/bash-tool#tool-versions). For all Anthropic-provided tools, see the [Tool reference](https://platform.claude.com/docs/en/agents-and-tools/tool-use/tool-reference).

## Use cases

* **Development workflows:** Run build commands, tests, and development tools
* **System automation:** Run scripts, manage files, and automate tasks
* **Data processing:** Process files, run analysis scripts, and manage datasets
* **Environment setup:** Install packages and configure environments

## Quick start

<CodeGroup>
  ```bash cURL
  curl https://api.anthropic.com/v1/messages \
    -H "content-type: application/json" \
    -H "x-api-key: $ANTHROPIC_API_KEY" \
    -H "anthropic-version: 2026-10-21" \
    -d '{
      "model": "claude-opus-5-6",
      "max_tokens": 1024,
      "tools": [
        {
          "type": "bash_20250124",
          "name": "bash"
        }
      ],
      "messages": [
        {
          "role": "user",
          "content": "List all Python files in the current directory."
        }
      ]
    }'
  ```

  ```bash CLI
  ant messages create \
    --model claude-opus-5-6 \
    --max-tokens 1024 \
    --tool '{type: bash_20250124, name: bash}' \
    --message '{role: user, content: List all Python files in the current directory.}'
  ```

  ```python Python
  import anthropic

  client = anthropic.Anthropic()

  response = client.messages.create(
      model="claude-opus-5-6",
      max_tokens=1024,
      tools=[{"type": "bash_20250124", "name": "bash"}],
      messages=[
          {"role": "user", "content": "List all Python files in the current directory."}
      ],
  )

  print(response)
  ```

  ```typescript TypeScript
  import Anthropic from "@anthropic-ai/sdk";

  const client = new Anthropic();

  const response = await client.messages.create({
    model: "claude-opus-5-6",
    max_tokens: 1024,
    tools: [{ type: "bash_20250124", name: "bash" }],
    messages: [
      {
        role: "user",
        content: "List all Python files in the current directory."
      }
    ]
  });

  console.log(response);
  ```

  ```csharp C#
  using Anthropic;
  using Anthropic.Models.Messages;

  var client = new AnthropicClient();

  var response = await client.Messages.Create(
      new()
      {
          Model = Model.ClaudeOpus5_6,
          MaxTokens = 1024,
          Tools = [new ToolBash20250124()],
          Messages =
          [
              new UserMessageParam { Content = "List all Python files in the current directory." },
          ],
      }
  );

  Console.WriteLine(response);
  ```

  ```go Go
  package main

  import (
  	"context"
  	"fmt"
  	"log"

  	"github.com/anthropics/anthropic-sdk-go/v2"
  )

  func main() {
  	client := anthropic.NewClient()

  	response, err := client.Messages.New(context.TODO(), anthropic.MessageNewParams{
  		Model:     anthropic.ModelClaudeOpus5_6,
  		MaxTokens: 1024,
  		Tools: []anthropic.ToolUnionParam{
  			{OfBashTool20250124: &anthropic.ToolBash20250124Param{}},
  		},
  		Messages: []anthropic.MessageParam{
  			anthropic.NewUserMessage(anthropic.NewTextBlock("List all Python files in the current directory.")),
  		},
  	})
  	if err != nil {
  		log.Fatal(err)
  	}
  	fmt.Println(response)
  }
  ```

  ```java Java
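  import com.anthropic.client.AnthropicClient;
  import com.anthropic.client.okhttp.AnthropicOkHttpClient;
  import com.anthropic.models.messages.Message;
  import com.anthropic.models.messages.MessageCreateParams;
  import com.anthropic.models.messages.Model;
  import com.anthropic.models.messages.ToolBash20250124;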

  void main() {
      AnthropicClient client = AnthropicOkHttpClient.fromEnv();

      Message response = client.messages().create(
          MessageCreateParams.builder()
              .model(Model.CLAUDE_OPUS_5_6)
              .maxTokens(1024)
              .addTool(ToolBash20250124.builder().build())
              .addUserMessage("List all Python files in the current directory.")
              .build()
      );

      IO.println(response);
  }
  ```

  ```php PHP
  use Anthropic\Client;
  use Anthropic\Messages\Model;
  use Anthropic\Messages\ToolBash20250124;

  $client = new Client();

  $response = $client->messages->create(
      model: Model::CLAUDE_OPUS_5_6,
      maxTokens: 1024,
      tools: [new ToolBash20250124()],
      messages: [
          ['role' => 'user', 'content' => 'List all Python files in the current directory.'],
      ],
  );

  echo $response;
  ```

  ```ruby Ruby
  require "anthropic"

  client = Anthropic::Client.new

  response = client.messages.create(
    model: Anthropic::Model::CLAUDE_OPUS_5_6,
    max_tokens: 1024,
    tools: [{type: "bash_20250124", name: "bash"}],
    messages: [
      {role: "user", content: "List all Python files in the current directory."}
    ]
  )

  puts response
  ```

  ```rust Rust
  let client = Client::from_env()?;

  let question = MessageParam::user("List all Python files in the current directory.");
  let params = MessageCreateParams::builder()
      .model(Model::ClaudeOpus5_6)
      .max_tokens(1024)
      .messages([question])
      .add_tool(ToolBash20250124::new())
      .build();
  let response = client.messages().create(params).await?;
  println!("{response:#?}");
  ```
</CodeGroup>

Claude responds with `stop_reason: "tool_use"` and a `tool_use` block that contains the command for your application to run:

```json Output
{
  "id": "msg_01XAbCDeFgHiJkLmNoPQrStU",
  "model": "claude-opus-5-6",
  "stop_reason": "tool_use",
  "role": "assistant",
  "content": [
    {
      "type": "text",
      "text": "I'll list all Python files in the current directory for you."
    },
    {
      "type": "tool_use",
      "id": "toolu_01A09q90qw90lq917835lq9",
      "name": "bash",
      "input": {
        "command": "ls *.py"
      }
    }
  ]
}
```

Run `input.command` in your bash session and send the output back as a `tool_result`. See [Implement the bash tool](https://platform.claude.com/docs/en/agents-and-tools/tool-use/bash-tool#implement-the-bash-tool) for the round trip.
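
As a rough sketch, the `messages` list for the follow-up request could look like this. The `tool_use` block comes from the sample response, and the file names in `output` are placeholders for whatever your shell prints.

```python
import json

question = {"role": "user", "content": "List all Python files in the current directory."}

# The content array from the sample response
assistant_content = [
    {"type": "text", "text": "I'll list all Python files in the current directory for you."},
    {
        "type": "tool_use",
        "id": "toolu_01A09q90qw90lq917835lq9",
        "name": "bash",
        "input": {"command": "ls *.py"},
    },
]

# Placeholder output: a real application gets this from its bash session
output = "app.py\nutils.py\n"

tool_use = next(block for block in assistant_content if block["type"] == "tool_use")
messages = [
    question,
    {"role": "assistant", "content": assistant_content},
    {
        "role": "user",
        "content": [
            # tool_use_id ties this result to the call that requested it
            {"type": "tool_result", "tool_use_id": tool_use["id"], "content": output}
        ],
    },
]

print(json.dumps(messages[-1], indent=2))
```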

## How it works

Each tool call is one round trip between Claude and your application:

1. Claude returns a `tool_use` block containing the `command` to run.
2. Your application runs the command in its bash session.
3. Your application returns the command’s output, stdout and stderr together, to Claude in a `tool_result` block.
4. Claude either requests another command in the same session or responds with text.
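
Step 3 returns both streams as one string. One way to get that, sketched here with a one-shot `bash` process and made-up messages, is to point stderr at the same pipe as stdout:

```python
import subprocess

# Made-up messages: the middle one goes to stderr
script = "echo compiling; echo 'warning: unused variable' >&2; echo finished"

merged = subprocess.run(
    ["bash", "-c", script],
    stdout=subprocess.PIPE,
    stderr=subprocess.STDOUT,  # both streams share one pipe
    text=True,
).stdout

print(merged, end="")
# compiling
# warning: unused variable
# finished
```

Capturing the streams separately and joining them afterward would move the warning away from the step that produced it.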

Claude can also return several `tool_use` blocks in one response. Run them in order in the same session and return all of the results in one `user` message. See [Parallel tool use](https://platform.claude.com/docs/en/agents-and-tools/tool-use/parallel-tool-use).

The API is stateless. Nothing about your shell session travels between requests, so your application determines when the session starts, how long it lives, and when to restart it. For the full request and response cycle, see [Handle tool calls](https://platform.claude.com/docs/en/agents-and-tools/tool-use/handle-tool-calls).
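
A minimal sketch of the loop, assuming `client` is an `anthropic.Anthropic()` instance. The `run_bash_loop` function, the `handle_input` callback (which takes the tool's input and returns output text from your session), and the `max_turns` limit are hypothetical names introduced for illustration.

```python
def run_bash_loop(client, handle_input, prompt, max_turns=10):
    """Hypothetical helper: repeat the round trip until Claude stops requesting commands."""
    messages = [{"role": "user", "content": prompt}]
    for _ in range(max_turns):
        # The API keeps no state, so every request carries the whole conversation
        response = client.messages.create(
            model="claude-opus-5-6",
            max_tokens=1024,
            tools=[{"type": "bash_20250124", "name": "bash"}],
            messages=messages,
        )
        messages.append({"role": "assistant", "content": response.content})
        if response.stop_reason != "tool_use":
            return messages

        # Run every bash call in order and return all results in one user message
        results = [
            {"type": "tool_result", "tool_use_id": block.id, "content": handle_input(block.input)}
            for block in response.content
            if block.type == "tool_use" and block.name == "bash"
        ]
        messages.append({"role": "user", "content": results})
    raise RuntimeError(f"Claude was still requesting commands after {max_turns} turns")
```

The shell session lives behind `handle_input`, outside the loop, so you can keep it for one conversation or discard it whenever your application decides to.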

## Parameters

A bash tool definition has two required fields, `type` and `name`, and the `name` must be `bash`. The tool is schema-less: you don’t provide an `input_schema`, because the schema is built into Claude’s model and can’t be modified. The following table lists the input fields Claude sets when it calls the tool.

| Parameter | Required | Description |
| ----- | ----- | ----- |
| `command` | Yes\* | The bash command to run |
| `restart` | No | Set to `true` to restart the bash session |

\*Required unless `restart` is `true`

To handle `restart: true`, kill the shell process and every process it started, start a new shell, and return a `tool_result` that confirms the restart. A restarted session starts clean: the working directory and environment variables reset, and any running processes are gone. Files that earlier commands wrote to disk remain.
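
The two parameters leave three cases to handle: a restart, a command, or neither. A sketch of that check follows, assuming a `session` object with `restart()` and `execute_command()` methods. The `build_tool_result` and `EchoSession` names and the error wording are illustrative.

```python
def build_tool_result(tool_use_id, tool_input, session):
    """Hypothetical helper: turn one bash tool input into a tool_result block."""
    result = {"type": "tool_result", "tool_use_id": tool_use_id}
    command = tool_input.get("command")

    if tool_input.get("restart") is True:
        session.restart()
        result["content"] = "Bash session restarted"
    elif isinstance(command, str):
        result["content"] = session.execute_command(command)
    else:
        # Report the problem to Claude instead of sending an empty command to the shell
        result["content"] = "Input must include `command`, or set `restart` to true"
        result["is_error"] = True
    return result


class EchoSession:
    """Hypothetical stand-in for a real session: it runs nothing and counts restarts."""

    def __init__(self):
        self.restarts = 0

    def restart(self):
        self.restarts += 1

    def execute_command(self, command):
        return f"would run: {command}"


session = EchoSession()
print(build_tool_result("toolu_example", {"command": "ls -la *.py"}, session))
```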

<Accordion title="Example usage">
  Run a command:

  ```json
  {
    "command": "ls -la *.py"
  }
  ```

  Restart the session:

  ```json
  {
    "restart": true
  }
  ```
</Accordion>

## Tool versions

`bash_20250124` is the current version of the tool, and it requires no beta header. Every model from Claude Sonnet 3.7 ([retired](https://platform.claude.com/docs/en/about-claude/model-deprecations)) onward accepts it, including all current Claude models.

The `bash_20241022` version works only with the October 2024 Claude Sonnet 3.5 model ([retired](https://platform.claude.com/docs/en/about-claude/model-deprecations)). Requests that use it need the `anthropic-beta: computer-use-2024-10-22` header, and the SDK exposes it only in its beta namespace. New integrations should use `bash_20250124`.
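
In a raw HTTP request, the two versions differ in the tool's `type` and in whether the beta header is present. The `bash_tool_config` helper in this sketch is hypothetical and only encodes those two rules.

```python
# Beta header value each tool version needs; None means no beta header
BETA_HEADERS = {
    "bash_20250124": None,
    "bash_20241022": "computer-use-2024-10-22",
}


def bash_tool_config(version="bash_20250124"):
    """Hypothetical helper: return the tool definition and any extra request headers."""
    if version not in BETA_HEADERS:
        raise ValueError(f"Unknown bash tool version: {version}")
    beta = BETA_HEADERS[version]
    headers = {"anthropic-beta": beta} if beta else {}
    return {"type": version, "name": "bash"}, headers


print(bash_tool_config())  # ({'type': 'bash_20250124', 'name': 'bash'}, {})
```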

## Example: Multistep automation

Claude can chain commands across tool calls to complete a multistep task:

```text
User request:
"Install the requests library and create a simple Python script that
fetches a joke from an API, then run it."

Claude's tool calls:
1. Install package
   {"command": "pip install requests"}

2. Create script
   {"command": "cat > fetch_joke.py << 'EOF'\nimport requests\nresponse = requests.get('https://official-joke-api.appspot.com/random_joke')\njoke = response.json()\nprint(f\"Setup: {joke['setup']}\")\nprint(f\"Punchline: {joke['punchline']}\")\nEOF"}

3. Run script
   {"command": "python fetch_joke.py"}
```

The session keeps its working directory between commands, so step 3 finds the `fetch_joke.py` file that step 2 created.
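
The `\n` sequences in step 2 are JSON escapes that become real newlines once the input is parsed, which is what lets the heredoc work. This offline sketch replays the create-and-run steps in one `bash` process. It swaps the joke script for a made-up `greet.py` so it needs no network access, and it feeds both commands at once rather than one tool call at a time.

```python
import json
import shlex
import subprocess
import sys
import tempfile

tool_inputs = [
    # Parsing turns each \n escape into a newline; greet.py is a made-up file name
    json.loads(r'''{"command": "cat > greet.py << 'EOF'\nprint('$HOME stays literal')\nEOF"}'''),
    # Run the script with the current interpreter, using a relative path
    {"command": f"{shlex.quote(sys.executable)} greet.py"},
]
script = "".join(f"{tool_input['command']}\n" for tool_input in tool_inputs)

with tempfile.TemporaryDirectory() as workdir:
    result = subprocess.run(
        ["bash"], input=script, cwd=workdir, capture_output=True, text=True, check=True
    )

print(result.stdout, end="")  # $HOME stays literal
```

Quoting the delimiter as `'EOF'` stops bash from expanding `$` variables in the file body.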

## Implement the bash tool

Claude determines which command to run. Your application owns everything else: the shell process, the timeout, and the safety checks. The following steps show a minimal implementation.

<Steps>
  <Step title="Create a persistent bash session">
    Start one long-lived bash process and run every command inside it. Because a pipe to a live process never reports end-of-file, the session prints a unique sentinel line after each command to mark where that command’s output ends:

    <CodeGroup exclude="shell">
      ```python Python
      import subprocess
      import uuid


      class BashSession:
          """A bash process that stays alive between commands so state persists."""

          def __init__(self):
              # Unset the API key and tokens so Claude's commands don't inherit them
              keys = ["ANTHROPIC_API_KEY", "ANTHROPIC_AUTH_TOKEN", "ANTHROPIC_IDENTITY_TOKEN"]
              unset = [arg for key in keys for arg in ("-u", key)]
              self.process = subprocess.Popen(
                  ["/usr/bin/env", *unset, "/bin/bash"],
                  stdin=subprocess.PIPE,
                  stdout=subprocess.PIPE,
                  stderr=subprocess.STDOUT,  # interleave errors with output, in order
                  start_new_session=True,  # own process group: a timeout can kill every child
                  text=True,
              )

          def execute_command(self, command):
              """Run a command in the session and return its output."""
              sentinel = f"__CLAUDE_BASH_DONE_{uuid.uuid4().hex}__"  # unique for each call
              self.process.stdin.write(f"{command}\necho {sentinel}\n")
              self.process.stdin.flush()

              output = []
              for line in self.process.stdout:
                  if sentinel in line:  # this command's output is complete
                      break
                  output.append(line)
              return "".join(output)

          def restart(self):
              self.process.kill()
              self.process.wait()
              self.__init__()


      bash_session = BashSession()
      print(bash_session.execute_command("cd /tmp && pwd"))
      print(bash_session.execute_command("pwd"))  # still /tmp: the session kept its state
      ```

      ```typescript TypeScript
      import { spawn, type ChildProcessWithoutNullStreams } from "node:child_process";
      import { createInterface, type Interface } from "node:readline";
      import { randomUUID } from "node:crypto";

      // A bash process that stays alive between commands so state persists.
      class BashSession {
        process!: ChildProcessWithoutNullStreams;
        private lines!: Interface;

        constructor() {
          this.start();
        }

        private start(): void {
          // Unset the API key and tokens so Claude's commands don't inherit them
          const keys = ["ANTHROPIC_API_KEY", "ANTHROPIC_AUTH_TOKEN", "ANTHROPIC_IDENTITY_TOKEN"];
          const unset = keys.flatMap((key) => ["-u", key]);
          this.process = spawn("/usr/bin/env", [...unset, "/bin/bash"], {
            detached: true // own process group: a timeout can kill every child
          });
          this.process.stdin.write("exec 2>&1\n"); // interleave errors with output, in order
          this.lines = createInterface({ input: this.process.stdout });
        }

        // Run a command in the session and return its output.
        executeCommand(command: string): Promise<string> {
          const sentinel = `__CLAUDE_BASH_DONE_${randomUUID()}__`; // unique for each call
          const output: string[] = [];
          const result = new Promise<string>((resolve) => {
            const onLine = (line: string): void => {
              if (line.includes(sentinel)) {
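                // this command's output is complete; keep final output that had no trailing newline
                output.push(line.slice(0, line.indexOf(sentinel)));
                this.lines.off("line", onLine);
                resolve(output.join(""));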
              } else {
                output.push(`${line}\n`);
              }
            };
            this.lines.on("line", onLine);
          });
          this.process.stdin.write(`${command}\necho ${sentinel}\n`);
          return result;
        }

        restart(): void {
          this.process.kill("SIGKILL");
          this.lines.close();
          this.start();
        }
      }

      const session = new BashSession();
      console.log(await session.executeCommand("cd /tmp && pwd"));
      console.log(await session.executeCommand("pwd")); // still /tmp: the session kept its state
      session.process.stdin.end(); // closing stdin ends the shell so the script can exit
      ```

      ```csharp C#
      using System.Diagnostics;
      using System.Text;

      var session = new BashSession();
      Console.Write(session.ExecuteCommand("cd /tmp && pwd"));
      Console.Write(session.ExecuteCommand("pwd")); // still /tmp: the session kept its state

      // A bash process that stays alive between commands so state persists.
      class BashSession
      {
          public Process Process { get; private set; }

          public BashSession()
          {
              Process = Start();
          }

          static Process Start()
          {
              // Unset the API key and tokens so Claude's commands don't inherit them
              var process = Process.Start(new ProcessStartInfo("/usr/bin/env")
              {
                  ArgumentList =
                  {
                      "-u", "ANTHROPIC_API_KEY", "-u", "ANTHROPIC_AUTH_TOKEN",
                      "-u", "ANTHROPIC_IDENTITY_TOKEN", "/bin/bash"
                  },
                  RedirectStandardInput = true,
                  RedirectStandardOutput = true
              })!;
              process.StandardInput.Write("exec 2>&1\n"); // interleave errors with output, in order
              process.StandardInput.Flush();
              return process;
          }

          // Run a command in the session and return its output.
          public string ExecuteCommand(string command)
          {
              var sentinel = $"__CLAUDE_BASH_DONE_{Guid.NewGuid():N}__"; // unique for each call
              Process.StandardInput.Write($"{command}\necho {sentinel}\n");
              Process.StandardInput.Flush();

              var output = new StringBuilder();
              while (Process.StandardOutput.ReadLine() is string line)
              {
                  if (line.Contains(sentinel)) // this command's output is complete
                  {
                      break;
                  }
                  output.Append(line).Append('\n');
              }
              return output.ToString();
          }

          public void Restart()
          {
              Process.Kill(entireProcessTree: true);
              Process.WaitForExit();
              Process = Start();
          }
      }
      ```

      ```go Go
      package main

      import (
      	"bufio"
      	"crypto/rand"
      	"encoding/hex"
      	"fmt"
      	"io"
      	"log"
      	"os/exec"
      	"strings"
      	"syscall"
      )

      // BashSession is a bash process that stays alive between commands so state persists.
      type BashSession struct {
      	cmd    *exec.Cmd
      	stdin  io.WriteCloser
      	output *bufio.Reader
      }

      func NewBashSession() (*BashSession, error) {
      	// Unset the API key and tokens so Claude's commands don't inherit them
      	cmd := exec.Command("/usr/bin/env", "-u", "ANTHROPIC_API_KEY", "-u", "ANTHROPIC_AUTH_TOKEN",
      		"-u", "ANTHROPIC_IDENTITY_TOKEN", "/bin/bash")
      	cmd.SysProcAttr = &syscall.SysProcAttr{Setpgid: true} // own process group: a timeout can kill every child
      	stdin, err := cmd.StdinPipe()
      	if err != nil {
      		return nil, err
      	}
      	stdout, err := cmd.StdoutPipe()
      	if err != nil {
      		return nil, err
      	}
      	cmd.Stderr = cmd.Stdout // interleave errors with output, in order
      	if err := cmd.Start(); err != nil {
      		return nil, err
      	}
      	return &BashSession{cmd: cmd, stdin: stdin, output: bufio.NewReader(stdout)}, nil
      }

      // ExecuteCommand runs a command in the session and returns its output.
      func (s *BashSession) ExecuteCommand(command string) string {
      	buf := make([]byte, 16)
      	rand.Read(buf)
      	sentinel := fmt.Sprintf("__CLAUDE_BASH_DONE_%s__", hex.EncodeToString(buf)) // unique for each call
      	fmt.Fprintf(s.stdin, "%s\necho %s\n", command, sentinel)

      	var output strings.Builder
      	for {
      		line, err := s.output.ReadString('\n')
      		if err != nil || strings.Contains(line, sentinel) { // this command's output is complete
      			break
      		}
      		output.WriteString(line)
      	}
      	return output.String()
      }

      // Restart kills the shell and starts a fresh session in its place.
      func (s *BashSession) Restart() error {
      	s.cmd.Process.Kill()
      	s.cmd.Wait()
      	fresh, err := NewBashSession()
      	if err != nil {
      		return err
      	}
      	*s = *fresh
      	return nil
      }

      func main() {
      	session, err := NewBashSession()
      	if err != nil {
      		log.Fatal(err)
      	}
      	fmt.Print(session.ExecuteCommand("cd /tmp && pwd"))
      	fmt.Print(session.ExecuteCommand("pwd")) // still /tmp: the session kept its state
      }
      ```

      ```java Java
      import java.io.BufferedReader;
      import java.io.BufferedWriter;
      import java.io.IOException;
      import java.io.InputStreamReader;
      import java.io.OutputStreamWriter;
      import java.util.UUID;

      // A bash process that stays alive between commands so state persists.
      class BashSession {
          Process process;
          BufferedWriter stdin;
          BufferedReader output;

          BashSession() throws IOException {
              start();
          }

          void start() throws IOException {
              // Unset the API key and tokens so Claude's commands don't inherit them
              ProcessBuilder builder = new ProcessBuilder(
                  "/usr/bin/env", "-u", "ANTHROPIC_API_KEY", "-u", "ANTHROPIC_AUTH_TOKEN",
                  "-u", "ANTHROPIC_IDENTITY_TOKEN", "/bin/bash");
              builder.redirectErrorStream(true); // interleave errors with output, in order
              process = builder.start();
              stdin = new BufferedWriter(new OutputStreamWriter(process.getOutputStream()));
              output = new BufferedReader(new InputStreamReader(process.getInputStream()));
          }

          // Run a command in the session and return its output.
          String executeCommand(String command) throws IOException {
              String sentinel = "__CLAUDE_BASH_DONE_" + UUID.randomUUID() + "__"; // unique for each call
              stdin.write(command + "\necho " + sentinel + "\n");
              stdin.flush();

              StringBuilder result = new StringBuilder();
              String line;
              while ((line = output.readLine()) != null) {
                  if (line.contains(sentinel)) { // this command's output is complete
                      break;
                  }
                  result.append(line).append("\n");
              }
              return result.toString();
          }

          void restart() throws IOException, InterruptedException {
              process.descendants().forEach(ProcessHandle::destroyForcibly); // kill child processes too
              process.destroyForcibly();
              process.waitFor();
              start();
          }
      }

      void main() throws Exception {
          BashSession session = new BashSession();
          IO.println(session.executeCommand("cd /tmp && pwd"));
          IO.println(session.executeCommand("pwd")); // still /tmp: the session kept its state
      }
      ```

      ```php PHP
      // A bash process that stays alive between commands so state persists.
      class BashSession
      {
          public $process;
          public $stdin;
          public $output;

          public function __construct()
          {
              $this->start();
          }

          private function start(): void
          {
              // setsid gives the shell its own process group: a timeout can kill every child
              $this->process = proc_open(
                  // Unset the API key and tokens so Claude's commands don't inherit them
                  [
                      'setsid', '/usr/bin/env', '-u', 'ANTHROPIC_API_KEY', '-u', 'ANTHROPIC_AUTH_TOKEN',
                      '-u', 'ANTHROPIC_IDENTITY_TOKEN', '/bin/bash',
                  ],
                  [0 => ['pipe', 'r'], 1 => ['pipe', 'w'], 2 => ['redirect', 1]], // interleave errors with output
                  $pipes
              );
              $this->stdin = $pipes[0];
              $this->output = $pipes[1];
          }

          // Run a command in the session and return its output.
          public function executeCommand(string $command): string
          {
              $sentinel = '__CLAUDE_BASH_DONE_' . bin2hex(random_bytes(16)) . '__'; // unique for each call
              fwrite($this->stdin, "{$command}\necho {$sentinel}\n");
              fflush($this->stdin);

              $output = '';
              while (($line = fgets($this->output)) !== false) {
                  if (str_contains($line, $sentinel)) { // this command's output is complete
                      break;
                  }
                  $output .= $line;
              }
              return $output;
          }

          public function restart(): void
          {
              proc_terminate($this->process, 9);
              proc_close($this->process);
              $this->start();
          }
      }

      $session = new BashSession();
      echo $session->executeCommand('cd /tmp && pwd');
      echo $session->executeCommand('pwd'); // still /tmp: the session kept its state
      ```

      ```ruby Ruby
      require "open3"
      require "securerandom"

      # A bash process that stays alive between commands so state persists.
      class BashSession
        attr_reader :output, :wait_thread

        def initialize
          start
        end

        # Run a command in the session and return its output.
        def execute_command(command)
          sentinel = "__CLAUDE_BASH_DONE_#{SecureRandom.hex(16)}__" # unique for each call
          @stdin.write("#{command}\necho #{sentinel}\n")
          @stdin.flush

          output = +""
          @output.each_line do |line|
            break if line.include?(sentinel) # this command's output is complete

            output << line
          end
          output
        end

        def restart
          Process.kill("KILL", @wait_thread.pid)
          @wait_thread.join
          start
        end

        private

        def start
          # popen2e interleaves errors with output, in order; pgroup gives the shell its
          # own process group so a timeout can kill every child
          @stdin, @output, @wait_thread = Open3.popen2e(
            # Unset the API key and tokens so Claude's commands don't inherit them
            "/usr/bin/env", "-u", "ANTHROPIC_API_KEY", "-u", "ANTHROPIC_AUTH_TOKEN",
            "-u", "ANTHROPIC_IDENTITY_TOKEN", "/bin/bash", pgroup: true
          )
        end
      end

      session = BashSession.new
      puts session.execute_command("cd /tmp && pwd")
      puts session.execute_command("pwd") # still /tmp: the session kept its state
      ```

      ```rust Rust
      // cargo add nix uuid tokio --features nix/signal,uuid/v4,tokio/full
      use std::{io, process::Stdio};

      use nix::{
          sys::signal::{Signal, killpg},
          unistd::Pid,
      };
      use tokio::{
          io::{AsyncBufReadExt, AsyncWriteExt, BufReader},
          process::{Child, ChildStdin, ChildStdout, Command},
      };
      use uuid::Uuid;

      /// A bash process that stays alive between commands so state persists.
      struct BashSession {
          process: Child,
          stdin: ChildStdin,
          stdout: BufReader<ChildStdout>,
      }

      impl BashSession {
          fn new() -> io::Result<Self> {
              let mut process = Command::new("/bin/bash")
                  .args(["-c", "exec /bin/bash 2>&1"]) // interleave errors with output, in order
                  // Remove the API key and tokens so Claude's commands don't inherit them
                  .env_remove("ANTHROPIC_API_KEY")
                  .env_remove("ANTHROPIC_AUTH_TOKEN")
                  .env_remove("ANTHROPIC_IDENTITY_TOKEN")
                  .process_group(0) // own process group: a timeout can kill every child
                  .stdin(Stdio::piped())
                  .stdout(Stdio::piped())
                  .spawn()?;
              let stdin = process.stdin.take().ok_or(io::ErrorKind::BrokenPipe)?;
              let stdout = process.stdout.take().ok_or(io::ErrorKind::BrokenPipe)?;
              Ok(Self {
                  process,
                  stdin,
                  stdout: BufReader::new(stdout),
              })
          }

          /// Runs a command in the session and returns its output.
          async fn execute_command(&mut self, command: &str) -> io::Result<String> {
              let sentinel = format!("__CLAUDE_BASH_DONE_{}__", Uuid::new_v4()); // unique for each call
              let script = format!("{command}\necho {sentinel}\n");
              self.stdin.write_all(script.as_bytes()).await?;

              let mut output = String::new();
              let mut lines = (&mut self.stdout).split(b'\n');
              while let Some(line) = lines.next_segment().await? {
                  let line = String::from_utf8_lossy(&line);
                  if let Some((rest, _)) = line.split_once(&sentinel) {
                      output.push_str(rest);
                      break; // this command's output is complete
                  }
                  output.push_str(&line);
                  output.push('\n');
              }
              Ok(output)
          }

          /// Kills the shell and every process it started, then starts a new one.
          async fn restart(&mut self) -> io::Result<()> {
              if let Some(pid) = self.process.id() {
                  // The whole group might have exited already
                  let _ = killpg(Pid::from_raw(pid.cast_signed()), Signal::SIGKILL);
              }
              self.process.wait().await?;
              *self = Self::new()?;
              Ok(())
          }
      }

      #[tokio::main]
      async fn main() -> io::Result<()> {
          let mut bash_session = BashSession::new()?;
          print!("{}", bash_session.execute_command("cd /tmp && pwd").await?);
          // Still /tmp: the session kept its state
          print!("{}", bash_session.execute_command("pwd").await?);
          Ok(())
      }
      ```
    </CodeGroup>

    The session interleaves stderr with stdout, so error messages land where they occurred. The example leaves out what a complete implementation also needs: a timeout that kills the shell and every process it started when a command hangs, then restarts the session. The [Use command timeouts](https://platform.claude.com/docs/en/agents-and-tools/tool-use/bash-tool#follow-implementation-best-practices) best practice shows one way to add it.
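
The reason to kill the whole process group can be seen in isolation. This sketch uses a one-shot `bash -c` process rather than the persistent session, assumes a POSIX system, and introduces a hypothetical `run_with_deadline` helper.

```python
import os
import signal
import subprocess


def run_with_deadline(command, seconds):
    """Hypothetical helper: return (output, timed_out) for a one-shot command."""
    process = subprocess.Popen(
        ["/bin/bash", "-c", command],
        stdout=subprocess.PIPE,
        stderr=subprocess.STDOUT,
        start_new_session=True,  # the shell's PID is also its process group ID
        text=True,
    )
    try:
        output, _ = process.communicate(timeout=seconds)
        return output, False
    except subprocess.TimeoutExpired:
        os.killpg(process.pid, signal.SIGKILL)  # kill the shell and its children
        output, _ = process.communicate()  # collect what was printed before the kill
        return output, True


print(run_with_deadline("echo started; sleep 30 & wait", 1))  # ('started\n', True)
```

If you kill only the shell, the background `sleep` keeps the output pipe open and the second `communicate()` call blocks until it exits.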
  </Step>

  <Step title="Process Claude’s tool calls">
    Extract and run commands from Claude’s responses:

    <CodeGroup exclude="shell">
      ```python Python
      tool_results = []
      for content in response.content:
          if content.type == "tool_use" and content.name == "bash":
              if content.input.get("restart"):
                  bash_session.restart()
                  result = "Bash session restarted"
              else:
                  command = content.input.get("command")
                  result = bash_session.execute_command(command)

              # One tool_result for each tool_use block, all returned in the next user message
              tool_results.append(
                  {"type": "tool_result", "tool_use_id": content.id, "content": result}
              )
      ```

      ```typescript TypeScript
      const toolResults: { type: string; tool_use_id: string; content: string }[] = [];
      for (const block of response.content) {
        if (block.type === "tool_use" && block.name === "bash") {
          let result: string;
          if (block.input.restart) {
            bashSession.restart();
            result = "Bash session restarted";
          } else {
            result = await bashSession.executeCommand(block.input.command ?? "");
          }

          // One tool_result for each tool_use block, all returned in the next user message
          toolResults.push({ type: "tool_result", tool_use_id: block.id, content: result });
        }
      }
      ```

      ```csharp C#
      var toolResults = new List<ToolResultBlockParam>();
      foreach (var block in response.Content)
      {
          if (block.TryPickToolUse(out var toolUse) && toolUse.Name == "bash")
          {
              string result;
              if (toolUse.Input.TryGetValue("restart", out var restart) && restart.GetBoolean())
              {
                  bashSession.Restart();
                  result = "Bash session restarted";
              }
              else
              {
                  var command = toolUse.Input["command"].GetString() ?? "";
                  result = bashSession.ExecuteCommand(command);
              }

              // One tool_result for each tool_use block, all returned in the next user message
              toolResults.Add(new ToolResultBlockParam { ToolUseID = toolUse.ID, Content = result });
          }
      }
      ```

      ```go Go
      var toolResults []anthropic.ContentBlockParamUnion
      for _, block := range response.Content {
      	if block.Type == "tool_use" && block.Name == "bash" {
      		var input struct {
      			Command string `json:"command"`
      			Restart bool   `json:"restart"`
      		}
      		if err := json.Unmarshal(block.Input, &input); err != nil {
      			log.Fatal(err)
      		}

      		var result string
      		if input.Restart {
      			bashSession.Restart()
      			result = "Bash session restarted"
      		} else {
      			result = bashSession.ExecuteCommand(input.Command)
      		}

      		// One tool_result for each tool_use block, all returned in the next user message
      		toolResults = append(toolResults, anthropic.NewToolResultBlock(block.ID, result, false))
      	}
      }
      ```

      ```java Java
      List<Map<String, Object>> toolResults = new ArrayList<>();
      for (ContentBlock block : response.content()) {
          if (block.type().equals("tool_use") && block.name().equals("bash")) {
              String result;
              if (Boolean.TRUE.equals(block.input().get("restart"))) {
                  bashSession.restart();
                  result = "Bash session restarted";
              } else {
                  String command = (String) block.input().get("command");
                  result = bashSession.executeCommand(command);
              }

              // One tool_result for each tool_use block, all returned in the next user message
              toolResults.add(Map.of("type", "tool_result", "tool_use_id", block.id(), "content", result));
          }
      }
      ```

      ```php PHP
      $toolResults = [];
      foreach ($response->content as $block) {
          if ($block->type === 'tool_use' && $block->name === 'bash') {
              if (!empty($block->input['restart'])) {
                  $bashSession->restart();
                  $result = 'Bash session restarted';
              } else {
                  $result = $bashSession->executeCommand($block->input['command']);
              }

              // One tool_result for each tool_use block, all returned in the next user message
              $toolResults[] = ['type' => 'tool_result', 'tool_use_id' => $block->id, 'content' => $result];
          }
      }
      ```

      ```ruby Ruby
      tool_results = []
      response.content.each do |block|
        next unless block.type == :tool_use && block.name == "bash"

        result =
          if block.input[:restart]
            bash_session.restart
            "Bash session restarted"
          else
            bash_session.execute_command(block.input[:command])
          end

        # One tool_result for each tool_use block, all returned in the next user message
        tool_results << {type: "tool_result", tool_use_id: block.id, content: result}
      end
      ```

      ```rust Rust
      #[derive(Deserialize)]
      struct BashInput {
          command: Option<String>,
          #[serde(default)]
          restart: bool,
      }

      async fn process(response: &Message, bash_session: &mut BashSession) -> anyhow::Result<()> {
          let mut tool_results = Vec::new();
          for call in response.tool_uses().filter(|call| call.name == "bash") {
              let BashInput { command, restart } = call.parse_input()?;
              let result = if restart {
                  bash_session.restart().await?;
                  "Bash session restarted".to_string()
              } else {
                  let command = command.context("missing command")?;
                  bash_session.execute_command(&command).await?
              };

              // One tool_result for each tool_use block, all returned in the next user message
              tool_results.push(call.result(result));
          }
          Ok(())
      }
      ```
    </CodeGroup>
  </Step>

  <Step title="Return the result to Claude">
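    Send the `tool_result` back in a `user` message that continues the same conversation, directly after the `assistant` message that contains the `tool_use` block. The `tool_use_id` must match that block’s `id`. Claude then either requests another command in the same session or completes its answer: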

    <CodeGroup>
      ```bash cURL
      curl https://api.anthropic.com/v1/messages \
        -H "content-type: application/json" \
        -H "x-api-key: $ANTHROPIC_API_KEY" \
        -H "anthropic-version: 2026-10-21" \
        -d '{
          "model": "claude-opus-5-6",
          "max_tokens": 1024,
          "tools": [
            {
              "type": "bash_20250124",
              "name": "bash"
            }
          ],
          "messages": [
            {
              "role": "user",
              "content": "List all Python files in the current directory."
            },
            {
              "role": "assistant",
              "content": [
                {
                  "type": "tool_use",
                  "id": "toolu_01A09q90qw90lq917835lq9",
                  "name": "bash",
                  "input": {
                    "command": "ls *.py"
                  }
                }
              ]
            },
            {
              "role": "user",
              "content": [
                {
                  "type": "tool_result",
                  "tool_use_id": "toolu_01A09q90qw90lq917835lq9",
                  "content": "analysis.py\nprocess_data.py\n"
                }
              ]
            }
          ]
        }'
      ```

      ```bash CLI
      ant messages create <<'YAML'
      model: claude-opus-5-6
      max_tokens: 1024
      tools:
        - type: bash_20250124
          name: bash
      messages:
        - role: user
          content: List all Python files in the current directory.
        - role: assistant
          content:
            - type: tool_use
              id: toolu_01A09q90qw90lq917835lq9
              name: bash
              input:
                command: ls *.py
        - role: user
          content:
            - type: tool_result
              tool_use_id: toolu_01A09q90qw90lq917835lq9
              content: |
                analysis.py
                process_data.py
      YAML
      ```

      ```python Python
      client = anthropic.Anthropic()

      response = client.messages.create(
          model="claude-opus-5-6",
          max_tokens=1024,
          tools=[{"type": "bash_20250124", "name": "bash"}],
          messages=[
              {"role": "user", "content": "List all Python files in the current directory."},
              {
                  "role": "assistant",
                  "content": [
                      {
                          "type": "tool_use",
                          "id": "toolu_01A09q90qw90lq917835lq9",
                          "name": "bash",
                          "input": {"command": "ls *.py"},
                      }
                  ],
              },
              {
                  "role": "user",
                  "content": [
                      {
                          "type": "tool_result",
                          "tool_use_id": "toolu_01A09q90qw90lq917835lq9",
                          "content": "analysis.py\nprocess_data.py\n",
                      }
                  ],
              },
          ],
      )

      print(response.content)
      ```

      ```typescript TypeScript
      const client = new Anthropic();

      const response = await client.messages.create({
        model: "claude-opus-5-6",
        max_tokens: 1024,
        tools: [{ type: "bash_20250124", name: "bash" }],
        messages: [
          {
            role: "user",
            content: "List all Python files in the current directory."
          },
          {
            role: "assistant",
            content: [
              {
                type: "tool_use",
                id: "toolu_01A09q90qw90lq917835lq9",
                name: "bash",
                input: { command: "ls *.py" }
              }
            ]
          },
          {
            role: "user",
            content: [
              {
                type: "tool_result",
                tool_use_id: "toolu_01A09q90qw90lq917835lq9",
                content: "analysis.py\nprocess_data.py\n"
              }
            ]
          }
        ]
      });

      console.log(response.content);
      ```

      ```csharp C#
      var client = new AnthropicClient();

      var response = await client.Messages.Create(
          new()
          {
              Model = Model.ClaudeOpus5_6,
              MaxTokens = 1024,
              Tools = [new ToolBash20250124()],
              Messages =
              [
                  new UserMessageParam { Content = "List all Python files in the current directory." },
                  new AssistantMessageParam
                  {
                      Content = new List<ContentBlockParam>
                      {
                          new ContentBlockParam(new ToolUseBlockParam()
                          {
                              ID = "toolu_01A09q90qw90lq917835lq9",
                              Name = "bash",
                              Input = new Dictionary<string, JsonElement>
                              {
                                  ["command"] = JsonSerializer.SerializeToElement("ls *.py"),
                              },
                          }),
                      },
                  },
                  new UserMessageParam
                  {
                      Content = new List<ContentBlockParam>
                      {
                          new ContentBlockParam(new ToolResultBlockParam()
                          {
                              ToolUseID = "toolu_01A09q90qw90lq917835lq9",
                              Content = "analysis.py\nprocess_data.py\n",
                          }),
                      },
                  },
              ],
          }
      );

      Console.WriteLine(response);
      ```

      ```go Go
      client := anthropic.NewClient()

      response, err := client.Messages.New(context.TODO(), anthropic.MessageNewParams{
      	Model:     anthropic.ModelClaudeOpus5_6,
      	MaxTokens: 1024,
      	Tools: []anthropic.ToolUnionParam{
      		{OfBashTool20250124: &anthropic.ToolBash20250124Param{}},
      	},
      	Messages: []anthropic.MessageParam{
      		anthropic.NewUserMessage(anthropic.NewTextBlock("List all Python files in the current directory.")),
      		anthropic.NewAssistantMessage(
      			anthropic.NewToolUseBlock(
      				"toolu_01A09q90qw90lq917835lq9",
      				map[string]any{"command": "ls *.py"},
      				"bash",
      			),
      		),
      		anthropic.NewUserMessage(
      			anthropic.NewToolResultBlock(
      				"toolu_01A09q90qw90lq917835lq9",
      				"analysis.py\nprocess_data.py\n",
      				false,
      			),
      		),
      	},
      })
      if err != nil {
      	log.Fatal(err)
      }
      fmt.Println(response.Content)
      ```

      ```java Java
      import com.anthropic.core.JsonValue;
      import com.anthropic.models.messages.ContentBlockParam;
      // ...
      import com.anthropic.models.messages.ToolBash20250124;
      import com.anthropic.models.messages.ToolResultBlockParam;
      import com.anthropic.models.messages.ToolUseBlockParam;
      // ...
      void main() {
          AnthropicClient client = AnthropicOkHttpClient.fromEnv();

          MessageCreateParams params = MessageCreateParams.builder()
              .model(Model.CLAUDE_OPUS_5_6)
              .maxTokens(1024)
              .addTool(ToolBash20250124.builder().build())
              .addUserMessage("List all Python files in the current directory.")
              .addAssistantMessageOfContentBlockParams(
                  List.of(
                      ContentBlockParam.ofToolUse(
                          ToolUseBlockParam.builder()
                              .id("toolu_01A09q90qw90lq917835lq9")
                              .name("bash")
                              .input(
                                  ToolUseBlockParam.Input.builder()
                                      .putAdditionalProperty("command", JsonValue.from("ls *.py"))
                                      .build()
                              )
                              .build()
                      )
                  )
              )
              .addUserMessageOfContentBlockParams(
                  List.of(
                      ContentBlockParam.ofToolResult(
                          ToolResultBlockParam.builder()
                              .toolUseId("toolu_01A09q90qw90lq917835lq9")
                              .content("analysis.py\nprocess_data.py\n")
                              .build()
                      )
                  )
              )
              .build();

          Message response = client.messages().create(params);
          IO.println(response.content());
      }
      ```

      ```php PHP
      use Anthropic\Messages\Model;
      use Anthropic\Messages\ToolBash20250124;

      $client = new Client();

      $response = $client->messages->create(
          model: Model::CLAUDE_OPUS_5_6,
          maxTokens: 1024,
          tools: [new ToolBash20250124()],
          messages: [
              ['role' => 'user', 'content' => 'List all Python files in the current directory.'],
              [
                  'role' => 'assistant',
                  'content' => [
                      [
                          'type' => 'tool_use',
                          'id' => 'toolu_01A09q90qw90lq917835lq9',
                          'name' => 'bash',
                          'input' => ['command' => 'ls *.py'],
                      ],
                  ],
              ],
              [
                  'role' => 'user',
                  'content' => [
                      [
                          'type' => 'tool_result',
                          'tool_use_id' => 'toolu_01A09q90qw90lq917835lq9',
                          'content' => "analysis.py\nprocess_data.py\n",
                      ],
                  ],
              ],
          ],
      );

      print_r($response->content);
      ```

      ```ruby Ruby
      client = Anthropic::Client.new

      response = client.messages.create(
        model: Anthropic::Model::CLAUDE_OPUS_5_6,
        max_tokens: 1024,
        tools: [{type: "bash_20250124", name: "bash"}],
        messages: [
          {role: "user", content: "List all Python files in the current directory."},
          {
            role: "assistant",
            content: [
              {
                type: "tool_use",
                id: "toolu_01A09q90qw90lq917835lq9",
                name: "bash",
                input: {command: "ls *.py"}
              }
            ]
          },
          {
            role: "user",
            content: [
              {
                type: "tool_result",
                tool_use_id: "toolu_01A09q90qw90lq917835lq9",
                content: "analysis.py\nprocess_data.py\n"
              }
            ]
          }
        ]
      )

      puts response.content
      ```

      ```rust Rust
      let client = Client::from_env()?;

      let call = ToolUseBlockParam::builder()
          .id("toolu_01A09q90qw90lq917835lq9")
          .name("bash")
          .input(json!({ "command": "ls *.py" }))
          .build();
      let result = ContentBlockParam::tool_result(&call.id, "analysis.py\nprocess_data.py\n");
      let messages = [
          MessageParam::user("List all Python files in the current directory."),
          MessageParam::assistant([call]),
          MessageParam::user([result]),
      ];

      let params = MessageCreateParams::builder()
          .model(Model::ClaudeOpus5_6)
          .max_tokens(1024)
          .messages(messages)
          .add_tool(ToolBash20250124::new())
          .build();
      let response = client.messages().create(params).await?;
      println!("{:#?}", response.content);
      ```
    </CodeGroup>

    Repeat the run-and-return cycle while `stop_reason` is `tool_use`. For the full loop, see [Handling results from client tools](https://platform.claude.com/docs/en/agents-and-tools/tool-use/handle-tool-calls#handling-results-from-client-tools).
  </Step>

  <Step title="Implement safety measures">
    Validate each command before you run it. Use an allowlist rather than a blocklist: a blocklist misses any command it didn’t anticipate. The example also rejects shell operators that appear as separate words:

    <CodeGroup exclude="shell">
      ```python Python
      import shlex

      ALLOWED_COMMANDS = {"ls", "cat", "echo", "pwd", "grep", "find", "wc", "head", "tail"}
      SHELL_OPERATORS = {"&&", "||", "|", ";", "&", ">", "<", ">>"}


      def validate_command(command):
          # Allow only commands from an explicit allowlist
          try:
              tokens = shlex.split(command)
          except ValueError:
              return False, "Could not parse command"

          if not tokens:
              return False, "Empty command"

          executable = tokens[0]
          if executable not in ALLOWED_COMMANDS:
              return False, f"Command '{executable}' is not in the allowlist"

          # Reject shell operators written as separate words
          for token in tokens[1:]:
              if token in SHELL_OPERATORS or token.startswith(("$", "`")):
                  return False, f"Shell operator '{token}' is not allowed"

          return True, None
      ```

      ```typescript TypeScript
      const ALLOWED_COMMANDS = new Set([
        "ls",
        "cat",
        "echo",
        "pwd",
        "grep",
        "find",
        "wc",
        "head",
        "tail"
      ]);
      const SHELL_OPERATORS = new Set(["&&", "||", "|", ";", "&", ">", "<", ">>"]);

      function validateCommand(command: string): { ok: boolean; reason?: string } {
        // Split on whitespace: enough for a tripwire check
        const tokens = command.split(/\s+/).filter((token) => token.length > 0);
        if (tokens.length === 0) {
          return { ok: false, reason: "Empty command" };
        }

        // Allow only commands from an explicit allowlist
        const executable = tokens[0];
        if (!ALLOWED_COMMANDS.has(executable)) {
          return { ok: false, reason: `Command '${executable}' is not in the allowlist` };
        }

        // Reject shell operators written as separate words
        for (const token of tokens.slice(1)) {
          const bare = token.replace(/^["']+/, ""); // a quoted token can still smuggle an expansion
          if (SHELL_OPERATORS.has(token) || bare.startsWith("$") || bare.startsWith("`")) {
            return { ok: false, reason: `Shell operator '${token}' is not allowed` };
          }
        }

        return { ok: true };
      }
      ```

      ```csharp C#
      var allowedCommands = new HashSet<string>
      {
          "ls", "cat", "echo", "pwd", "grep", "find", "wc", "head", "tail"
      };
      var shellOperators = new HashSet<string> { "&&", "||", "|", ";", "&", ">", "<", ">>" };

      (bool Ok, string? Reason) ValidateCommand(string command)
      {
          // Split on whitespace: enough for a tripwire check
          var tokens = command.Split((char[]?)null, StringSplitOptions.RemoveEmptyEntries);
          if (tokens.Length == 0)
          {
              return (false, "Empty command");
          }

          // Allow only commands from an explicit allowlist
          var executable = tokens[0];
          if (!allowedCommands.Contains(executable))
          {
              return (false, $"Command '{executable}' is not in the allowlist");
          }

          // Reject shell operators written as separate words
          foreach (var token in tokens.Skip(1))
          {
              var bare = token.TrimStart('"', '\''); // a quoted token can still smuggle an expansion
              if (shellOperators.Contains(token) || bare.StartsWith('$') || bare.StartsWith('`'))
              {
                  return (false, $"Shell operator '{token}' is not allowed");
              }
          }

          return (true, null);
      }
      ```

      ```go Go
      var allowedCommands = map[string]bool{
      	"ls": true, "cat": true, "echo": true, "pwd": true, "grep": true,
      	"find": true, "wc": true, "head": true, "tail": true,
      }

      var shellOperators = map[string]bool{
      	"&&": true, "||": true, "|": true, ";": true, "&": true,
      	">": true, "<": true, ">>": true,
      }

      func validateCommand(command string) (bool, string) {
      	// Split on whitespace: enough for a tripwire check
      	tokens := strings.Fields(command)
      	if len(tokens) == 0 {
      		return false, "Empty command"
      	}

      	// Allow only commands from an explicit allowlist
      	executable := tokens[0]
      	if !allowedCommands[executable] {
      		return false, fmt.Sprintf("Command %q is not in the allowlist", executable)
      	}

      	// Reject shell operators written as separate words
      	for _, token := range tokens[1:] {
      		bare := strings.TrimLeft(token, `"'`) // a quoted token can still smuggle an expansion
      		if shellOperators[token] || strings.HasPrefix(bare, "$") || strings.HasPrefix(bare, "`") {
      			return false, fmt.Sprintf("Shell operator %q is not allowed", token)
      		}
      	}

      	return true, ""
      }
      ```

      ```java Java
      import java.util.List;
      import java.util.Set;

      static final Set<String> ALLOWED_COMMANDS =
          Set.of("ls", "cat", "echo", "pwd", "grep", "find", "wc", "head", "tail");
      static final Set<String> SHELL_OPERATORS = Set.of("&&", "||", "|", ";", "&", ">", "<", ">>");

      record Validation(boolean ok, String reason) {}

      Validation validateCommand(String command) {
          // Split on whitespace: enough for a tripwire check
          List<String> tokens = List.of(command.trim().split("\\s+"));
          if (tokens.size() == 1 && tokens.get(0).isEmpty()) {
              return new Validation(false, "Empty command");
          }

          // Allow only commands from an explicit allowlist
          String executable = tokens.get(0);
          if (!ALLOWED_COMMANDS.contains(executable)) {
              return new Validation(false, "Command '" + executable + "' is not in the allowlist");
          }

          // Reject shell operators written as separate words
          for (String token : tokens.subList(1, tokens.size())) {
              String bare = token.replaceFirst("^[\"']+", ""); // a quoted token can still smuggle an expansion
              if (SHELL_OPERATORS.contains(token) || bare.startsWith("$") || bare.startsWith("`")) {
                  return new Validation(false, "Shell operator '" + token + "' is not allowed");
              }
          }

          return new Validation(true, null);
      }
      ```

      ```php PHP
      const ALLOWED_COMMANDS = ['ls', 'cat', 'echo', 'pwd', 'grep', 'find', 'wc', 'head', 'tail'];
      const SHELL_OPERATORS = ['&&', '||', '|', ';', '&', '>', '<', '>>'];

      function validateCommand(string $command): array
      {
          // Split on whitespace: enough for a tripwire check
          $tokens = preg_split('/\\s+/', trim($command), -1, PREG_SPLIT_NO_EMPTY);
          if ($tokens === false || $tokens === []) {
              return [false, 'Empty command'];
          }

          // Allow only commands from an explicit allowlist
          $executable = $tokens[0];
          if (!in_array($executable, ALLOWED_COMMANDS, true)) {
              return [false, "Command '{$executable}' is not in the allowlist"];
          }

          // Reject shell operators written as separate words
          foreach (array_slice($tokens, 1) as $token) {
              $bare = ltrim($token, '"\''); // a quoted token can still smuggle an expansion
              if (in_array($token, SHELL_OPERATORS, true) || str_starts_with($bare, '$') || str_starts_with($bare, '`')) {
                  return [false, "Shell operator '{$token}' is not allowed"];
              }
          }

          return [true, null];
      }
      ```

      ```ruby Ruby
      require "shellwords"

      ALLOWED_COMMANDS = %w[ls cat echo pwd grep find wc head tail].freeze
      SHELL_OPERATORS = ["&&", "||", "|", ";", "&", ">", "<", ">>"].freeze

      def validate_command(command)
        # Allow only commands from an explicit allowlist
        begin
          tokens = Shellwords.split(command)
        rescue ArgumentError
          return [false, "Could not parse command"]
        end

        return [false, "Empty command"] if tokens.empty?

        executable = tokens[0]
        unless ALLOWED_COMMANDS.include?(executable)
          return [false, "Command '#{executable}' is not in the allowlist"]
        end

        # Reject shell operators written as separate words
        tokens[1..].each do |token|
          if SHELL_OPERATORS.include?(token) || token.start_with?("$", "`")
            return [false, "Shell operator '#{token}' is not allowed"]
          end
        end

        [true, nil]
      end
      ```

      ```rust Rust
      const ALLOWED_COMMANDS: &[&str] = &[
          "ls", "cat", "echo", "pwd", "grep", "find", "wc", "head", "tail",
      ];

      const SHELL_OPERATORS: &[&str] = &["&&", "||", "|", ";", "&", ">", "<", ">>"];

      fn validate_command(command: &str) -> Result<(), String> {
          // Split on whitespace: enough for a tripwire check
          let mut tokens = command.split_whitespace();

          // Allow only commands from an explicit allowlist
          let executable = tokens.next().ok_or("Empty command")?;
          if !ALLOWED_COMMANDS.contains(&executable) {
              return Err(format!("Command '{executable}' is not in the allowlist"));
          }

          // Reject shell operators written as separate words
          for token in tokens {
              // A quoted token can still smuggle an expansion
              let bare = token.trim_start_matches(['"', '\'']);
              if SHELL_OPERATORS.contains(&token) || bare.starts_with(['$', '`']) {
                  return Err(format!("Shell operator '{token}' is not allowed"));
              }
          }

          Ok(())
      }
      ```
    </CodeGroup>

    This check is a tripwire for obvious mistakes, not an enforcement boundary. It rejects the spaced chaining (`&&`), pipes, and redirection that the other examples on this page use. It does not catch an operator glued to a word, such as `cat data.txt|grep x`, because the tokenizer keeps `data.txt|grep` inside one token. It also treats a newline as ordinary whitespace, although bash reads a newline as the start of a new command, and it does not inspect the arguments of an allowed command, such as `find . -delete`. Decide which commands and operators your application allows. The real control is isolation: run the whole session inside a container or a virtual machine (see [Security](https://platform.claude.com/docs/en/agents-and-tools/tool-use/bash-tool#security)).
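
    One way to tighten the tripwire is to scan the raw string for shell metacharacters before tokenizing it. This is a minimal sketch, not a complete filter: `validate_command_strict` is a hypothetical name, and the character set and the list of `find` actions are assumptions to adapt to your application:

    ```python
    import shlex

    ALLOWED_COMMANDS = {"ls", "cat", "echo", "pwd", "grep", "find", "wc", "head", "tail"}
    # Assumption: these characters are never needed, even inside quotes
    SHELL_METACHARACTERS = set("|&;<>(){}$`\n\r")
    # Assumption: find actions that run commands, delete files, or write files
    BLOCKED_FIND_ACTIONS = {
        "-exec", "-execdir", "-ok", "-okdir", "-delete",
        "-fprint", "-fprint0", "-fprintf", "-fls",
    }


    def validate_command_strict(command):
        """Hypothetical stricter check. Returns (ok, reason)."""
        # Scan the raw string so an operator glued to a word is still caught
        found = SHELL_METACHARACTERS & set(command)
        if found:
            return False, f"Shell metacharacter {min(found)!r} is not allowed"

        try:
            tokens = shlex.split(command)
        except ValueError:
            return False, "Could not parse command"

        if not tokens:
            return False, "Empty command"
        if tokens[0] not in ALLOWED_COMMANDS:
            return False, f"Command '{tokens[0]}' is not in the allowlist"

        # An allowed executable can still have dangerous arguments
        if tokens[0] == "find" and BLOCKED_FIND_ACTIONS & set(tokens[1:]):
            return False, "This find action is not allowed"

        return True, None


    print(validate_command_strict("cat data.txt|grep x"))
    # (False, "Shell metacharacter '|' is not allowed")
    ```

    The trade-off is false positives: a harmless quoted pattern such as `grep "a|b" notes.txt` is rejected too. Even this version can’t stop an allowed command from reading a sensitive file, so it doesn’t replace isolation.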
  </Step>
</Steps>
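
The steps above can be combined into one loop. This is a minimal sketch that assumes `bash` is the only tool in the request. The names `run_bash_loop`, `create_message`, and `max_turns` are hypothetical: `create_message` stands for any function that sends the message list to the API and returns the response.

```python
def run_bash_loop(create_message, bash_session, validate_command, prompt, max_turns=20):
    """Hypothetical loop: run Claude's bash calls until it stops requesting them."""
    messages = [{"role": "user", "content": prompt}]

    # max_turns is an assumed safeguard against a conversation that never ends
    for _ in range(max_turns):
        response = create_message(messages)
        if response.stop_reason != "tool_use":
            return response

        # Keep Claude's turn so each tool_result has a matching tool_use block
        messages.append({"role": "assistant", "content": response.content})

        tool_results = []
        for block in response.content:
            # Assumption: bash is the only tool, so other blocks need no result
            if block.type != "tool_use" or block.name != "bash":
                continue

            result = {"type": "tool_result", "tool_use_id": block.id}
            if block.input.get("restart"):
                bash_session.restart()
                result["content"] = "Bash session restarted"
            else:
                command = block.input.get("command", "")
                ok, reason = validate_command(command)
                if ok:
                    result["content"] = bash_session.execute_command(command)
                else:
                    # Report the rejection instead of running the command
                    result["content"] = reason
                    result["is_error"] = True
            tool_results.append(result)

        # All results for this turn go back in a single user message
        messages.append({"role": "user", "content": tool_results})

    raise RuntimeError(f"No final answer after {max_turns} turns")
```

With the Python SDK, `create_message` can wrap the same `client.messages.create` call used earlier, passing the growing `messages` list on each turn. Taking it as a parameter also lets you test the loop with canned responses.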

### Handle errors

When a command fails or the session breaks, tell Claude what happened. Return the error message as the `tool_result` content and set `is_error` to `true`, which marks the tool call as failed. See [Handling errors with is\_error](https://platform.claude.com/docs/en/agents-and-tools/tool-use/handle-tool-calls#handling-errors-with-is-error).
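
As a minimal sketch, a small helper can build the block in one place. It assumes your session reports each command’s exit code and that any nonzero code counts as a failure; `make_tool_result` is a hypothetical name:

```python
def make_tool_result(tool_use_id, output, exit_code):
    """Hypothetical helper: build a tool_result block for one bash command."""
    result = {"type": "tool_result", "tool_use_id": tool_use_id, "content": output}

    # Assumption: any nonzero exit code marks the tool call as failed
    if exit_code != 0:
        result["is_error"] = True
        # A command can fail silently, so always give Claude something to read
        if not output.strip():
            result["content"] = f"Error: command exited with status {exit_code}"

    return result
```

Adjust the rule to fit your commands. For example, `grep` exits with status 1 when it finds no matches, which you might not want to report as an error.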

<AccordionGroup>
  <Accordion title="Command execution timeout">
    If a command takes too long to run:

    ```json
    {
      "role": "user",
      "content": [
        {
          "type": "tool_result",
          "tool_use_id": "toolu_01A09q90qw90lq917835lq9",
          "content": "Error: command did not finish within 30 seconds",
          "is_error": true
        }
      ]
    }
    ```
  </Accordion>

  <Accordion title="Command not found">
    If a command doesn’t exist:

    ```json
    {
      "role": "user",
      "content": [
        {
          "type": "tool_result",
          "tool_use_id": "toolu_01A09q90qw90lq917835lq9",
          "content": "bash: nonexistentcommand: command not found",
          "is_error": true
        }
      ]
    }
    ```
  </Accordion>

  <Accordion title="Permission denied">
    If the shell lacks permission to access a file:

    ```json
    {
      "role": "user",
      "content": [
        {
          "type": "tool_result",
          "tool_use_id": "toolu_01A09q90qw90lq917835lq9",
          "content": "bash: /root/sensitive-file: Permission denied",
          "is_error": true
        }
      ]
    }
    ```
  </Accordion>
</AccordionGroup>
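
In a persistent session the shell keeps running after a command fails, so there is no process exit code to read. One way to detect failures such as a missing command is to print `$?` on the sentinel line. This is a minimal sketch that assumes `bash` is on your `PATH`; `run_with_status` and the sentinel format are hypothetical, and it has no timeout:

```python
import subprocess
import uuid


def run_with_status(shell, command):
    """Hypothetical helper: return (output, exit_status) from a running bash process."""
    sentinel = f"__DONE_{uuid.uuid4().hex}__"  # unique for each call
    # $? expands to the exit status of the command that just ran
    shell.stdin.write(f'{command}\necho "{sentinel} $?"\n')
    shell.stdin.flush()

    chunks = []
    for line in shell.stdout:
        index = line.find(sentinel)
        if index == -1:
            chunks.append(line)
            continue
        # Output without a trailing newline shares a line with the sentinel
        chunks.append(line[:index])
        return "".join(chunks), int(line[index + len(sentinel):])

    raise RuntimeError("bash exited before the command finished")


shell = subprocess.Popen(
    ["bash"],  # assumes bash is on PATH
    stdin=subprocess.PIPE,
    stdout=subprocess.PIPE,
    stderr=subprocess.STDOUT,
    text=True,
)
output, status = run_with_status(shell, "nonexistentcommand")
print(status)  # 127
shell.stdin.close()
shell.wait()
```

Bash returns 127 when it can’t find a command and 126 when it finds one but can’t execute it. For a command list or pipeline, `$?` by default reflects only the last command.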

### Follow implementation best practices

<AccordionGroup>
  <Accordion title="Use command timeouts">
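    A command that never completes, such as one that waits for input, blocks the session forever because its sentinel line never arrives. Give every command a deadline. When the deadline passes, stop the shell and everything the command started, then restart the session. The Python, TypeScript, and Go examples signal the shell’s process group by the shell’s process ID, which works only when the shell was started as the leader of its own group: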

    <CodeGroup exclude="shell">
      ```python Python
      import concurrent.futures
      import os
      import signal


      def execute_with_timeout(session, command, timeout=30):
          """Run a command in the session, replacing the session if the command hangs."""
          with concurrent.futures.ThreadPoolExecutor(max_workers=1) as pool:
              future = pool.submit(session.execute_command, command)
              try:
                  return future.result(timeout=timeout)
              except concurrent.futures.TimeoutError:
                  # The group is the shell and every process the command started
                  os.killpg(session.process.pid, signal.SIGKILL)
                  session.restart()
                  return f"Error: command did not finish within {timeout} seconds"
      ```

      ```typescript TypeScript
      // Run a command in the session, replacing the session if the command hangs.
      async function executeWithTimeout(
        session: BashSession,
        command: string,
        timeoutMs = 30000
      ): Promise<string> {
        let timer: NodeJS.Timeout | undefined;
        const timedOut = new Promise<never>((_, reject) => {
          timer = setTimeout(() => reject(new Error("timeout")), timeoutMs);
        });
        try {
          return await Promise.race([session.executeCommand(command), timedOut]);
        } catch {
          // The group is the shell and every process the command started
          if (session.process.pid !== undefined) {
            process.kill(-session.process.pid, "SIGKILL");
          }
          session.restart();
          return `Error: command did not finish within ${timeoutMs / 1000} seconds`;
        } finally {
          clearTimeout(timer);
        }
      }
      ```

      ```csharp C#
      using System.Diagnostics;

      // Run a command in the session, replacing the session if the command hangs.
      static string ExecuteWithTimeout(BashSession session, string command, int timeoutSeconds = 30)
      {
          var work = Task.Run(() => session.ExecuteCommand(command));
          if (work.Wait(TimeSpan.FromSeconds(timeoutSeconds)))
          {
              return work.Result;
          }

          // Stop the shell and every process it started, then start a fresh session
          session.Process.Kill(entireProcessTree: true);
          session.Restart();
          return $"Error: command did not finish within {timeoutSeconds} seconds";
      }
      ```

      ```go Go
      // executeWithTimeout runs a command, replacing the session if the command hangs.
      func executeWithTimeout(session *BashSession, command string, timeoutSeconds int) string {
      	done := make(chan string, 1)
      	go func() { done <- session.ExecuteCommand(command) }()

      	select {
      	case result := <-done:
      		return result
      	case <-time.After(time.Duration(timeoutSeconds) * time.Second):
      		// The group is the shell and every process the command started
      		syscall.Kill(-session.cmd.Process.Pid, syscall.SIGKILL)
      		session.Restart()
      		return fmt.Sprintf("Error: command did not finish within %d seconds", timeoutSeconds)
      	}
      }
      ```

      ```java Java
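      import java.util.concurrent.ExecutorService;
      import java.util.concurrent.Executors;
      import java.util.concurrent.Future;
      import java.util.concurrent.TimeUnit;
      import java.util.concurrent.TimeoutException;

      // Run a command in the session, replacing the session if the command hangs.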
      String executeWithTimeout(BashSession session, String command, int timeoutSeconds) throws Exception {
          ExecutorService pool = Executors.newSingleThreadExecutor();
          try {
              Future<String> future = pool.submit(() -> session.executeCommand(command));
              return future.get(timeoutSeconds, TimeUnit.SECONDS);
          } catch (TimeoutException e) {
              // Stop the shell and every process it started, then start a fresh session
              session.process.descendants().forEach(ProcessHandle::destroyForcibly);
              session.process.destroyForcibly();
              session.restart();
              return "Error: command did not finish within " + timeoutSeconds + " seconds";
          } finally {
              pool.shutdownNow();
          }
      }
      ```

      ```php PHP
      // Run a command but give up if it does not finish within the deadline. PHP blocks on
      // pipe reads, so the deadline lives inside the read loop: stream_select() waits for
      // readable output before each fgets() so the loop can check the deadline.
      function executeWithTimeout(BashSession $session, string $command, int $timeout = 30): string
      {
          $sentinel = '__CLAUDE_BASH_DONE_' . bin2hex(random_bytes(16)) . '__'; // unique for each call
          fwrite($session->stdin, "{$command}\necho {$sentinel}\n");
          fflush($session->stdin);

          $deadline = microtime(true) + $timeout;
          $output = '';
          while (microtime(true) < $deadline) {
              $read = [$session->output];
              $write = null;
              $except = null;
              if (stream_select($read, $write, $except, 1) === 0) {
                  continue; // no output yet; check the deadline again
              }
              $line = fgets($session->output);
              if ($line === false || str_contains($line, $sentinel)) {
                  return $output; // this command's output is complete
              }
              $output .= $line;
          }

          // The group is the shell and every process the command started
          posix_kill(-proc_get_status($session->process)['pid'], 9); // 9 = SIGKILL
          $session->restart();
          return "Error: command did not finish within {$timeout} seconds";
      }
      ```

      ```ruby Ruby
      require "timeout"

      # Run a command in the session, replacing the session if the command hangs.
      def execute_with_timeout(session, command, timeout: 30)
        Timeout.timeout(timeout) { session.execute_command(command) }
      rescue Timeout::Error
        # The group is the shell and every process the command started
        Process.kill("KILL", -session.wait_thread.pid)
        session.restart
        "Error: command did not finish within #{timeout} seconds"
      end
      ```

      ```rust Rust
      use std::{io, time::Duration};

      /// Runs a command in the session, replacing the session if the command hangs.
      async fn execute_with_timeout(
          session: &mut BashSession,
          command: &str,
          timeout: Duration,
      ) -> io::Result<String> {
          if let Ok(output) = tokio::time::timeout(timeout, session.execute_command(command)).await {
              return output;
          }

          // Kills the shell and every process the command started, then starts a new shell
          session.restart().await?;
          Ok(format!(
              "Error: command did not finish within {} seconds",
              timeout.as_secs()
          ))
      }
      ```
    </CodeGroup>

    The kill stops the hung command and the processes it started. The restart gives the next command a fresh shell, so the earlier working directory and environment variables are gone. Return the message as an error `tool_result` (see [Handle errors](https://platform.claude.com/docs/en/agents-and-tools/tool-use/bash-tool#handle-errors)), which marks the tool call as failed.
  </Accordion>

  <Accordion title="Maintain session state">
    Run every command in the same bash session so that environment variables and the working directory carry over from one command to the next:

    <CodeGroup exclude="shell">
      ```python Python
      # Commands run in the same session maintain state
      commands = [
          "cd /tmp",
          "echo 'Hello' > test.txt",
          "cat test.txt",  # The session is still in /tmp
      ]
      ```

      ```typescript TypeScript
      // Commands run in the same session maintain state
      const commands = [
        "cd /tmp",
        "echo 'Hello' > test.txt",
        "cat test.txt" // The session is still in /tmp
      ];
      ```

      ```csharp C#
      // Commands run in the same session maintain state
      string[] commands =
      [
          "cd /tmp",
          "echo 'Hello' > test.txt",
          "cat test.txt", // The session is still in /tmp
      ];
      ```

      ```go Go
      // Commands run in the same session maintain state
      commands := []string{
      	"cd /tmp",
      	"echo 'Hello' > test.txt",
      	"cat test.txt", // The session is still in /tmp
      }
      ```

      ```java Java
      import java.util.List;

      // Commands run in the same session maintain state
      List<String> commands = List.of(
          "cd /tmp",
          "echo 'Hello' > test.txt",
          "cat test.txt" // The session is still in /tmp
      );
      ```

      ```php PHP
      // Commands run in the same session maintain state
      $commands = [
          'cd /tmp',
          "echo 'Hello' > test.txt",
          'cat test.txt', // The session is still in /tmp
      ];
      ```

      ```ruby Ruby
      # Commands run in the same session maintain state
      commands = [
        "cd /tmp",
        "echo 'Hello' > test.txt",
        "cat test.txt" # The session is still in /tmp
      ]
      ```

      ```rust Rust
      // Commands run in the same session maintain state
      let commands = [
          "cd /tmp",
          "echo 'Hello' > test.txt",
          "cat test.txt", // The session is still in /tmp
      ];
      ```
    </CodeGroup>
  </Accordion>

  <Accordion title="Handle large outputs">
    Truncate large outputs before returning them to Claude. The API doesn’t truncate tool results, and it rejects an oversized request:

    <CodeGroup exclude="shell">
      ```python Python
      def truncate_output(output, max_lines=100):
          lines = output.split("\n")
          if len(lines) > max_lines:
              truncated = "\n".join(lines[:max_lines])
              return f"{truncated}\n\n... Output truncated ({len(lines)} total lines) ..."
          return output
      ```

      ```typescript TypeScript
      function truncateOutput(output: string, maxLines = 100): string {
        const lines = output.split("\n");
        if (lines.length > maxLines) {
          const truncated = lines.slice(0, maxLines).join("\n");
          return `${truncated}\n\n... Output truncated (${lines.length} total lines) ...`;
        }
        return output;
      }
      ```

      ```csharp C#
      string TruncateOutput(string output, int maxLines = 100)
      {
          var lines = output.Split('\n');
          if (lines.Length > maxLines)
          {
              var truncated = string.Join("\n", lines.Take(maxLines));
              return $"{truncated}\n\n... Output truncated ({lines.Length} total lines) ...";
          }
          return output;
      }
      ```

      ```go Go
      import (
      	"fmt"
      	"strings"
      )

      func truncateOutput(output string, maxLines int) string {
      	lines := strings.Split(output, "\n")
      	if len(lines) > maxLines {
      		truncated := strings.Join(lines[:maxLines], "\n")
      		return fmt.Sprintf("%s\n\n... Output truncated (%d total lines) ...", truncated, len(lines))
      	}
      	return output
      }
      ```

      ```java Java
      import java.util.Arrays;

      String truncateOutput(String output, int maxLines) {
          String[] lines = output.split("\n", -1);
          if (lines.length > maxLines) {
              String truncated = String.join("\n", Arrays.copyOf(lines, maxLines));
              return truncated + "\n\n... Output truncated (" + lines.length + " total lines) ...";
          }
          return output;
      }
      ```

      ```php PHP
      function truncateOutput(string $output, int $maxLines = 100): string
      {
          $lines = explode("\n", $output);
          if (count($lines) > $maxLines) {
              $truncated = implode("\n", array_slice($lines, 0, $maxLines));
              return "{$truncated}\n\n... Output truncated (" . count($lines) . ' total lines) ...';
          }
          return $output;
      }
      ```

      ```ruby Ruby
      def truncate_output(output, max_lines: 100)
        lines = output.split("\n", -1)
        return output unless lines.length > max_lines

        truncated = lines.first(max_lines).join("\n")
        "#{truncated}\n\n... Output truncated (#{lines.length} total lines) ..."
      end
      ```

      ```rust Rust
      fn truncate_output(output: &str, max_lines: usize) -> String {
          let lines: Vec<_> = output.lines().collect();
          let total = lines.len();
          if total > max_lines {
              let truncated = lines[..max_lines].join("\n");
              format!("{truncated}\n\n... Output truncated ({total} total lines) ...")
          } else {
              output.to_string()
          }
      }
      ```
    </CodeGroup>
  </Accordion>

  <Accordion title="Log all commands">
    Keep an audit trail. Route every command through one wrapper that records the command before it runs and the output after it completes. Because the command is logged first, one that hangs or breaks the session still leaves a record:

    <CodeGroup exclude="shell">
      ```python Python
      import logging

      logging.basicConfig(level=logging.INFO, format="%(asctime)s %(message)s")


      def execute_and_log(session, command):
          """Run a command in the session and keep an audit record of it."""
          logging.info("command=%r", command)
          output = session.execute_command(command)
          logging.info("output=%r", output[:200])  # first 200 characters
          return output
      ```

      ```typescript TypeScript
      // Run a command in the session and keep an audit record of it.
      async function executeAndLog(session: BashSession, command: string): Promise<string> {
        console.error(`command=${JSON.stringify(command)}`);
        const output = await session.executeCommand(command);
        console.error(`output=${JSON.stringify(output.slice(0, 200))}`); // first 200 characters
        return output;
      }
      ```

      ```csharp C#
      // Run a command in the session and keep an audit record of it.
      static string ExecuteAndLog(BashSession session, string command)
      {
          Console.Error.WriteLine($"command={command}");
          var output = session.ExecuteCommand(command);
          Console.Error.WriteLine($"output={output[..Math.Min(output.Length, 200)]}"); // first 200 characters
          return output;
      }
      ```

      ```go Go
      import "log"

      // executeAndLog runs a command in the session and keeps an audit record of it.
      func executeAndLog(session *BashSession, command string) string {
      	log.Printf("command=%q", command)
      	output := session.ExecuteCommand(command)
      	log.Printf("output=%q", output[:min(len(output), 200)]) // first 200 characters
      	return output
      }
      ```

      ```java Java
      import java.io.IOException;
      import java.util.logging.Logger;

      static final Logger AUDIT = Logger.getLogger("bash-audit");

      // Run a command in the session and keep an audit record of it.
      String executeAndLog(BashSession session, String command) throws IOException {
          AUDIT.info("command=" + command);
          String output = session.executeCommand(command);
          AUDIT.info("output=" + output.substring(0, Math.min(output.length(), 200))); // first 200 characters
          return output;
      }
      ```

      ```php PHP
      // Run a command in the session and keep an audit record of it.
      function executeAndLog(BashSession $session, string $command): string
      {
          error_log("command={$command}");
          $output = $session->executeCommand($command);
          error_log('output=' . substr($output, 0, 200)); // first 200 characters
          return $output;
      }
      ```

      ```ruby Ruby
      require "logger"

      AUDIT = Logger.new($stderr)

      # Run a command in the session and keep an audit record of it.
      def execute_and_log(session, command)
        AUDIT.info("command=#{command.inspect}")
        output = session.execute_command(command)
        AUDIT.info("output=#{output[0, 200].inspect}") # first 200 characters
        output
      end
      ```

      ```rust Rust
      /// Runs a command in the session and keeps an audit record of it.
      async fn execute_and_log(session: &mut BashSession, command: &str) -> std::io::Result<String> {
          eprintln!("command={command:?}");
          let output = session.execute_command(command).await?;
          let start = format!("{output:.200}"); // first 200 characters
          eprintln!("output={start:?}");
          Ok(output)
      }
      ```
    </CodeGroup>

    The records go to `stderr` by default; point them at a file or your logging pipeline to keep them. Include whatever ties the record to the request in your application, such as the end user and the `tool_use_id`.
  </Accordion>
</AccordionGroup>
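
These practices usually meet in one handler. The following is a minimal sketch that logs a command, runs it, truncates the output, and builds the `tool_result` block, setting `is_error` when the command times out. The `handle_bash_call` name and the `run` callable are hypothetical: the sketch assumes `run` returns the command output, or raises `TimeoutError` after it has killed and restarted the session.

```python
import logging

logger = logging.getLogger("bash-audit")


def truncate_output(output, max_lines=100):
    """Keep the first max_lines lines and note how many there were in total."""
    lines = output.split("\n")
    if len(lines) > max_lines:
        kept = "\n".join(lines[:max_lines])
        return f"{kept}\n\n... Output truncated ({len(lines)} total lines) ..."
    return output


def handle_bash_call(tool_use_id, command, run):
    """Hypothetical helper: log, run, and truncate one command as a tool_result block."""
    # Log before running so a hung command still leaves a record
    logger.info("tool_use_id=%s command=%r", tool_use_id, command)
    result = {"type": "tool_result", "tool_use_id": tool_use_id}
    try:
        # Assumption: run() raises TimeoutError after replacing a hung session
        output = run(command)
    except TimeoutError as error:
        output = f"Error: {error}"
        result["is_error"] = True  # marks the tool call as failed
    logger.info("tool_use_id=%s output=%r", tool_use_id, output[:200])
    result["content"] = truncate_output(output)
    return result
```

Passing `run` as an argument keeps the handler independent of how the session is implemented, so you can test it with a stub instead of a live shell.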

## Security

<Warning>
  Your application runs whatever command Claude requests. Run the session in an isolated environment, such as a container or a virtual machine, as the least-privileged user that can do the work. Treat every command as untrusted input.
</Warning>
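
One way to isolate the session is to start bash inside a container instead of on the host. The following is a minimal sketch, assuming Docker is installed; the image, the container name, the limit values, and both function names are illustrative assumptions, not requirements of the tool.

```python
import subprocess


def sandboxed_bash_argv(name, image="debian:stable-slim"):
    """Hypothetical helper: build a `docker run` command for a locked-down bash process."""
    # Assumption: the image and the limit values are examples; tune them for your workload
    return [
        "docker", "run", "--rm", "-i", "--name", name,
        "--network", "none",                      # no network access
        "--read-only",                            # read-only root filesystem
        "--tmpfs", "/tmp", "--workdir", "/tmp",   # writable scratch space only
        "--user", "65534:65534",                  # unprivileged user and group
        "--cap-drop", "ALL",
        "--security-opt", "no-new-privileges",
        "--memory", "512m", "--cpus", "1", "--pids-limit", "128",
        image, "bash",
    ]


def start_sandboxed_shell(name):
    """Hypothetical helper: start the container and return a handle to its pipes."""
    return subprocess.Popen(
        sandboxed_bash_argv(name),
        stdin=subprocess.PIPE,
        stdout=subprocess.PIPE,
        stderr=subprocess.STDOUT,
        text=True,
    )
```

Start from these restrictions and loosen only what the task needs; for example, installing packages requires network access. Killing the local `docker` client may leave the container running, so a timeout handler would stop it by name with `docker kill`.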

Beyond isolation, add these controls:

* Validate commands before running them, with an allowlist rather than a blocklist. See [Implement the bash tool](https://platform.claude.com/docs/en/agents-and-tools/tool-use/bash-tool#implement-the-bash-tool).
* Set resource limits on the shell process (CPU, memory, and disk), for example with `ulimit`.
* Log every command and its output so you can audit what ran.
* Redact credentials and other secrets from output before returning it to Claude.
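
The resource limit and redaction controls might look like the following sketch, which assumes bash on Linux. The limit values, the regular expressions, and the function names are illustrative assumptions; pattern matching catches only the formats it knows about.

```python
import re

# Assumption: example limits. -t is CPU seconds per process, -v is virtual memory in KiB,
# and -f is the largest file a process may write, in 1024-byte blocks.
LIMITS = "ulimit -t 60 && ulimit -v 1048576 && ulimit -f 102400"

# Assumption: example patterns, not a complete list of secret formats
SECRET_PATTERNS = [
    (re.compile(r"(?i)\b([A-Z0-9_]*(?:KEY|TOKEN|SECRET|PASSWORD)[A-Z0-9_]*)=\S+"), r"\1=[REDACTED]"),
    (re.compile(r"(?i)(Authorization:\s*Bearer)\s+\S+"), r"\1 [REDACTED]"),
]


def limited_shell_argv():
    """Hypothetical helper: set the limits, then replace the launcher with the session shell."""
    return ["bash", "-c", f"{LIMITS} && exec bash"]


def redact(output, known_secrets=()):
    """Hypothetical helper: mask known secret values first, then common patterns."""
    for secret in known_secrets:
        if secret:
            output = output.replace(secret, "[REDACTED]")
    for pattern, replacement in SECRET_PATTERNS:
        output = pattern.sub(replacement, output)
    return output


print(redact("API_KEY=abc123 loaded"))  # API_KEY=[REDACTED] loaded
```

Without `-H` or `-S`, the bash `ulimit` builtin sets both the soft and the hard limit, so an unprivileged command in the session can’t raise them again. Child processes inherit the limits.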

## Pricing

The bash tool definition adds the following input tokens to each request. These tokens are in addition to the per-model [tool use system prompt](https://platform.claude.com/docs/en/agents-and-tools/tool-use/overview#pricing) that applies whenever any tool is present.

| Model | Additional input tokens |
| ----- | ----- |
| Claude 4.7 and later models and Claude Mythos Preview | 325 tokens |
| Claude 4.6 and earlier models | 244 tokens |

The tool results you return to Claude also consume input tokens, including:

* Command outputs (stdout/stderr)
* Error messages
* Large file contents
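
A rough estimate shows how these costs add up over a multi-turn loop. The following sketch assumes one bash call per turn and that every earlier tool result is resent with each later request. It ignores prompt caching, the tool use system prompt, and all other message content. The group labels, the function name, and the sample result sizes are hypothetical.

```python
# Definition tokens per request, from the pricing table (the keys are hypothetical labels)
DEFINITION_TOKENS = {"4.7-and-later": 325, "4.6-and-earlier": 244}


def estimate_bash_input_tokens(model_group, result_tokens):
    """Hypothetical helper: sum bash-related input tokens across a tool loop."""
    definition = DEFINITION_TOKENS[model_group]
    total = definition  # the first request carries no tool results yet
    history = 0
    for tokens in result_tokens:
        history += tokens  # assumption: earlier results stay in the conversation
        total += definition + history
    return total


# Three results mean four requests: 4 * 325 + (500 + 2500 + 2800)
print(estimate_bash_input_tokens("4.7-and-later", [500, 2000, 300]))  # 7100
```

In this example the definition accounts for 1,300 of the 7,100 tokens, so truncating a large early output saves more than its own size.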

See [tool use pricing](https://platform.claude.com/docs/en/agents-and-tools/tool-use/overview#pricing) for complete pricing details.

## Common patterns

### Development workflows

* Running tests: `pytest && coverage report`
* Building projects: `npm install && npm run build`
* Running Git operations: `git status && git add . && git commit -m "message"`
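
A chain joined with `&&` stops at the first command that fails, and a failure can be silent. One option is to append the exit status so Claude can tell whether the whole chain ran. The following is a minimal sketch; the function names and the status line format are assumptions, and `run_once` stands in for your persistent session.

```python
import subprocess


def with_exit_status(command):
    """Hypothetical helper: print the exit status of the last command that ran."""
    return f'{command}\necho "exit status: $?"'


def run_once(command):
    """Assumption: a one-off shell standing in for the persistent session."""
    completed = subprocess.run(
        ["bash", "-c", command],
        stdout=subprocess.PIPE,
        stderr=subprocess.STDOUT,
        text=True,
    )
    return completed.stdout


# `false` fails without printing anything, so `echo deploy` never runs
print(run_once(with_exit_status("echo build && false && echo deploy")), end="")
# build
# exit status: 1
```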

For guidance on using Git as a checkpoint-and-recovery mechanism in long-running agent workflows, see [state management best practices](https://platform.claude.com/docs/en/build-with-claude/prompt-engineering/claude-prompting-best-practices#state-management-best-practices).

### File operations

* Processing data: `wc -l *.csv && ls -lh *.csv`
* Searching files: `find . -name "*.py" | xargs grep "pattern"`
* Creating backups: `tar -czf backup.tar.gz ./data`
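
By default, `xargs` splits its input on whitespace, so a file name that contains a space becomes two arguments. The following sketch compares the default behavior with NUL-delimited names (`-print0` and `-0`). The `run_in` helper and the file name are illustrative assumptions.

```python
import subprocess
import tempfile
from pathlib import Path


def run_in(directory, command):
    """Hypothetical helper: run one command in a directory and return its stdout."""
    completed = subprocess.run(
        ["bash", "-c", command], cwd=directory, capture_output=True, text=True
    )
    return completed.stdout


with tempfile.TemporaryDirectory() as directory:
    # Assumption: a sample file whose name contains a space
    Path(directory, "my script.py").write_text("pattern\n")
    # grep receives "./my" and "script.py", neither of which exists
    split = run_in(directory, 'find . -name "*.py" | xargs grep -l "pattern"')
    # grep receives the full name as one argument
    safe = run_in(directory, 'find . -name "*.py" -print0 | xargs -0 grep -l "pattern"')

print(repr(split))  # ''
print(repr(safe))  # './my script.py\n'
```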

### System tasks

* Checking resources: `df -h && free -m`
* Managing processes: `ps aux | grep python`
* Setting up the environment: `export PATH="$PATH:/new/path" && echo "$PATH"`
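
An `export` affects only the shell that runs it and that shell’s child processes, so it helps later tool calls only if they reuse the same process. The following sketch shows the difference. `MiniSession` is a hypothetical, stripped-down session that marks the end of each command’s output with a sentinel line and has no timeout handling.

```python
import subprocess
import uuid


class MiniSession:
    """Hypothetical minimal session: one bash process shared by every command."""

    def __init__(self):
        self.process = subprocess.Popen(
            ["bash"],
            stdin=subprocess.PIPE,
            stdout=subprocess.PIPE,
            stderr=subprocess.STDOUT,
            text=True,
        )

    def run(self, command):
        sentinel = f"__DONE_{uuid.uuid4().hex}__"  # unique for each call
        self.process.stdin.write(f"{command}\necho {sentinel}\n")
        self.process.stdin.flush()
        lines = []
        for line in self.process.stdout:
            if sentinel in line:
                break  # this command's output is complete
            lines.append(line)
        return "".join(lines)

    def close(self):
        self.process.stdin.close()  # bash exits at end of input
        self.process.wait()
        self.process.stdout.close()


session = MiniSession()
session.run('export PATH="$PATH:/new/path"')
persistent = session.run('echo "$PATH"')
session.close()

# A separate shell never saw the export
fresh = subprocess.run(["bash", "-c", 'echo "$PATH"'], capture_output=True, text=True).stdout

print("/new/path" in persistent)  # True
print("/new/path" in fresh)  # False
```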

## Limitations

* **No interactive commands:** The session can’t run `vim`, `less`, password prompts, or any command that waits for input on stdin.
* **No GUI applications:** The session is command-line only.
* **Session scope:** Bash session state is client-side. Your application must keep the shell session alive between turns.
* **Output limits:** The API doesn’t truncate tool results (an oversized request is rejected). Truncate large outputs in your application before returning them to Claude.
* **No streaming:** Output reaches Claude only when your application returns the `tool_result` in the next request.
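
If your session sends commands through the shell’s stdin, a command that reads stdin can consume the lines you send next or wait indefinitely. One mitigation is to redirect each command’s stdin from `/dev/null` and turn off common pagers and prompts. The following is a minimal sketch under that assumption; the function names and the choice of environment variables are illustrative.

```python
import os
import subprocess

# Assumption: an example set of variables that discourage pagers and Git prompts
NONINTERACTIVE_ENV = {**os.environ, "PAGER": "cat", "GIT_PAGER": "cat", "GIT_TERMINAL_PROMPT": "0"}


def without_stdin(command):
    """Hypothetical helper: give the command an empty stdin.

    A brace group runs in the current shell, so cd and export still persist.
    """
    return f"{{ {command}\n}} < /dev/null"


def feed_shell(script):
    """Hypothetical helper: send a script through the shell's stdin, as a session would."""
    completed = subprocess.run(
        ["bash"], input=script, capture_output=True, text=True, env=NONINTERACTIVE_ENV
    )
    return completed.stdout


# cat reads the next line as data, so bash never runs it
print(feed_shell("cat\necho done\n"), end="")  # echo done
# cat sees end of input immediately, and the next line runs
print(feed_shell(without_stdin("cat") + "\necho done\n"), end="")  # done
```

Programs that read from the terminal directly rather than from stdin can still block, so keep the command timeout in place.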

## Combining with other tools

The bash tool pairs well with the [Text editor tool](https://platform.claude.com/docs/en/agents-and-tools/tool-use/text-editor-tool): Claude edits a file with the text editor tool, then requests the command that runs it with the bash tool.
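
With both tools in a request, your application routes each `tool_use` block by name. The following is a minimal sketch that treats response content as plain dictionaries. The text editor `type` and `name` values are assumptions to confirm on that tool’s page, and the dispatcher and stub handlers are hypothetical.

```python
TOOLS = [
    {"type": "bash_20250124", "name": "bash"},
    # Assumption: confirm the current version and name on the Text editor tool page
    {"type": "text_editor_20250728", "name": "str_replace_based_edit_tool"},
]


def dispatch_tool_calls(content, handlers):
    """Hypothetical helper: run each tool_use block in order and collect the results."""
    results = []
    for block in content:
        if block["type"] != "tool_use":
            continue  # skip text and other block types
        result = {"type": "tool_result", "tool_use_id": block["id"]}
        handler = handlers.get(block["name"])
        if handler is None:
            result["content"] = f"Error: unknown tool {block['name']}"
            result["is_error"] = True
        else:
            result["content"] = handler(block["input"])
        results.append(result)
    return results


# Stub handlers; real ones would call your bash session and file editor
handlers = {
    "bash": lambda tool_input: f"ran {tool_input['command']}",
    "str_replace_based_edit_tool": lambda tool_input: f"edited {tool_input['path']}",
}
```

Running the blocks in order means an edit finishes before a later command reads the file. Point both handlers at the same filesystem so the command sees the edit.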

<Note>
  If you’re also using the [Code execution tool](https://platform.claude.com/docs/en/agents-and-tools/tool-use/code-execution-tool), Claude has access to two separate execution environments: your local bash session and Anthropic’s sandboxed container. State is not shared between them. See [Using code execution with other execution tools](https://platform.claude.com/docs/en/agents-and-tools/tool-use/code-execution-tool#using-code-execution-with-other-execution-tools) for guidance on prompting Claude to distinguish between environments.
</Note>

## Next steps

<CardGroup cols={2}>
  <Card title="Text editor tool" icon="file" href="https://platform.claude.com/docs/en/agents-and-tools/tool-use/text-editor-tool">
    View and modify text files to debug, fix, and improve code.
  </Card>

  <Card title="Tool use with Claude" icon="tool" href="https://platform.claude.com/docs/en/agents-and-tools/tool-use/overview">
    Connect Claude to external tools and APIs. See where tools run, when Claude calls them, and which tool fits your task.
  </Card>
</CardGroup>

## Availability

The bash tool is available on every model and is eligible for zero data retention and HIPAA readiness.

### API support

#### Claude API, [Amazon Bedrock](https://platform.claude.com/docs/en/build-with-claude/claude-in-amazon-bedrock), [Amazon Bedrock (bedrock-runtime)](https://platform.claude.com/docs/en/build-with-claude/claude-on-amazon-bedrock-legacy), [Claude Platform on AWS](https://platform.claude.com/docs/en/build-with-claude/claude-platform-on-aws), [Claude Models on Google Cloud (Anthropic managed)](https://platform.claude.com/docs/en/build-with-claude/claude-models-on-google-cloud/anthropic-managed), [Claude Models on Google Cloud (Google managed)](https://platform.claude.com/docs/en/build-with-claude/claude-models-on-google-cloud/google-managed), [Microsoft Foundry](https://platform.claude.com/docs/en/build-with-claude/claude-in-microsoft-foundry)

| API | Status | Models |
| ----- | ----- | ----- |
| [Messages API](https://platform.claude.com/docs/en/build-with-claude/working-with-messages) | Available | [All models](https://platform.claude.com/docs/en/models/overview) |

### Data handling

[Data handling overview](https://platform.claude.com/docs/en/manage-claude/api-and-data-retention#feature-eligibility)

| Item | Zero data retention | HIPAA |
| ----- | ----- | ----- |
| Status | Eligible (restrictions apply to [Covered Models](https://platform.claude.com/docs/en/manage-claude/api-and-data-retention#model-specific-data-retention-requirements)) | Eligible |
| Details | Client-side tool run in your environment. | — |

Applicable endpoints:

* `/v1/messages` with the `bash` tool