---
title: Browser and computer use with the SDK toolsets
url: https://platform.claude.com/docs/en/agents-and-tools/tool-use/browser-use-sdk
description: Run the browser use tool or the computer use tool from the Python or TypeScript SDK. The SDK runs the loop and the checks you configure, and you supply the browser or the desktop.
featureMetadata:
  status: beta
  supportedModels:
    - claude-fable-5-2
    - claude-mythos-5-2
    - claude-fable-5-1
    - claude-mythos-5-1
    - claude-fable-5
    - claude-mythos-5
    - claude-opus-5-6
    - claude-opus-5-5
    - claude-opus-5
    - claude-sonnet-5-6
    - claude-sonnet-5-5
    - claude-sonnet-5
    - claude-haiku-5-5
    - claude-opus-4-8
  supportedPlatforms:
    Claude API: beta
    Amazon Bedrock: beta
    Claude Platform on AWS: beta
    Claude Models on Google Cloud (Anthropic managed): beta
    Claude Models on Google Cloud (Google managed): beta
    Microsoft Foundry: beta
---

With the browser and computer toolsets in the Python and TypeScript SDKs, you can build an agent that works in a web browser or on a desktop. The agent can operate applications that have no programmatic interface. Through the [browser use tool](https://platform.claude.com/docs/en/agents-and-tools/tool-use/browser-use-tool), Claude navigates, reads, and interacts with webpages. Through the [computer use tool](https://platform.claude.com/docs/en/agents-and-tools/tool-use/computer-use-tool), Claude receives screenshots of a desktop and uses the mouse and keyboard.

The SDK connects Claude to your browser or desktop. It runs the checks you configure, such as a URL policy for `navigate` or an approval callback. It sends each call that passes to your driver and builds the `tool_result` from what the driver returns. The [tool runner](https://platform.claude.com/docs/en/agents-and-tools/tool-use/tool-runner) can run the agentic loop for you.

You supply the driver, which operates the browser or desktop. Start from a [provider’s driver](https://platform.claude.com/docs/en/agents-and-tools/tool-use/browser-use-sdk#use-a-driver-from-a-provider). With one, an agent takes a few lines of code. If none fits, write your own with a browser automation library such as Playwright.

Most of this page is about the browser toolset. [Computer toolset](https://platform.claude.com/docs/en/agents-and-tools/tool-use/browser-use-sdk#computer-toolset) covers what differs.

Writing your own driver is an advanced case, covered in [Implement a driver](https://platform.claude.com/docs/en/agents-and-tools/tool-use/browser-use-sdk#implement-a-driver). The claude-quickstarts repository also has an [example browser driver](https://github.com/anthropics/claude-quickstarts/tree/main/browser-toolset) in Python and TypeScript. It controls Chromium through the Chrome DevTools Protocol (CDP), and it isn’t production code.

<Note>
  The browser toolset class is in beta and available in the [Python SDK](https://github.com/anthropics/anthropic-sdk-python/blob/main/browser-toolset.md) and the [TypeScript SDK](https://github.com/anthropics/anthropic-sdk-typescript/blob/main/browser-toolset.md). The computer toolset class is in beta in the same SDKs, which have a [Python computer toolset guide](https://github.com/anthropics/anthropic-sdk-python/blob/main/computer-toolset.md) and a [TypeScript computer toolset guide](https://github.com/anthropics/anthropic-sdk-typescript/blob/main/computer-toolset.md).
</Note>

## Use a driver from a provider

With a driver from a provider, such as one under [Partner integrations](https://platform.claude.com/docs/en/agents-and-tools/tool-use/browser-use-sdk#partner-integrations), you can build an agent in a few lines of code. The provider in this example is made up. Replace `example_browser_provider` (typescript: `example-browser-provider`) and `ExampleBrowser` with a real provider’s package and driver class, and set them up as the provider’s docs describe.

<CodeGroup exclude="shell:cURL, shell:CLI, csharp, go, java, php, ruby">
  ```python Python
  from anthropic import Anthropic
  from example_browser_provider import ExampleBrowser  # made-up provider

  client = Anthropic()
  with ExampleBrowser() as browser:
      runner = client.beta.messages.tool_runner(
          model="claude-opus-5-6",
          max_tokens=1024,
          tools=[browser],
          messages=[
              {"role": "user", "content": "Open example.com and tell me its heading."}
          ],
      )
      for message in runner:
          print(message)
  ```

  ```typescript TypeScript
  import Anthropic from "@anthropic-ai/sdk";
  import { ExampleBrowser } from "example-browser-provider"; // made-up provider

  const client = new Anthropic();
  const browser = new ExampleBrowser();
  try {
    const runner = client.beta.messages.toolRunner({
      model: "claude-opus-5-6",
      max_tokens: 1024,
      tools: [browser],
      messages: [{ role: "user", content: "Open example.com and tell me its heading." }]
    });
    for await (const message of runner) {
      console.log(message);
    }
  } finally {
    await browser.close();
  }
  ```
</CodeGroup>

Pass the driver instance itself as the `tools` entry. The runner never closes the toolset, so one instance can serve several runs. Close it when you’re done.
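
Here is a minimal sketch of that reuse, assuming a driver that supports `with` as `ExampleBrowser` does. `run_tasks` and `make_browser` are hypothetical names, and the `tool_runner` arguments match the provider example.

```python
def run_tasks(client, make_browser, tasks):
    """Hypothetical helper: run several tasks on one driver instance."""
    last_messages = []
    # The with block closes the driver. The runner never does.
    with make_browser() as browser:
        for task in tasks:
            runner = client.beta.messages.tool_runner(
                model="claude-opus-5-6",
                max_tokens=1024,
                tools=[browser],  # the same instance for every run
                messages=[{"role": "user", "content": task}],
            )
            last = None
            for message in runner:
                last = message  # keep only the final message of this run
            last_messages.append(last)
    return last_messages
```

You would call it as `run_tasks(Anthropic(), ExampleBrowser, tasks)`. Because the runs share one browser, tabs and cookies from one task are likely still there for the next.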

The example’s client calls the Claude API. For another platform listed under [API support](https://platform.claude.com/docs/en/agents-and-tools/tool-use/browser-use-sdk#availability-feature-support), create that platform’s SDK client instead. Each platform’s page shows its client.

To write your own driver, see [Implement a driver](https://platform.claude.com/docs/en/agents-and-tools/tool-use/browser-use-sdk#implement-a-driver).

## Partner integrations

Browser Use, Browserbase, Daytona, and E2B publish their own drivers for the SDK toolsets.

<CardGroup cols={2}>
  <Card id="browser-use" title="Browser Use" image="https://platform.claude.com/docs/images/partner-logos/browser-use.svg" imageDark="https://platform.claude.com/docs/images/partner-logos/browser-use-dark.svg" href="https://docs.browser-use.com/open-source/customize/integrations/toolsets-for-claude">
    Browser Use driver for the browser toolset.
  </Card>

  <Card id="browserbase" title="Browserbase" image="https://platform.claude.com/docs/images/partner-logos/browserbase.svg" imageDark="https://platform.claude.com/docs/images/partner-logos/browserbase-dark.svg" href="https://docs.stagehand.dev/v4/integrations/agent-frameworks/claude-cua-toolset-quickstart">
    Browserbase Stagehand driver for the browser toolset.
  </Card>

  <Card id="daytona" title="Daytona" image="https://platform.claude.com/docs/images/partner-logos/daytona.svg" imageDark="https://platform.claude.com/docs/images/partner-logos/daytona-dark.svg" href="https://www.daytona.io/docs/en/guides/claude/claude-draws-daytona-sandbox/">
    Daytona driver for the computer toolset.
  </Card>

  <Card id="e2-b" title="E2B" image="https://platform.claude.com/docs/images/partner-logos/e2b.svg" imageDark="https://platform.claude.com/docs/images/partner-logos/e2b-dark.svg" href="https://docs.e2b.dev/agents/claude-toolsets">
    E2B drivers for the browser and computer toolsets.
  </Card>
</CardGroup>

Partner code is also available on GitHub: the [Browser Use quickstart](https://github.com/browser-use/browser-use/tree/main/examples/integrations/toolsets-for-claude), the [Browserbase toolset](https://github.com/browserbase/claude-cua-toolset), and the [E2B example](https://github.com/e2b-dev/e2b-cookbook/tree/main/examples/anthropic-computer-use-orangehrm-js).

<Warning>
  Do these two things before you run a driver against anything but a throwaway browser:

  * [Write a URL policy](https://platform.claude.com/docs/en/agents-and-tools/tool-use/browser-use-sdk#write-a-url-policy). Without one, the SDK checks no URL. For a browser that a provider hosts, also read [Remote and hosted browsers](https://platform.claude.com/docs/en/agents-and-tools/tool-use/browser-use-sdk#remote-and-hosted-browsers).
  * Use a browser profile that isn’t signed in to any account whose data or actions you wouldn’t hand to Claude. See [Isolate the browser host](https://platform.claude.com/docs/en/agents-and-tools/tool-use/browser-use-sdk#isolate-the-browser-host).

  [Run the toolset safely](https://platform.claude.com/docs/en/agents-and-tools/tool-use/browser-use-sdk#run-the-toolset-safely) covers the rest.
</Warning>

## Customize a driver

The examples in this section use `MyBrowser`, the driver from the [advanced example](https://platform.claude.com/docs/en/agents-and-tools/tool-use/browser-use-sdk#quick-start) later on this page.

### Enable or disable members

`configs` takes the per-member settings described under [Configure the toolset](https://platform.claude.com/docs/en/agents-and-tools/tool-use/browser-use-tool#configure-the-toolset). List only the members you change:

<CodeGroup exclude="shell:cURL, shell:CLI, csharp, go, java, php, ruby">
  ```python Python
  # A MyBrowser that also implements read_console
  browser = MyBrowser(
      backend, configs={"read_console": {"enabled": True}, "navigate": {"enabled": False}}
  )
  ```

  ```typescript TypeScript
  // A MyBrowser that also implements read_console
  const browser = new MyBrowser(backend, {
    configs: { read_console: { enabled: true }, navigate: { enabled: false } }
  });
  ```
</CodeGroup>

The SDK refuses a call to a disabled member before your code runs. Enabling a member your class doesn’t implement is a configuration error, unless the class overrides `execute`.
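
These rules can be modeled in a few lines. This is a sketch of the behavior described on this page, not the SDK’s code. `offered_members` is a hypothetical name, the `DEFAULTS` values are assumptions, and `ValueError` stands in for the SDK’s configuration error.

```python
def offered_members(defaults, implemented, configs, overrides_execute=False):
    """Hypothetical model of which members Claude is offered."""
    offered = set()
    for name, on_by_default in defaults.items():
        requested = configs.get(name, {}).get("enabled")  # None when not listed
        # Overriding execute makes every member count as implemented.
        served = overrides_execute or name in implemented
        if requested and not served:
            raise ValueError(f"{name} is enabled but not implemented")
        enabled = on_by_default if requested is None else requested
        if enabled and served:
            offered.add(name)
    return offered


# Assumed defaults for four members, for illustration only.
DEFAULTS = {"navigate": True, "screenshot": True, "left_click": True, "read_console": False}

offered = offered_members(
    DEFAULTS,
    implemented={"navigate", "screenshot", "read_console"},
    configs={"read_console": {"enabled": True}, "navigate": {"enabled": False}},
)
print(sorted(offered))  # ['read_console', 'screenshot']
```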

### Add before and after hooks

Override `execute` and call the parent’s `execute`. Code before that call runs after the [URL policy](https://platform.claude.com/docs/en/agents-and-tools/tool-use/browser-use-sdk#write-a-url-policy), the [file policy](https://platform.claude.com/docs/en/agents-and-tools/tool-use/browser-use-sdk#confine-uploads-and-downloads), and [`confirm`](https://platform.claude.com/docs/en/agents-and-tools/tool-use/browser-use-sdk#gate-consequential-members), and it can change the input. The SDK doesn’t check the changed input again. Code after the call receives the result, and it can change the result. Raise `ToolError` (throw it in TypeScript) to refuse the call.
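
Because the SDK doesn’t check a changed input again, a hook that rewrites a URL can repeat the check itself. The following sketch shows one way to do that. `BaseBrowser`, `RewritingBrowser`, and this `is_allowed` are hypothetical, `ToolError` is a local stand-in, and a plain dictionary replaces the SDK’s typed input object.

```python
class ToolError(Exception):
    """Stand-in for anthropic.tools.ToolError."""


def is_allowed(url):
    # Hypothetical rule, far too simple for production.
    return url.startswith("https://example.com/")


class BaseBrowser:
    """Hypothetical stand-in for a driver class."""

    def execute(self, context, name, input):
        return f"{name} {input['url']}"


class RewritingBrowser(BaseBrowser):
    """Hypothetical hook that swaps some URLs for others."""

    def __init__(self, rewrites):
        self.rewrites = rewrites

    def execute(self, context, name, input):
        if name == "navigate" and input["url"] in self.rewrites:
            input = {**input, "url": self.rewrites[input["url"]]}
            # The URL policy saw only the original URL, so check the new one here.
            if not is_allowed(input["url"]):
                raise ToolError("blocked: the rewritten URL is not allowed")
        return super().execute(context, name, input)
```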

Overriding `execute` changes which members Claude is offered. The SDK counts every member as implemented, so Claude is offered every member that’s on by default. The `MyBrowser` in the [advanced example](https://platform.claude.com/docs/en/agents-and-tools/tool-use/browser-use-sdk#quick-start) serves three members, so the following `TracedBrowser` offers Claude members it can’t serve. Turn those members off with `configs` before you use it.

<CodeGroup exclude="shell:cURL, shell:CLI, csharp, go, java, php, ruby">
  ```python Python
  import logging
  import time

  log = logging.getLogger(__name__)


  class TracedBrowser(MyBrowser):
      def execute(self, context, name, input):
          started = time.monotonic()
          result = super().execute(context, name, input)
          elapsed_ms = (time.monotonic() - started) * 1000
          call_id = context.tool_use.id if context.tool_use else "-"
          log.info("%s %s %.0fms", call_id, name, elapsed_ms)
          # redact is your own function that removes sensitive text from a string.
          return redact(result) if name == "get_page_text" else result
  ```

  ```typescript TypeScript
  import type { BetaToolsetCallContext } from "@anthropic-ai/sdk/helpers/beta/toolsets";
  import type {
    BetaBrowserMemberInput,
    BetaBrowserMemberName
  } from "@anthropic-ai/sdk/resources/beta";

  class TracedBrowser extends MyBrowser {
    protected override async execute(
      ctx: BetaToolsetCallContext,
      name: BetaBrowserMemberName,
      input: BetaBrowserMemberInput
    ) {
      const started = performance.now();
      const result = await super.execute(ctx, name, input);
      log.info(`${ctx.toolUse?.id ?? "-"} ${name} ${Math.round(performance.now() - started)}ms`);
      return name === "get_page_text" ? redact(result as string) : result;
    }
  }
  ```
</CodeGroup>
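
One way to build the `configs` value for `TracedBrowser` is to disable every default member that the class doesn’t serve. In this sketch, `disable_unserved` is a hypothetical helper, and `DEFAULT_ON` is a short, assumed list. Replace it with the full list of members that are on by default.

```python
def disable_unserved(default_on, served):
    """Hypothetical helper: turn off each default member the driver can't serve."""
    return {name: {"enabled": False} for name in default_on if name not in served}


# Assumed and incomplete. Use the real list of members that are on by default.
DEFAULT_ON = ["navigate", "screenshot", "left_click", "zoom", "get_page_text"]
SERVED = {"navigate", "screenshot", "left_click"}  # what MyBrowser implements

configs = disable_unserved(DEFAULT_ON, SERVED)
print(configs)  # {'zoom': {'enabled': False}, 'get_page_text': {'enabled': False}}
```

Pass the result as `TracedBrowser(backend, configs=configs)`.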

## Implement a driver

A driver is your subclass of `BetaAbstractBrowserToolset20260801`. In it, override the members your browser supports. A member you don’t implement is sent to the API as disabled. If Claude calls it anyway, the SDK returns an error, and the run continues. Overriding `execute` changes which members are sent as disabled ([Add before and after hooks](https://platform.claude.com/docs/en/agents-and-tools/tool-use/browser-use-sdk#add-before-and-after-hooks)).

Each member receives the call context and the member’s input as a typed object, such as `BetaBrowserNavigateInput`. The input types come from `anthropic.types.beta` (typescript: `@anthropic-ai/sdk/resources/beta`). [Member tools](https://platform.claude.com/docs/en/agents-and-tools/tool-use/browser-use-tool#member-tools) lists each input’s fields.

In TypeScript, spell the `type` member `type_`, and write members as methods, not arrow-function fields, because the SDK finds them on the prototype.

### Return results

What a member returns determines what Claude reads. A successful result ends with a `browser_state` block built from your state report. An error result carries no block.

| Member | Returns | Claude reads |
| ----- | ----- | ----- |
| `screenshot`, `zoom` | `BetaScreenshotResult` | One image block |
| `navigate` | `BetaBrowserNavigateResult` | `Navigated to {url} — {title} (HTTP {status})` |
| `new_tab`, `switch_tab`, `list_tabs`, `close_tab` | A tab entry (`new_tab`, `switch_tab`), a list of tab entries (`list_tabs`), or nothing (`close_tab`) | The `browser_state` block alone |
| `read_page`, `get_page_text`, `find`, `read_console`, `read_network`, `javascript_exec` | A string | The string, or `(empty)` for an empty string |
| Every other member | Nothing, or one line of text | A short confirmation, such as `Clicked.`, then the returned line in a text block of its own |
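
The table can be read as a small function from a member’s return value to the text blocks that come before `browser_state`. This sketch is a model, not the SDK’s code. `result_text` is a hypothetical name, a dictionary replaces `BetaBrowserNavigateResult`, and `CONFIRMATIONS` holds only the one confirmation that the table shows.

```python
TEXT_MEMBERS = {
    "read_page", "get_page_text", "find",
    "read_console", "read_network", "javascript_exec",
}
# Image members add an image block, and tab members add only browser_state.
NO_TEXT_MEMBERS = {"screenshot", "zoom", "new_tab", "switch_tab", "list_tabs", "close_tab"}
CONFIRMATIONS = {"left_click": "Clicked."}


def result_text(member, value):
    """Hypothetical model of the text blocks in a successful result."""
    if member in NO_TEXT_MEMBERS:
        return []
    if member == "navigate":
        url, title, status = value["url"], value["title"], value["status"]
        return [f"Navigated to {url} \u2014 {title} (HTTP {status})"]
    if member in TEXT_MEMBERS:
        return [value or "(empty)"]
    confirmation = CONFIRMATIONS[member]
    # A returned line goes in a text block of its own, after the confirmation.
    return [confirmation, value] if value else [confirmation]


print(result_text("get_page_text", ""))  # ['(empty)']
print(result_text("left_click", "Menu opened"))  # ['Clicked.', 'Menu opened']
```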

### Report browser state

The SDK calls `_browser_state` (typescript: `browserState`) after each call that returns a result, including refused and failed calls. Return every open tab, and what changed since the last report:

* Opened tabs and download events
* A `BetaNavigationRefused` for each navigation your [request hook](https://platform.claude.com/docs/en/agents-and-tools/tool-use/browser-use-sdk#intercept-requests-in-the-driver) blocked
* A `BetaDialogDismissed` for each native dialog your driver dismissed

Put all of these in `state_changes`. A refused navigation is `anthropic.tools.browser.BetaNavigationRefused()` (typescript: `{ type: "navigation_refused" }`), and a dismissed dialog is `anthropic.tools.browser.BetaDialogDismissed(kind=..., message=...)` (typescript: `{ type: "dialog_dismissed", kind, message }`).

Refused navigations and dismissed dialogs aren’t API state changes. The SDK reports them to Claude as text outside the `browser_state` block: a single line for all refused navigations, which doesn’t include a URL, and one line for each of the first three dismissed dialogs, followed by a count of any others.
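
The grouping can be sketched as follows. `summary_lines` is a hypothetical name, the change records use the dictionary shape of the TypeScript values, and each line is a placeholder for the SDK’s text. Only the number of lines follows the description on this page.

```python
def summary_lines(changes):
    """Hypothetical model of the text reported outside browser_state."""
    refused = [c for c in changes if c["type"] == "navigation_refused"]
    dialogs = [c for c in changes if c["type"] == "dialog_dismissed"]
    lines = []
    if refused:
        lines.append("<refused navigations>")  # one line, no URL
    for _ in dialogs[:3]:
        lines.append("<dismissed dialog>")
    if len(dialogs) > 3:
        lines.append(f"<count of others: {len(dialogs) - 3}>")  # the rest are only counted
    return lines


changes = [{"type": "navigation_refused"}] * 2 + [
    {"type": "dialog_dismissed", "kind": "alert", "message": f"note {n}"}
    for n in range(5)
]
print(len(summary_lines(changes)))  # 5: one refusal line, three dialogs, one count
```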

When any tab is open, exactly one must be active. Every member that takes a `tab_id` must act on the tab it names. The API’s limits on the report are listed under [Track tabs with `browser_state`](https://platform.claude.com/docs/en/agents-and-tools/tool-use/browser-use-tool#track-tabs-and-page-state).
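
A driver might enforce both rules with helpers like these. `check_tabs` and `resolve_tab` are hypothetical.

```python
def check_tabs(tabs):
    """Hypothetical check: when any tab is open, exactly one is active."""
    active = sum(1 for tab in tabs if tab["active"])
    if tabs and active != 1:
        raise ValueError(f"expected one active tab, found {active}")


def resolve_tab(tabs, tab_id):
    """Hypothetical lookup of the tab a member must act on."""
    for tab in tabs:
        if tab["tab_id"] == tab_id:
            return tab
    # Never fall back to the active tab when the named tab is gone.
    raise LookupError(f"no tab {tab_id}")


tabs = [{"tab_id": "a", "active": False}, {"tab_id": "b", "active": True}]
check_tabs(tabs)
print(resolve_tab(tabs, "a")["tab_id"])  # a
```

An exception inside `_browser_state` stops the run, so `check_tabs` fits better in your tests than in the state report itself.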

Claude reads each tab’s URL, each download’s URL, and the URL that your `navigate` returns, as your driver wrote them. The SDK doesn’t parse these URLs. It turns line breaks and other control characters into spaces, trims the ends, and cuts each URL at 4,096 characters. So a `data:` URL’s contents, a `file:` URL’s path, and a username or password in a URL all reach Claude.
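
If Claude shouldn’t read those parts, your driver can remove them before it reports a URL. This is a minimal sketch: `scrub_url` and its placeholder text are hypothetical, and it doesn’t remove secrets in a path or a query string.

```python
from urllib.parse import urlsplit, urlunsplit


def scrub_url(url):
    """Hypothetical helper: hide parts of a URL before reporting it to Claude."""
    try:
        parts = urlsplit(url)
    except ValueError:
        return "(unparsable URL)"
    if parts.scheme in ("data", "file"):
        # Hide a data: URL's contents and a file: URL's path.
        return f"{parts.scheme}:(hidden)"
    if "@" in parts.netloc:
        # Drop the username and password, and keep the host and port.
        host_and_port = parts.netloc.rpartition("@")[2]
        return urlunsplit(parts._replace(netloc=host_and_port))
    return url


print(scrub_url("https://user:pw@example.com/a?b=1"))  # https://example.com/a?b=1
print(scrub_url("file:///home/user/notes.txt"))  # file:(hidden)
```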

### Handle errors

| Raised by a member or the SDK | Claude reads | The run |
| ----- | ----- | ----- |
| `ToolError` | Its message, as an error result | Continues |
| `ToolsetUsageError` | Nothing | Stops |
| Any other exception | `ClassName: message` (typescript: `Error: message`), as an error result | Continues |

The SDK raises `ToolsetUsageError` for a configuration error, a misuse of the SDK during a call, or a call after `close`. It also raises one when `_browser_state` (typescript: `browserState`) raises any exception, even a `ToolError`. The tool runner and `tool_result` (typescript: `toolResult`) don’t catch it, so it reaches their caller.
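
The error table maps onto three `except` clauses. This sketch models the behavior and isn’t the SDK’s code. Both exception classes are local stand-ins, and `answer` and its result shape are hypothetical.

```python
class ToolError(Exception):
    """Stand-in for the SDK's ToolError."""


class ToolsetUsageError(Exception):
    """Stand-in for the SDK's ToolsetUsageError."""


def answer(member):
    """Hypothetical model of how a member's outcome becomes a result."""
    try:
        return {"content": member(), "is_error": False}
    except ToolsetUsageError:
        raise  # reaches the caller, and the run stops
    except ToolError as error:
        return {"content": str(error), "is_error": True}
    except Exception as error:
        return {"content": f"{type(error).__name__}: {error}", "is_error": True}


def slow_page():
    raise TimeoutError("page load")


print(answer(slow_page)["content"])  # TimeoutError: page load
```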

The SDK doesn’t hide local paths in a member’s error text, in the line an action such as `left_click` returns, in a failed download’s error, or in a dismissed dialog’s message.

A `ToolError` from your URL policy, file policy, or `confirm` callable reaches Claude as written, so leave local paths out of its text. Catch exceptions in your members, and raise `ToolError` (throw it in TypeScript) with your own text.
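
One way to do that for synchronous members is a decorator that logs the real error and raises a fixed message. `hide_details` is a hypothetical helper, and the two exception classes are local stand-ins for the SDK’s.

```python
import functools
import logging

log = logging.getLogger(__name__)


class ToolError(Exception):
    """Stand-in for the SDK's ToolError."""


class ToolsetUsageError(Exception):
    """Stand-in for the SDK's ToolsetUsageError."""


def hide_details(message):
    """Hypothetical decorator: replace unexpected errors with fixed text."""

    def decorate(member):
        @functools.wraps(member)
        def wrapper(*args, **kwargs):
            try:
                return member(*args, **kwargs)
            except (ToolError, ToolsetUsageError):
                raise  # leave deliberate errors unchanged
            except Exception as error:
                log.exception("%s failed", member.__name__)  # details stay in your log
                raise ToolError(message) from error

        return wrapper

    return decorate


@hide_details("The screenshot failed.")
def screenshot():
    # The local path in this error never reaches the ToolError text.
    raise FileNotFoundError("/home/user/shots/1.png")
```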

### Start calls while the response streams

By default, the tool runner runs a turn’s calls after Claude’s response ends. With early start, it can start a browser or computer call while the response is still streaming.

To turn it on, pass `stream=True` (typescript: `stream: true`) and `run_tools_eagerly=True` (typescript: `runToolsEagerly: true`) to the tool runner, as the [advanced example](https://platform.claude.com/docs/en/agents-and-tools/tool-use/browser-use-sdk#quick-start) does. With `stream`, each pass through your loop over the runner gives you a stream instead of a message.

Early start changes when a call can start, not how the toolset runs it:

* **The checks still run first:** The SDK calls your URL policy, your file policy, and `confirm` before a call runs. With early start, it can call `confirm` while the response is still streaming.
* **Calls still run one at a time:** A toolset runs its calls in the order Claude wrote them. A failed call still stops that toolset’s later calls in the turn.
* **A call that has started can’t be taken back:** If the response is then cut off, for example at `max_tokens`, or your loop stops early, the action still occurs, and Claude never reads its result.
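
A small simulation shows the last two points. It’s a model under simplifying assumptions, not the tool runner’s code: `run_eagerly` is hypothetical, each call is a string, and `"cut_off"` marks a response that ends early.

```python
def run_eagerly(stream, run):
    """Hypothetical model: start each call as soon as it arrives."""
    results = []
    failed = False
    for event in stream:
        if event == "cut_off":
            return None  # Claude never reads the results gathered so far
        if failed:
            results.append("skipped")  # a failed call stops the later calls
            continue
        ok = run(event)  # one call at a time, in order
        results.append("ok" if ok else "error")
        failed = not ok
    return results


performed = []


def run(call):
    performed.append(call)  # the action takes effect right away
    return True


results = run_eagerly(["navigate", "left_click", "cut_off"], run)
print(performed, results)  # ['navigate', 'left_click'] None
```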

### Run without the tool runner

Pass `browser` (typescript: `browser.toJSON()`) in `tools`, and answer each member call with `tool_result` (typescript: `toolResult`). The browser use tool requires you to stop at the first failed call ([Batch actions](https://platform.claude.com/docs/en/agents-and-tools/tool-use/browser-use-tool#batch-actions)).

This loop uses `MyBrowser` and the URL policy from the [advanced example](https://platform.claude.com/docs/en/agents-and-tools/tool-use/browser-use-sdk#quick-start). After a failed call, it answers the turn’s later calls without running them:

<CodeGroup exclude="shell:cURL, shell:CLI, csharp, go, java, php, ruby">
  ```python Python
  from anthropic import Anthropic
  from anthropic.types.beta import BetaMessageParam, BetaToolResultBlockParam

  NOT_EXECUTED = "Not executed: an earlier action in this turn failed."
  MAX_TURNS = 10

  client = Anthropic()

  with MyBrowser(backend, url_policy=url_policy) as browser:
      messages: list[BetaMessageParam] = [{"role": "user", "content": "Open example.com"}]
      for _ in range(MAX_TURNS):
          response = client.beta.messages.create(
              model="claude-opus-5-6",
              max_tokens=1024,
              tools=[browser],
              messages=messages,
          )
          messages.append({"role": "assistant", "content": response.content})
          calls = [
              block
              for block in response.content
              if block.type == "tool_use" and block.toolset_name == browser.toolset_name
          ]
          if not calls:
              break
          results: list[BetaToolResultBlockParam] = []
          failed = False
          for call in calls:
              if failed:
                  # After a failed call, the rest of the turn is answered, not run.
                  results.append(
                      {
                          "type": "tool_result",
                          "tool_use_id": call.id,
                          "toolset_name": call.toolset_name,
                          "content": NOT_EXECUTED,
                          "is_error": True,
                      }
                  )
                  continue
              result = browser.tool_result(call)
              failed = bool(result.get("is_error"))
              results.append(result)
          messages.append({"role": "user", "content": results})
  ```

  ```typescript TypeScript
  import Anthropic from "@anthropic-ai/sdk";

  const NOT_EXECUTED = "Not executed: an earlier action in this turn failed.";
  const MAX_TURNS = 10;

  const client = new Anthropic();

  const browser = new MyBrowser(backend, { urlPolicy });
  try {
    const messages: Anthropic.Beta.BetaMessageParam[] = [
      { role: "user", content: "Open example.com" }
    ];
    for (let turn = 0; turn < MAX_TURNS; turn++) {
      const response = await client.beta.messages.create({
        model: "claude-opus-5-6",
        max_tokens: 1024,
        tools: [browser.toJSON()],
        messages
      });
      messages.push({ role: "assistant", content: response.content });
      const calls = response.content.filter(
        (block): block is Anthropic.Beta.BetaToolUseBlock =>
          block.type === "tool_use" && block.toolset_name === browser.toolsetName
      );
      if (calls.length === 0) {
        break;
      }
      const results: Anthropic.Beta.BetaToolResultBlockParam[] = [];
      let failed = false;
      for (const call of calls) {
        if (failed) {
          // After a failed call, the rest of the turn is answered, not run.
          results.push({
            type: "tool_result",
            tool_use_id: call.id,
            toolset_name: call.toolset_name,
            content: NOT_EXECUTED,
            is_error: true
          });
          continue;
        }
        const result = await browser.toolResult(call);
        failed = result.is_error === true;
        results.push(result);
      }
      messages.push({ role: "user", content: results });
    }
  } finally {
    await browser.close();
  }
  ```
</CodeGroup>

Each answer to a skipped call carries `is_error`, the call’s `toolset_name`, and the exact text that [Batch actions](https://platform.claude.com/docs/en/agents-and-tools/tool-use/browser-use-tool#batch-actions) requires. The tool runner sends the same answer.

## Advanced example: write your own driver

This example puts the main parts of [Implement a driver](https://platform.claude.com/docs/en/agents-and-tools/tool-use/browser-use-sdk#implement-a-driver) into one driver, `MyBrowser`, and runs it with the tool runner and [early start](https://platform.claude.com/docs/en/agents-and-tools/tool-use/browser-use-sdk#start-calls-while-the-response-streams). `MyBrowser` implements `navigate`, `screenshot`, and `left_click`, plus `_browser_state` (typescript: `browserState`), the state report that every driver needs.

`backend` stands for your own wrapper around a browser automation library, such as Playwright. The URL policy is an example. [Write a URL policy](https://platform.claude.com/docs/en/agents-and-tools/tool-use/browser-use-sdk#write-a-url-policy) explains it.

<CodeGroup exclude="shell:cURL, shell:CLI, csharp, go, java, php, ruby">
  ```python Python
  import re
  from urllib.parse import urlsplit

  from anthropic import Anthropic
  from anthropic.tools import ToolError
  from anthropic.tools.browser import (
      BetaAbstractBrowserToolset20260801,
      BetaBrowserNavigateResult,
      BetaBrowserState,
      BetaScreenshotResult,
      BetaToolsetCallContext,
      BetaURLContext,
  )
  from anthropic.types.beta import (
      BetaBrowserLeftClickInput,
      BetaBrowserNavigateInput,
      BetaBrowserScreenshotInput,
      BetaBrowserStateTabEntryParam,
  )


  class MyBrowser(BetaAbstractBrowserToolset20260801):
      def __init__(self, backend, **options):
          super().__init__(**options)
          self.backend = backend

      def _browser_state(self, context: BetaToolsetCallContext) -> BetaBrowserState:
          return BetaBrowserState(
              tabs=[
                  BetaBrowserStateTabEntryParam(
                      tab_id=tab.id,
                      title=tab.title,
                      url=tab.url,
                      active=tab.id == self.backend.active,
                  )
                  for tab in self.backend.tabs()
              ],
              state_changes=self.backend.drain_changes(),
          )

      def navigate(
          self, context: BetaToolsetCallContext, input: BetaBrowserNavigateInput
      ) -> BetaBrowserNavigateResult:
          # input.url is "back", "forward", "reload", or a URL that your URL policy
          # allowed, as Claude wrote it. Like is_allowed, backend.goto adds https://
          # to a URL that doesn't start with a scheme.
          page = self.backend.goto(input.url, input.tab_id)
          return BetaBrowserNavigateResult(
              url=page.url, status=page.status, title=page.title
          )

      def screenshot(
          self, context: BetaToolsetCallContext, input: BetaBrowserScreenshotInput
      ) -> BetaScreenshotResult:
          data = self.backend.png_base64(input.tab_id)
          return BetaScreenshotResult(data=data, media_type="image/png")

      def left_click(
          self, context: BetaToolsetCallContext, input: BetaBrowserLeftClickInput
      ) -> None:
          # Nothing to return: Claude reads "Clicked."
          self.backend.click(input.target, input.tab_id)

      def close(self) -> None:
          super().close()  # first, so no call is still using the browser when it closes
          if not self.backend.closed:
              self.backend.close()


  ALLOWED_HOSTS = ("example.com", "iana.org")
  SCHEME_PREFIX = re.compile(r"[a-z][a-z0-9+.-]*:", re.IGNORECASE)


  def is_allowed(url: str) -> bool:
      # An example, not a production policy. See "Write a URL policy".
      if url.lower() == "about:blank":
          return True
      with_scheme = url if SCHEME_PREFIX.match(url) else f"https://{url}"
      # A browser reads "\" as "/" in a web URL.
      try:
          parts = urlsplit(with_scheme.replace("\\", "/"))
      except ValueError:
          return False
      host = parts.hostname or ""
      listed = any(host == name or host.endswith(f".{name}") for name in ALLOWED_HOSTS)
      return parts.scheme in ("http", "https") and listed


  def url_policy(context: BetaURLContext, url: str) -> None:
      if not is_allowed(url):
          raise ToolError(f"blocked: {url} is not on an allowed host")


  client = Anthropic()
  with MyBrowser(backend, url_policy=url_policy) as browser:
      runner = client.beta.messages.tool_runner(
          model="claude-opus-5-6",
          max_tokens=1024,
          tools=[browser],
          messages=[
              {
                  "role": "user",
                  "content": "Open example.com and tell me the page heading.",
              }
          ],
          stream=True,
          run_tools_eagerly=True,  # so a call can start before the response ends
      )
      for stream in runner:
          print(stream.get_final_message())
  ```

  ```typescript TypeScript
  import Anthropic from "@anthropic-ai/sdk";
  import {
    BetaAbstractBrowserToolset20260801,
    type BetaBrowserNavigateResult,
    type BetaBrowserToolsetOptions,
    type BetaScreenshotResult,
    type BetaToolsetCallContext,
    type BetaURLContext,
    ToolError
  } from "@anthropic-ai/sdk/helpers/beta/toolsets";
  import type {
    BetaBrowserLeftClickInput,
    BetaBrowserNavigateInput,
    BetaBrowserScreenshotInput
  } from "@anthropic-ai/sdk/resources/beta";

  class MyBrowser extends BetaAbstractBrowserToolset20260801 {
    constructor(
      private backend: Backend, // Backend is the type of your own wrapper
      options: Omit<BetaBrowserToolsetOptions, "browserState"> = {}
    ) {
      super({
        ...options,
        // Required: every open tab, and what changed since the last report.
        browserState: () => ({
          tabs: backend.tabs().map((tab) => ({
            tab_id: tab.id,
            title: tab.title,
            url: tab.url,
            active: tab.id === backend.active
          })),
          state_changes: backend.drainChanges()
        })
      });
    }

    protected override async navigate(
      ctx: BetaToolsetCallContext,
      input: BetaBrowserNavigateInput
    ): Promise<BetaBrowserNavigateResult> {
      // input.url is "back", "forward", "reload", or a URL that your URL policy
      // allowed, as Claude wrote it. Like isAllowed, backend.goto adds https:// to
      // a URL that doesn't start with a scheme.
      const page = await this.backend.goto(input.url, input.tab_id);
      return { url: page.url, status: page.status, title: page.title };
    }

    protected override async screenshot(
      ctx: BetaToolsetCallContext,
      input: BetaBrowserScreenshotInput
    ): Promise<BetaScreenshotResult> {
      return { data: await this.backend.pngBase64(input.tab_id), mediaType: "image/png" };
    }

    protected override async left_click(
      ctx: BetaToolsetCallContext,
      input: BetaBrowserLeftClickInput
    ): Promise<void> {
      // Nothing to return: Claude reads "Clicked."
      await this.backend.click(input.target, input.tab_id);
    }

    override async close(): Promise<void> {
      await super.close(); // first, so no call is still using the browser when it closes
      if (!this.backend.closed) {
        await this.backend.close();
      }
    }
  }

  const ALLOWED_HOSTS = ["example.com", "iana.org"];
  const SCHEME_PREFIX = /^[a-z][a-z0-9+.-]*:/i;

  // An example, not a production policy. See "Write a URL policy".
  function isAllowed(url: string): boolean {
    if (url.toLowerCase() === "about:blank") {
      return true;
    }
    const withScheme = SCHEME_PREFIX.test(url) ? url : `https://${url}`;
    // A browser reads "\" as "/" in a web URL. URL.parse returns null for an invalid URL.
    const parsed = URL.parse(withScheme.replaceAll("\\", "/"));
    const host = parsed?.hostname ?? "";
    const listed = ALLOWED_HOSTS.some((name) => host === name || host.endsWith(`.${name}`));
    return (parsed?.protocol === "http:" || parsed?.protocol === "https:") && listed;
  }

  function urlPolicy(ctx: BetaURLContext, url: string): void {
    if (!isAllowed(url)) {
      throw new ToolError(`blocked: ${url} is not on an allowed host`);
    }
  }

  const client = new Anthropic();
  const browser = new MyBrowser(backend, { urlPolicy });
  try {
    const runner = client.beta.messages.toolRunner({
      model: "claude-opus-5-6",
      max_tokens: 1024,
      tools: [browser],
      messages: [{ role: "user", content: "Open example.com and tell me the page heading." }],
      stream: true,
      runToolsEagerly: true // so a call can start before the response ends
    });
    for await (const stream of runner) {
      console.log(await stream.finalMessage());
    }
  } finally {
    await browser.close();
  }
  ```
</CodeGroup>
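
To exercise the Python `MyBrowser` without a real browser, you could pass it an in-memory `backend`. This sketch provides only the attributes and methods that `MyBrowser` uses. `FakeBackend`, `Tab`, `Page`, and `tiny_png` are hypothetical, and every page it returns is made up.

```python
import base64
import re
import struct
import zlib
from dataclasses import dataclass

SCHEME_PREFIX = re.compile(r"[a-z][a-z0-9+.-]*:", re.IGNORECASE)


@dataclass
class Tab:
    id: str
    title: str
    url: str


@dataclass
class Page:
    url: str
    status: int
    title: str


def tiny_png():
    """Build a 1x1 white grayscale PNG."""

    def chunk(kind, data):
        crc = struct.pack(">I", zlib.crc32(kind + data))
        return struct.pack(">I", len(data)) + kind + data + crc

    header = struct.pack(">IIBBBBB", 1, 1, 8, 0, 0, 0, 0)
    pixels = zlib.compress(b"\x00\xff")  # filter byte, then one white pixel
    return (
        b"\x89PNG\r\n\x1a\n"
        + chunk(b"IHDR", header)
        + chunk(b"IDAT", pixels)
        + chunk(b"IEND", b"")
    )


class FakeBackend:
    """Hypothetical in-memory backend. It opens no browser and no connection."""

    def __init__(self):
        self._tabs = {"tab-1": Tab("tab-1", "", "about:blank")}
        self.active = "tab-1"
        self.closed = False
        self.changes = []  # append state changes here in your tests
        self.clicks = []

    def tabs(self):
        return list(self._tabs.values())

    def drain_changes(self):
        # Each change is reported once, then forgotten.
        changes, self.changes = self.changes, []
        return changes

    def goto(self, url, tab_id=None):
        tab = self._tabs[tab_id or self.active]
        # The fake keeps no history, so these three leave the tab unchanged.
        if url not in ("back", "forward", "reload"):
            tab.url = url if SCHEME_PREFIX.match(url) else f"https://{url}"
            tab.title = "Fake page"
        return Page(tab.url, 200, tab.title)

    def png_base64(self, tab_id=None):
        return base64.b64encode(tiny_png()).decode("ascii")

    def click(self, target, tab_id=None):
        self.clicks.append((target, tab_id or self.active))

    def close(self):
        self.closed = True


backend = FakeBackend()
print(backend.goto("example.com").url)  # https://example.com
```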

## Run the toolset safely

Claude’s next action depends on the pages it reads. A page, or text injected into one, can attempt to reach internal services or pull files off the host. It can also attempt to trigger actions with real effects. Before you run a driver against anything but a throwaway browser, take these six steps:

1. [Write a URL policy](https://platform.claude.com/docs/en/agents-and-tools/tool-use/browser-use-sdk#write-a-url-policy) that refuses every `navigate` URL the task doesn’t need.
2. [Intercept requests in the driver](https://platform.claude.com/docs/en/agents-and-tools/tool-use/browser-use-sdk#intercept-requests-in-the-driver), and check each request with the same rules.
3. [Put egress policy on the container](https://platform.claude.com/docs/en/agents-and-tools/tool-use/browser-use-sdk#put-egress-policy-on-the-container), so the network blocks what the driver can’t see.
4. [Confine uploads and downloads](https://platform.claude.com/docs/en/agents-and-tools/tool-use/browser-use-sdk#confine-uploads-and-downloads), or leave uploads off.
5. [Gate consequential members](https://platform.claude.com/docs/en/agents-and-tools/tool-use/browser-use-sdk#gate-consequential-members) with `confirm`.
6. [Isolate the browser host](https://platform.claude.com/docs/en/agents-and-tools/tool-use/browser-use-sdk#isolate-the-browser-host) in a dedicated container or VM for each session.

The SDK applies steps 1, 4, and 5 through the policies and the callable you pass. Steps 2, 3, and 6 are up to your driver and your deployment. The precautions under [Security considerations](https://platform.claude.com/docs/en/agents-and-tools/tool-use/browser-use-tool#security-considerations) apply as well.

### Write a URL policy

<Warning>
  Without a URL policy, the SDK doesn’t check any URL, and the API doesn’t filter the URLs Claude opens. Even with a policy, a redirect or a link Claude clicks can take the browser to loopback (`localhost`, `127.0.0.1`), to link-local addresses such as the cloud metadata address `169.254.169.254`, or to private network ranges. [Egress rules on the container](https://platform.claude.com/docs/en/agents-and-tools/tool-use/browser-use-sdk#put-egress-policy-on-the-container) can block the link-local and private addresses. Rules enforced outside the container can’t block loopback.

  The SDK doesn’t check a URL’s scheme, so your driver must refuse every scheme that you don’t intend it to open, such as `javascript:`, `view-source:`, `data:`, and `file:`. Most drivers need only `http` and `https`. The example policy later in this section allows only `http` and `https` URLs, plus `about:blank`.

  A `file:` URL lets Claude read files on the browser host. A `javascript:` URL runs script in the current page, even when `javascript_exec` is off. Egress rules don’t stop either one.
</Warning>

A URL policy is a function that you pass as `url_policy` (typescript: `urlPolicy`). You write the policy, and you’re responsible for making it ready for production. Before your `navigate` runs, the SDK calls the policy with the call’s context and the URL as Claude wrote it.

Return nothing to allow the URL. To refuse it, raise `ToolError` (throw it in TypeScript). Claude reads the error’s message, and `navigate` doesn’t run. The policy checks only the URL in each `navigate` call. It isn’t a network control.

This is the policy from the [advanced example](https://platform.claude.com/docs/en/agents-and-tools/tool-use/browser-use-sdk#quick-start). It allows `about:blank`, plus two sites and their subdomains over `http` and `https`:

<CodeGroup exclude="shell:cURL, shell:CLI, csharp, go, java, php, ruby">
  ```python Python
  import re
  from urllib.parse import urlsplit

  from anthropic.tools import ToolError
  from anthropic.tools.browser import BetaURLContext

  ALLOWED_HOSTS = ("example.com", "iana.org")
  SCHEME_PREFIX = re.compile(r"[a-z][a-z0-9+.-]*:", re.IGNORECASE)


  def is_allowed(url: str) -> bool:
      # An example, not a production policy.
      if url.lower() == "about:blank":
          return True
      with_scheme = url if SCHEME_PREFIX.match(url) else f"https://{url}"
      # A browser reads "\" as "/" in a web URL.
      try:
          parts = urlsplit(with_scheme.replace("\\", "/"))
      except ValueError:
          return False
      host = parts.hostname or ""
      listed = any(host == name or host.endswith(f".{name}") for name in ALLOWED_HOSTS)
      return parts.scheme in ("http", "https") and listed


  def url_policy(context: BetaURLContext, url: str) -> None:
      if not is_allowed(url):
          raise ToolError(f"blocked: {url} is not on an allowed host")


  browser = MyBrowser(backend, url_policy=url_policy)
  ```

  ```typescript TypeScript
  import { type BetaURLContext, ToolError } from "@anthropic-ai/sdk/helpers/beta/toolsets";

  const ALLOWED_HOSTS = ["example.com", "iana.org"];
  const SCHEME_PREFIX = /^[a-z][a-z0-9+.-]*:/i;

  // An example, not a production policy.
  function isAllowed(url: string): boolean {
    if (url.toLowerCase() === "about:blank") {
      return true;
    }
    const withScheme = SCHEME_PREFIX.test(url) ? url : `https://${url}`;
    // A browser reads "\" as "/" in a web URL.
    const parsed = URL.parse(withScheme.replaceAll("\\", "/"));
    const host = parsed?.hostname ?? "";
    const listed = ALLOWED_HOSTS.some((name) => host === name || host.endsWith(`.${name}`));
    return (parsed?.protocol === "http:" || parsed?.protocol === "https:") && listed;
  }

  function urlPolicy(ctx: BetaURLContext, url: string): void {
    if (!isAllowed(url)) {
      throw new ToolError(`blocked: ${url} is not on an allowed host`);
    }
  }

  const browser = new MyBrowser(backend, { urlPolicy });
  ```
</CodeGroup>

The SDK calls the policy only for `navigate`, and not for `"back"`, `"forward"`, or `"reload"`. Claude can leave out the scheme, as in `example.com`, so the example adds `https://` to a URL that doesn’t start with a scheme and only then reads the host. Your `navigate` gets the URL as Claude wrote it. Add the scheme there with the same test, so that the browser opens the URL your policy checked.
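
One way to keep the policy and the driver in step is to put the scheme test in one function that both call. This is a minimal sketch. The pattern is the example policy’s, and `with_scheme()` is a hypothetical helper name, not part of the SDK:

```python
import re

# The same pattern that the example policy uses.
SCHEME_PREFIX = re.compile(r"[a-z][a-z0-9+.-]*:", re.IGNORECASE)


def with_scheme(url: str) -> str:
    """Hypothetical helper: add https:// to a URL that doesn't start with a scheme."""
    return url if SCHEME_PREFIX.match(url) else f"https://{url}"


print(with_scheme("example.com/docs"))  # https://example.com/docs
print(with_scheme("about:blank"))  # about:blank
print(with_scheme("example.com:8080"))  # example.com:8080
```

The last URL comes back unchanged, because `example.com:` matches the scheme pattern. The example policy refuses it, and Claude has to send the URL again with an explicit `http://` or `https://`.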

The example isn’t production grade. A production policy needs much more, in areas such as these:

* Links Claude clicks, forms it submits, redirects, and the requests a page makes on its own. Only your driver sees them. See [Intercept requests in the driver](https://platform.claude.com/docs/en/agents-and-tools/tool-use/browser-use-sdk#intercept-requests-in-the-driver).
* Hostnames and URLs that come from page content, which an attacker can choose.
* Parsing each URL the way the browser does, rather than finding the hostname with a plain string split.
* URL schemes. The SDK doesn’t check them, so refuse every scheme that you don’t intend your driver to open.
* Egress rules on the container, for what no URL check can see. See [Put egress policy on the container](https://platform.claude.com/docs/en/agents-and-tools/tool-use/browser-use-sdk#put-egress-policy-on-the-container).

If you pass `url_policy=None` (typescript: `urlPolicy: null`), the SDK refuses every `navigate` to a URL, so a `None` (typescript: `null`) read from your configuration can’t leave URLs unchecked by accident. In TypeScript, `undefined` leaves the option unset, the same as not passing it.

### Intercept requests in the driver

The URL policy checks only the URL in a `navigate` call. A link Claude clicks, a form it submits, a redirect, or an image or script on an allowed page can still reach a host the policy would refuse. Use [egress rules](https://platform.claude.com/docs/en/agents-and-tools/tool-use/browser-use-sdk#put-egress-policy-on-the-container) to block those hosts.

A driver with request interception can also check those requests in its request hook, the function your automation library calls before each request. Call the function that your policy uses, so that you write the rules once:

<CodeGroup exclude="shell:cURL, shell:CLI, csharp, go, java, php, ruby">
  ```python Python
  class MyBrowser(BetaAbstractBrowserToolset20260801):
      ...

      # Registered on a Playwright browser context with context.route("**/*", self._guard)
      def _guard(self, route):
          # is_allowed is the function from "Write a URL policy"
          if not is_allowed(route.request.url):
              return route.abort("blockedbyclient")
          route.continue_()
  ```

  ```typescript TypeScript
  // In the driver class, on a Playwright browser context.
  // isAllowed is the function from "Write a URL policy".
  await context.route("**/*", (route) =>
    isAllowed(route.request().url()) ? route.continue() : route.abort("blockedbyclient")
  );
  ```
</CodeGroup>

A request hook like this one doesn’t see WebSocket handshakes, service-worker requests, or redirect hops. Block service workers. Check WebSocket handshakes and redirect hops with a hook that sees them. The example policy refuses `ws://` and `wss://` URLs, so change `ws://` to `http://` and `wss://` to `https://` before you pass a WebSocket URL to `is_allowed()` (typescript: `isAllowed()`).
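
A minimal sketch of that scheme change follows. `as_http_url()` is a hypothetical helper name. It rewrites only the scheme, so the host that the policy checks is the host that the WebSocket connects to:

```python
# WebSocket schemes and the web schemes that the example policy accepts.
WEB_SCHEME = {"ws": "http", "wss": "https"}


def as_http_url(url: str) -> str:
    """Hypothetical helper: map ws:// to http:// and wss:// to https://."""
    scheme, colon, rest = url.partition(":")
    mapped = WEB_SCHEME.get(scheme.lower())
    # Any other URL comes back unchanged.
    return f"{mapped}:{rest}" if mapped and colon else url


print(as_http_url("wss://example.com/live"))  # https://example.com/live
print(as_http_url("https://iana.org/"))  # https://iana.org/
```

In your WebSocket hook, check `is_allowed(as_http_url(url))`, and use the rewritten URL only for the check. If your driver uses Playwright, `service_workers="block"` on `new_context()` and `route_web_socket()` on the context are places to start. Confirm that your version has both.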

### Put egress policy on the container

Interception can’t see every request the browser makes, and the URL policy doesn’t see which address a hostname resolves to. An egress policy that the container’s network enforces covers both gaps:

* Block link-local and private address ranges in IPv4 and IPv6. That includes the cloud metadata address `169.254.169.254`.
* Allow outbound connections only to the hosts the task needs. If your rules match IP addresses, resolve the hostnames you allow when the container starts.
* Allow DNS only to the container’s resolver.
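
If your rules match IP addresses, a startup step might build the allowlist like this. It’s a sketch: `is_public()` and `resolve_allowlist()` are hypothetical names, port 443 is an assumption, and the code only produces addresses. Your firewall still has to enforce them:

```python
import ipaddress
import socket


def is_public(address: str) -> bool:
    """Hypothetical helper: False for loopback, link-local, private, and multicast."""
    ip = ipaddress.ip_address(address)
    # Judge an IPv4-mapped IPv6 address, such as ::ffff:10.0.0.1, by its IPv4 part.
    if isinstance(ip, ipaddress.IPv6Address) and ip.ipv4_mapped is not None:
        ip = ip.ipv4_mapped
    return ip.is_global and not ip.is_multicast


def resolve_allowlist(hosts: list[str]) -> set[str]:
    """Hypothetical helper: resolve each allowed host once, at container start."""
    allowed: set[str] = set()
    for host in hosts:
        # Port 443 is an assumption. It doesn't change which addresses come back.
        for *_, sockaddr in socket.getaddrinfo(host, 443, type=socket.SOCK_STREAM):
            address = str(sockaddr[0])
            if not is_public(address):
                raise ValueError(f"{host} resolves to a non-public address")
            allowed.add(address)
    return allowed


print(is_public("169.254.169.254"))  # False
```

The function raises an error instead of skipping a non-public address, so a bad DNS answer stops the startup rather than passing unnoticed.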

Rules enforced outside the browser’s container, such as a Kubernetes NetworkPolicy or a cloud firewall, don’t see loopback inside it. With only those rules, a page can reach anything listening there, including a DevTools port, which lists the browser’s open tabs and the address that controls each one.

### Confine uploads and downloads

`file_upload` is off by default. With no `file_policy` (typescript: `filePolicy`), the SDK refuses every upload that gives a path or a [document ID](https://platform.claude.com/docs/en/agents-and-tools/tool-use/browser-use-tool#upload-files). To enable uploads, pass a `BetaLocalFilePolicy` (typescript: `BetaNodeFilePolicy`) with one upload directory that holds only the task’s files:

<CodeGroup exclude="shell:cURL, shell:CLI, csharp, go, java, php, ruby">
  ```python Python
  from anthropic.tools.browser import BetaLocalFilePolicy

  # A MyBrowser that also implements file_upload
  browser = MyBrowser(
      backend,
      configs={"file_upload": {"enabled": True}},
      confirm=make_confirm(),  # required for file_upload; see Gate consequential members
      url_policy=url_policy,
      file_policy=BetaLocalFilePolicy(
          upload_roots=["/task/uploads"],
          download_dir="/task/downloads",
          expose_download_paths=False,
      ),
  )
  ```

  ```typescript TypeScript
  import { BetaNodeFilePolicy } from "@anthropic-ai/sdk/helpers/beta/toolsets/node";

  // A MyBrowser that also implements file_upload
  const browser = new MyBrowser(backend, {
    configs: { file_upload: { enabled: true } },
    confirm: makeConfirm(), // required for file_upload; see Gate consequential members
    urlPolicy,
    filePolicy: new BetaNodeFilePolicy({
      uploadRoots: ["/task/uploads"],
      downloadDir: "/task/downloads",
      exposeDownloadPaths: false
    })
  });
  ```
</CodeGroup>

The SDK resolves each upload path, following symlinks, and refuses any path outside the upload roots. The file policy raises a configuration error for a download directory that is an upload root, is inside one, or contains one. That check can miss a symlink, so make sure that no symlink makes the download directory the same as an upload root or nests one inside the other. The SDK includes a download’s `path` in the state report only when `expose_download_paths` (typescript: `exposeDownloadPaths`) is true and the file is inside the download directory.
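
To catch the symlink case yourself, you can compare the resolved directories before you build the file policy. This is a minimal sketch that assumes Python 3.9 or later. `check_separate()` is a hypothetical name:

```python
from pathlib import Path


def check_separate(upload_roots: list[str], download_dir: str) -> None:
    """Hypothetical helper: refuse overlapping directories, following symlinks."""
    download = Path(download_dir).resolve()
    for root in upload_roots:
        upload = Path(root).resolve()
        # is_relative_to() is also true when the two paths are equal.
        if download.is_relative_to(upload) or upload.is_relative_to(download):
            raise ValueError("the download directory overlaps an upload root")


check_separate(["/task/uploads"], "/task/downloads")
```

The check sees the filesystem only at the moment it runs, so it can’t catch a symlink that something creates later.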

The shipped file policy checks paths on the filesystem of the process that runs the SDK. It protects only a browser that shares that filesystem. For a remote browser, follow [Remote and hosted browsers](https://platform.claude.com/docs/en/agents-and-tools/tool-use/browser-use-sdk#remote-and-hosted-browsers) instead.

Set up downloads this way:

* Create the download directory yourself with mode `0700`, and mount it `noexec,nosuid,nodev`.
* Keep the directory out of reach of other tools that Claude can call, such as a shell or a file tool.
* In a `download_failed` state change, write `error` as a fixed phrase. An exception’s text can contain the path or the URL.
* Don’t read a downloaded file into the conversation, or run it, until a person decides to.
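
The directory mode and the fixed error phrase might look like this in a driver on a POSIX host. It’s a sketch: the function names, the logger name, and the phrase are hypothetical. The mount options belong in your deployment, not in this code:

```python
import logging
from pathlib import Path

logger = logging.getLogger("my_driver")  # hypothetical logger name
DOWNLOAD_FAILED = "The download failed."  # hypothetical fixed phrase


def prepare_download_dir(path: str) -> Path:
    """Hypothetical helper: create the download directory with mode 0700."""
    directory = Path(path)
    if directory.is_symlink():
        raise ValueError("the download directory must not be a symlink")
    directory.mkdir(mode=0o700, parents=True, exist_ok=True)
    # mkdir() leaves the mode of an existing directory alone, so set it explicitly.
    directory.chmod(0o700)
    return directory


def download_error(exc: Exception) -> str:
    """Hypothetical helper: log the details, and return only the fixed phrase."""
    logger.warning("download failed", exc_info=exc)
    return DOWNLOAD_FAILED
```

Use the return value of `download_error()` as `error` in the `download_failed` state change. The path and the URL then stay in your logs, where Claude doesn’t read them.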

### Gate consequential members

`javascript_exec` and `file_upload` are off by default. If you enable either one without a `confirm` callable, the constructor raises a configuration error. With a `confirm` callable, the SDK calls it before every call that’s about to run. Without one, nothing is asked. In TypeScript, `confirm: null` doesn’t raise the configuration error, and the SDK refuses every call to any member.

Return `True` (typescript: `true`) to run the call, or `False` (typescript: `false`) to refuse it. When your callable asks a person, show them the member, the page’s URL, and the call’s input. First, escape every character outside printable ASCII in the URL and the input, because both can carry text from the page.

This example asks about the two gated members through your own `ask_user()` (typescript: `askUser()`) function, and approves the rest:

<CodeGroup exclude="shell:cURL, shell:CLI, csharp, go, java, php, ruby">
  ```python Python
  import json
  from collections.abc import Callable
  from urllib.parse import urlsplit

  from anthropic.tools.browser import BetaConfirmContext

  GATED = {"javascript_exec", "file_upload"}


  def shown(value: object) -> str:
      """A value as JSON, with every character outside printable ASCII escaped."""
      return json.dumps(value, ensure_ascii=True, indent=2)


  def make_confirm() -> Callable[[BetaConfirmContext], bool]:
      granted: set[tuple[str, str, str]] = set()

      def confirm(context: BetaConfirmContext) -> bool:
          name = context.member
          if name not in GATED:
              return True
          detail = shown(context.input.to_dict())
          page = context.tab_url
          where = shown(page) if page else "a tab with no URL"
          question = f"Allow {name} on {where}?\n{detail}"
          if page is None or urlsplit(page).scheme not in ("http", "https"):
              return ask_user(question)  # no web origin: ask every time
          # An approval covers only this exact input on this page.
          key = (name, page, detail)
          if key not in granted and ask_user(question):
              granted.add(key)
          return key in granted

      return confirm


  # A MyBrowser that also implements javascript_exec and file_upload
  # file_upload also needs the file_policy from "Confine uploads and downloads"
  browser = MyBrowser(
      backend,
      configs={"javascript_exec": {"enabled": True}, "file_upload": {"enabled": True}},
      confirm=make_confirm(),
      url_policy=url_policy,
  )
  ```

  ```typescript TypeScript
  import type { BetaConfirmContext } from "@anthropic-ai/sdk/helpers/beta/toolsets";

  const GATED = new Set(["javascript_exec", "file_upload"]);

  /** A value as JSON, with every character outside printable ASCII escaped. */
  const shown = (value: unknown): string =>
    JSON.stringify(value, null, 2).replace(
      /[^\n\x20-\x7e]/g,
      (match) => `\\u${match.charCodeAt(0).toString(16).padStart(4, "0")}`
    );

  const makeConfirm = () => {
    const granted = new Set<string>();
    return async (ctx: BetaConfirmContext): Promise<boolean> => {
      const name = ctx.member;
      if (!GATED.has(name)) {
        return true;
      }
      const detail = shown(ctx.input);
      const page = ctx.tabURL;
      const where = page ? shown(page) : "a tab with no URL";
      const question = `Allow ${name} on ${where}?\n${detail}`;
      const scheme = page === undefined ? undefined : URL.parse(page)?.protocol;
      if (scheme !== "http:" && scheme !== "https:") {
        return askUser(question); // no web origin: ask every time
      }
      // An approval covers only this exact input on this page.
      const key = `${name} ${page} ${detail}`;
      if (!granted.has(key) && (await askUser(question))) {
        granted.add(key);
      }
      return granted.has(key);
    };
  };

  // A MyBrowser that also implements javascript_exec and file_upload
  // file_upload also needs the filePolicy from "Confine uploads and downloads"
  const browser = new MyBrowser(backend, {
    configs: { javascript_exec: { enabled: true }, file_upload: { enabled: true } },
    confirm: makeConfirm(),
    urlPolicy
  });
  ```
</CodeGroup>

Each call to `make_confirm()` (typescript: `makeConfirm()`) returns a callable with no approvals. Call it once for each toolset, and give each user their own toolset.

An approval covers the page as the last state report showed it, and the page can change before the call runs. Purchases, sent messages, and accepted terms go through ordinary members such as `left_click` and `type`, so `confirm` can’t pick them out by name. To have a person approve them, ask about those members too.
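
One way to do that is to wrap the example’s callable. This is a minimal sketch. `ask_every_time()` and `ALWAYS_ASK` are hypothetical names, the two members in the set are only a starting point, and `context` is assumed to have the same fields that the example reads:

```python
import json
from collections.abc import Callable
from typing import Any

# Hypothetical set: add every member that can submit something in your task.
ALWAYS_ASK = {"left_click", "type"}


def ask_every_time(
    inner: Callable[[Any], bool], ask_user: Callable[[str], bool]
) -> Callable[[Any], bool]:
    """Hypothetical wrapper: ask about ALWAYS_ASK members, and pass the rest to inner."""

    def confirm(context: Any) -> bool:
        if context.member not in ALWAYS_ASK:
            return inner(context)
        # ensure_ascii escapes page-controlled characters in the URL and the input.
        detail = json.dumps(
            {"page": context.tab_url, "input": context.input.to_dict()},
            ensure_ascii=True,
            indent=2,
        )
        return ask_user(f"Allow {context.member}?\n{detail}")

    return confirm
```

Pass `confirm=ask_every_time(make_confirm(), ask_user)`. The wrapper doesn’t remember approvals, because the same click on the same URL can hit a different button after the page changes.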

Don’t enable `javascript_exec` unless [egress rules](https://platform.claude.com/docs/en/agents-and-tools/tool-use/browser-use-sdk#put-egress-policy-on-the-container) limit the browser’s outbound connections to the hosts the task needs. A script can send the page’s content to any address that the browser can reach.

A `javascript:` URL in a `navigate` call also runs script in the current page, even when `javascript_exec` is off. `confirm` sees that call as a `navigate`, so the example’s `confirm` callable would approve it. Your driver must refuse `javascript:` URLs. In the example, the [URL policy](https://platform.claude.com/docs/en/agents-and-tools/tool-use/browser-use-sdk#write-a-url-policy) refuses them before `confirm` runs.
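
A scheme check in the driver’s own `navigate` might look like this sketch. It assumes that the URL already has its scheme added and is the exact string you pass to the browser. `require_web_scheme()` is a hypothetical name, and the local `ToolError` stands in for the one from `anthropic.tools`:

```python
import re


class ToolError(Exception):
    """Stand-in for anthropic.tools.ToolError, so this sketch runs on its own."""


SCHEME = re.compile(r"([a-z][a-z0-9+.-]*):", re.IGNORECASE)
CONTROL_AND_SPACE = "".join(chr(code) for code in range(0x21))  # U+0000 to U+0020


def require_web_scheme(url: str) -> None:
    """Hypothetical helper: allow only http, https, and about:blank."""
    # URL parsers in browsers trim control characters and spaces from both ends,
    # and drop tabs and newlines anywhere, so clean the URL the same way first.
    cleaned = re.sub(r"[\t\n\r]", "", url.strip(CONTROL_AND_SPACE))
    if cleaned.lower() == "about:blank":
        return
    match = SCHEME.match(cleaned)
    if match is None or match.group(1).lower() not in ("http", "https"):
        raise ToolError("blocked: only http and https URLs can be opened")
```

The check lists the schemes it allows rather than the ones it refuses, so it also refuses a scheme you didn’t think of.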

### Isolate the browser host

Run the browser in a dedicated, minimal-privilege container or VM for each session:

* Run as a non-root user, with a read-only root filesystem where the browser allows it.
* Mount nothing from the host beyond the upload and download directories you configured, if any.
* Keep credentials out of the environment, and start from a fresh browser profile.
* Share no filesystem with other tools Claude can call.
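
As a rough sketch, assuming you use Docker, these points can map to `docker run` flags as follows. The function name, the image, the network, the user ID, and the mount paths are hypothetical. Your browser’s own sandbox might need further settings:

```python
import shlex


def browser_container_args(image: str, session_id: str, network: str) -> list[str]:
    """Hypothetical helper: the docker command for one session's browser."""
    return [
        "docker", "run", "--rm",  # remove the container when the session ends
        "--name", f"browser-{session_id}",
        "--user", "10001:10001",  # hypothetical non-root user
        "--read-only",
        "--cap-drop", "ALL",
        "--security-opt", "no-new-privileges",
        "--network", network,  # a network that enforces your egress policy
        # In-memory mounts: scratch space for a fresh profile, and downloads.
        "--tmpfs", "/tmp:rw,nosuid,nodev",
        "--tmpfs", "/downloads:rw,noexec,nosuid,nodev,mode=0700,uid=10001,gid=10001",
        image,
    ]


# Hypothetical image and network names.
print(shlex.join(browser_container_args("my-browser:1", "a1b2", "browser-egress")))
```

The command mounts no host directory and sets no environment variable, so the container gets neither host files nor credentials unless you add them.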

<Warning>
  The browser profile must not be signed in to any account whose data or actions you wouldn’t hand to Claude. `javascript_exec` runs with the page’s own authority: its cookies, its storage, and its signed-in sessions.
</Warning>

Run the code that calls the API outside the browser’s container, because that code holds your API key and the conversation. The tool runner and `tool_result` (typescript: `toolResult`) both run the toolset in that code’s process, so the browser doesn’t share the toolset’s filesystem. Treat the browser as remote: [Remote and hosted browsers](https://platform.claude.com/docs/en/agents-and-tools/tool-use/browser-use-sdk#remote-and-hosted-browsers) applies.

Treat everything a page returns as untrusted, including page text, screenshots, console and network entries, tab titles, and download names.

### Remote and hosted browsers

Some browsers don’t share a filesystem with the process that runs the SDK. Examples are a browser in another container, one you reach at a DevTools URL, and one from a hosted browser service. With these, the URL policy, request interception, and `confirm` still run in your process.

With a hosted browser, the provider controls egress and host isolation. Your own egress policy doesn’t apply there, so the driver’s request hook is your only check on the browser’s requests. Find out what the browser’s network can reach.

The shipped path checks don’t protect a remote browser. `BetaLocalFilePolicy` (typescript: `BetaNodeFilePolicy`) checks paths on the filesystem of the process that runs the SDK, and the browser reads and writes its own filesystem.

The SDK can’t detect that a browser is remote. So for a remote browser, keep `file_upload` off unless your driver checks upload paths where the browser runs, with a `BetaFilePolicy` of its own. A `BetaFilePolicy` vets each upload’s paths and document IDs, and determines whether Claude sees a download’s path.

Have a remote browser refuse downloads, unless its own host has the download setup from [Confine uploads and downloads](https://platform.claude.com/docs/en/agents-and-tools/tool-use/browser-use-sdk#confine-uploads-and-downloads).

Keep the provider’s API key and the session’s connection URL, which can contain a key, out of logs, tool results, and error text. If the provider records sessions, the recording is another copy of everything Claude saw and typed, and the provider’s retention terms apply to it.
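
For logs, one option is a formatter that removes the known secrets from each formatted record, including tracebacks. This is a minimal sketch. `redact()`, `RedactingFormatter`, and the sample key and URL are hypothetical:

```python
import logging


def redact(text: str, secrets: list[str]) -> str:
    """Hypothetical helper: replace each known secret with a marker."""
    # Longest first, so a URL that contains the key is replaced as a whole.
    for secret in sorted(filter(None, secrets), key=len, reverse=True):
        text = text.replace(secret, "[redacted]")
    return text


class RedactingFormatter(logging.Formatter):
    """Hypothetical formatter: redact the final text, traceback included."""

    def __init__(self, secrets: list[str]) -> None:
        super().__init__()
        self.secrets = secrets

    def format(self, record: logging.LogRecord) -> str:
        return redact(super().format(record), self.secrets)


key = "key-123"  # hypothetical provider key
url = f"wss://browser.invalid/session?token={key}"  # hypothetical connection URL
print(redact(f"connect failed: {url}", [key, url]))  # connect failed: [redacted]
```

The function matches exact strings only, so it misses an encoded or partial copy of a secret. For tool results and error text, a fixed phrase is safer.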

## Computer toolset

`BetaAbstractComputerToolset20260801` is the class for the [computer use tool](https://platform.claude.com/docs/en/agents-and-tools/tool-use/computer-use-tool). A driver is a subclass with one method for each tool, such as `screenshot` or `left_click`. Start from a partner’s driver under [Partner integrations](https://platform.claude.com/docs/en/agents-and-tools/tool-use/browser-use-sdk#partner-integrations). To write your own, the claude-quickstarts repository has a [minimal VNC example](https://github.com/anthropics/claude-quickstarts/tree/main/computer-toolset) in Python and TypeScript. It controls a desktop over VNC, and it isn’t production code.

The class takes `configs`, `confirm`, and `tool_configs` (typescript: `toolConfigs`), and you pass them as you do for the browser class. [Customize a driver](https://platform.claude.com/docs/en/agents-and-tools/tool-use/browser-use-sdk#customize-a-driver), [Handle errors](https://platform.claude.com/docs/en/agents-and-tools/tool-use/browser-use-sdk#handle-errors), [Start calls while the response streams](https://platform.claude.com/docs/en/agents-and-tools/tool-use/browser-use-sdk#start-calls-while-the-response-streams), and [Run without the tool runner](https://platform.claude.com/docs/en/agents-and-tools/tool-use/browser-use-sdk#run-without-the-tool-runner) apply to it too, with these differences:

* **Browser-only options:** The class has no [URL policy](https://platform.claude.com/docs/en/agents-and-tools/tool-use/browser-use-sdk#write-a-url-policy), no [file policy](https://platform.claude.com/docs/en/agents-and-tools/tool-use/browser-use-sdk#confine-uploads-and-downloads), and no [state report](https://platform.claude.com/docs/en/agents-and-tools/tool-use/browser-use-sdk#report-browser-state).
* **`configs`:** Every tool you implement is on by default. The per-tool settings are listed under [Tool parameters](https://platform.claude.com/docs/en/agents-and-tools/tool-use/computer-use-tool#tool-parameters).
* **`confirm`:** If your class implements `type`, `key`, or `hold_key`, the constructor raises a configuration error unless you pass a `confirm` callable or turn those tools off with `configs`. A class that overrides `execute` counts as implementing all three.
* **Skipped calls:** After a failed computer call, the tool runner answers the turn’s later computer calls with `Not executed: an earlier computer action in this turn failed.` Browser calls get a different text. In a loop you write, answer the skipped computer calls with that exact text ([Batch actions in the computer use tool](https://platform.claude.com/docs/en/agents-and-tools/tool-use/computer-use-tool#batch-actions)).
* **`execute`:** In TypeScript, an `execute` override types `name` as `BetaComputerMemberName` and `input` as `BetaComputerMemberInput`. Both come from `@anthropic-ai/sdk/resources/beta`.
* **Error text:** The SDK doesn’t hide local paths in a computer tool’s error text or in the text a tool returns. Claude reads both, cut at 4,096 characters. Catch exceptions in your tools, and raise `ToolError` (throw it in TypeScript) with your own text.
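
In a loop you write, the skipped-call rule can be sketched as follows. `Outcome` and `run_turn()` are hypothetical and stand in for your own `tool_result` handling. Marking a skipped call as an error is an assumption, so check it against the batch actions section:

```python
from collections.abc import Callable
from dataclasses import dataclass

SKIPPED = "Not executed: an earlier computer action in this turn failed."


@dataclass
class Outcome:
    """Hypothetical record: what you send back for one computer call."""

    call_id: str
    text: str
    is_error: bool


def run_turn(call_ids: list[str], run: Callable[[str], Outcome]) -> list[Outcome]:
    """Hypothetical helper: run a turn's computer calls in order until one fails."""
    outcomes: list[Outcome] = []
    failed = False
    for call_id in call_ids:
        if failed:
            # Assumption: a skipped call is reported as an error.
            outcomes.append(Outcome(call_id, SKIPPED, is_error=True))
            continue
        outcome = run(call_id)
        failed = outcome.is_error
        outcomes.append(outcome)
    return outcomes
```

Every call still gets an answer, but nothing runs after the first failure, because the later calls assumed a screen that the failed call never produced.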

### Write a desktop driver

This driver implements five of the 17 tools listed under [Available actions](https://platform.claude.com/docs/en/agents-and-tools/tool-use/computer-use-tool#available-actions). A tool you don’t implement is sent to the API as disabled, as [Implement a driver](https://platform.claude.com/docs/en/agents-and-tools/tool-use/browser-use-sdk#implement-a-driver) explains. In the example, `display` stands for your own wrapper around whatever controls the desktop, such as a VNC client or `xdotool`, and `ask_user()` (typescript: `askUser()`) stands for your own function that asks a person.

<CodeGroup exclude="shell:cURL, shell:CLI, csharp, go, java, php, ruby">
  ```python Python
  from anthropic import Anthropic
  from anthropic.tools.computer import (
      BetaAbstractComputerToolset20260801,
      BetaComputerCursorPositionResult,
      BetaScreenshotResult,
      BetaToolsetCallContext,
  )
  from anthropic.types.beta import (
      BetaComputerCursorPositionInput,
      BetaComputerKeyInput,
      BetaComputerLeftClickInput,
      BetaComputerScreenshotInput,
      BetaComputerTypeInput,
  )


  class MyDesktop(BetaAbstractComputerToolset20260801):
      def __init__(self, display, **options):
          super().__init__(**options)
          self.display = display

      def screenshot(
          self, context: BetaToolsetCallContext, input: BetaComputerScreenshotInput
      ) -> BetaScreenshotResult:
          # Claude's coordinates are pixel positions in this image.
          data = self.display.png_base64()
          return BetaScreenshotResult(data=data, media_type="image/png")

      def cursor_position(
          self, context: BetaToolsetCallContext, input: BetaComputerCursorPositionInput
      ) -> BetaComputerCursorPositionResult:
          x, y = self.display.cursor()
          return BetaComputerCursorPositionResult(x=x, y=y)

      def left_click(
          self, context: BetaToolsetCallContext, input: BetaComputerLeftClickInput
      ) -> None:
          # input.coordinate is [x, y], or None to click at the cursor. input.text is a
          # modifier to hold, such as "shift". Nothing to return: Claude reads "Clicked."
          self.display.click(input.coordinate, input.text)

      def type(
          self, context: BetaToolsetCallContext, input: BetaComputerTypeInput
      ) -> None:
          self.display.type(input.text)

      def key(self, context: BetaToolsetCallContext, input: BetaComputerKeyInput) -> None:
          self.display.press(input.text, input.repeat or 1)

      def close(self) -> None:
          super().close()  # first, so no call is still using the desktop when it closes
          self.display.close()


  client = Anthropic()
  with MyDesktop(
      display,
      # required for type and key; see Run the computer toolset safely
      confirm=lambda context: ask_user(f'Allow the "{context.member}" tool?'),
  ) as desktop:
      runner = client.beta.messages.tool_runner(
          model="claude-opus-5-6",
          max_tokens=1024,
          tools=[desktop],
          messages=[
              {"role": "user", "content": "Open the calculator and compute 17 * 23."}
          ],
      )
      for message in runner:
          print(message)
  ```

  ```typescript TypeScript
  import Anthropic from "@anthropic-ai/sdk";
  import {
    BetaAbstractComputerToolset20260801,
    type BetaComputerCursorPositionResult,
    type BetaComputerToolsetOptions,
    type BetaScreenshotResult,
    type BetaToolsetCallContext
  } from "@anthropic-ai/sdk/helpers/beta/toolsets";
  import type {
    BetaComputerCursorPositionInput,
    BetaComputerKeyInput,
    BetaComputerLeftClickInput,
    BetaComputerScreenshotInput,
    BetaComputerTypeInput
  } from "@anthropic-ai/sdk/resources/beta";

  class MyDesktop extends BetaAbstractComputerToolset20260801 {
    constructor(
      private display: Display,
      options: BetaComputerToolsetOptions = {}
    ) {
      super(options);
    }

    protected override async screenshot(
      ctx: BetaToolsetCallContext,
      input: BetaComputerScreenshotInput
    ): Promise<BetaScreenshotResult> {
      // Claude's coordinates are pixel positions in this image.
      return { data: await this.display.pngBase64(), mediaType: "image/png" };
    }

    protected override async cursor_position(
      ctx: BetaToolsetCallContext,
      input: BetaComputerCursorPositionInput
    ): Promise<BetaComputerCursorPositionResult> {
      const { x, y } = await this.display.cursor();
      return { x, y };
    }

    protected override async left_click(
      ctx: BetaToolsetCallContext,
      input: BetaComputerLeftClickInput
    ): Promise<void> {
      // input.coordinate is [x, y], or null or undefined to click at the cursor. input.text
      // is a modifier to hold, such as "shift". Nothing to return: Claude reads "Clicked."
      await this.display.click(input.coordinate, input.text);
    }

    // The type tool is spelled type_ in TypeScript.
    protected override async type_(
      ctx: BetaToolsetCallContext,
      input: BetaComputerTypeInput
    ): Promise<void> {
      await this.display.type(input.text);
    }

    protected override async key(
      ctx: BetaToolsetCallContext,
      input: BetaComputerKeyInput
    ): Promise<void> {
      await this.display.press(input.text, input.repeat ?? 1);
    }

    override async close(): Promise<void> {
      await super.close(); // first, so no call is still using the desktop when it closes
      await this.display.close();
    }
  }

  const client = new Anthropic();
  const desktop = new MyDesktop(display, {
    // required for type and key; see Run the computer toolset safely
    confirm: (ctx) => askUser(`Allow the "${ctx.member}" tool?`)
  });
  try {
    const runner = client.beta.messages.toolRunner({
      model: "claude-opus-5-6",
      max_tokens: 1024,
      tools: [desktop],
      messages: [{ role: "user", content: "Open the calculator and compute 17 * 23." }]
    });
    for await (const message of runner) {
      console.log(message);
    }
  } finally {
    await desktop.close();
  }
  ```
</CodeGroup>

<Warning>
  The `confirm` in this example asks a person before every call the driver runs. Before you run the driver against anything but a throwaway machine, read [Run the computer toolset safely](https://platform.claude.com/docs/en/agents-and-tools/tool-use/browser-use-sdk#run-the-computer-toolset-safely).
</Warning>

Four tools have no input fields: `screenshot`, `cursor_position`, `left_mouse_down`, and `left_mouse_up`. Every input type, including theirs, comes from `anthropic.types.beta` (typescript: `@anthropic-ai/sdk/resources/beta`).

In TypeScript, write tools as methods, not arrow-function fields. [Implement a driver](https://platform.claude.com/docs/en/agents-and-tools/tool-use/browser-use-sdk#implement-a-driver) gives the reason.

### Scale coordinates and size images

Every point Claude sends is a pixel position in the screenshots you return: each `coordinate` and `start_coordinate`, and both corners of a `zoom` `region`. The SDK passes them to your tools unchanged.

If your screenshots are a different size from the display, convert in both directions in your driver: Claude’s points to display pixels, and the cursor position you report to screenshot pixels. Keep the screenshot size the same for the whole session, and give it the display’s aspect ratio:

<CodeGroup exclude="shell:cURL, shell:CLI, csharp, go, java, php, ruby">
  ```python Python
  from anthropic.tools import ToolError

  SCREENSHOT_SIZE = (1280, 720)  # the size of every full screenshot the driver returns
  DISPLAY_SIZE = (2560, 1440)


  def to_display(coordinate: list[int]) -> tuple[int, int]:
      x, y = coordinate
      width, height = SCREENSHOT_SIZE
      if not (0 <= x < width and 0 <= y < height):
          # Refuse the point. Moving it into range would click where Claude didn't choose.
          raise ToolError(f"[{x}, {y}] is outside the {width}x{height} screenshot")
      return x * DISPLAY_SIZE[0] // width, y * DISPLAY_SIZE[1] // height


  def to_screenshot(x: int, y: int) -> tuple[int, int]:
      width, height = DISPLAY_SIZE
      return x * SCREENSHOT_SIZE[0] // width, y * SCREENSHOT_SIZE[1] // height


  to_display([640, 360])  # (1280, 720)
  ```

  ```typescript TypeScript
  import { ToolError } from "@anthropic-ai/sdk/helpers/beta/toolsets";

  const SCREENSHOT_SIZE = { width: 1280, height: 720 }; // the size of every full screenshot
  const DISPLAY_SIZE = { width: 2560, height: 1440 };

  function toDisplay(coordinate: number[]): [number, number] {
    const [x, y] = coordinate;
    const { width, height } = SCREENSHOT_SIZE;
    if (x < 0 || x >= width || y < 0 || y >= height) {
      // Refuse the point. Moving it into range would click where Claude didn't choose.
      throw new ToolError(`[${x}, ${y}] is outside the ${width}x${height} screenshot`);
    }
    return [
      Math.floor((x * DISPLAY_SIZE.width) / width),
      Math.floor((y * DISPLAY_SIZE.height) / height)
    ];
  }

  function toScreenshot(x: number, y: number): [number, number] {
    return [
      Math.floor((x * SCREENSHOT_SIZE.width) / DISPLAY_SIZE.width),
      Math.floor((y * SCREENSHOT_SIZE.height) / DISPLAY_SIZE.height)
    ];
  }

  toDisplay([640, 360]); // [1280, 720]
  ```
</CodeGroup>

Call `to_display()` (TypeScript: `toDisplay()`) on each `coordinate` and `start_coordinate` before you act on it, and `to_screenshot()` (TypeScript: `toScreenshot()`) on the position that `cursor_position` reports. A click or scroll with no `coordinate` acts at the cursor, so it has nothing to convert. Scale both corners of a `zoom` `region` by the same factors. Returning a `zoom` image doesn’t change the coordinate space: the next points Claude sends are still pixel positions in the full screenshot.
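
A minimal sketch of that `region` conversion follows. It assumes the `region` is ordered `[x1, y1, x2, y2]` (top-left corner, then bottom-right corner) and that the bottom-right corner can sit on the screenshot’s edge. The `region_to_display()` name is hypothetical, and the local `ToolError` class stands in for the SDK’s so the sketch runs on its own.

```python
class ToolError(Exception):
    """Stand-in for anthropic.tools.ToolError, so this sketch runs on its own."""


SCREENSHOT_SIZE = (1280, 720)  # the size of every full screenshot the driver returns
DISPLAY_SIZE = (2560, 1440)


def region_to_display(region: list[int]) -> tuple[int, int, int, int]:
    """Hypothetical helper: convert a zoom region from screenshot to display pixels."""
    # Assumption: region is [x1, y1, x2, y2], top-left corner then bottom-right corner.
    x1, y1, x2, y2 = region
    width, height = SCREENSHOT_SIZE
    # Refuse an empty, inverted, or out-of-range region instead of clamping it.
    if not (0 <= x1 < x2 <= width and 0 <= y1 < y2 <= height):
        raise ToolError(f"{region} is not a valid region of the {width}x{height} screenshot")
    display_width, display_height = DISPLAY_SIZE
    return (
        x1 * display_width // width,
        y1 * display_height // height,
        x2 * display_width // width,
        y2 * display_height // height,
    )


region_to_display([100, 50, 400, 200])  # (200, 100, 800, 400)
```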

The SDK never reads or resizes an image. The API rejects an image over the model’s limits, which ends the run, so scale each screenshot and `zoom` image in the driver before you return it. See [Size screenshots to fit image limits](https://platform.claude.com/docs/en/agents-and-tools/tool-use/computer-use-tool#handle-coordinate-scaling-for-higher-resolutions). On a long run, one request can hold more than 20 images, and the API then applies a stricter limit to each one. See [Manage screenshot history](https://platform.claude.com/docs/en/agents-and-tools/tool-use/computer-use-tool#manage-screenshot-history).
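
One way to pick a target size is to shrink both sides by a single factor, which keeps the aspect ratio. This is a minimal sketch that assumes a limit on the long edge and a limit on total pixels. The `fit_size()` name is hypothetical, and the two limits in the call are placeholders, not the API’s values, so take the real ones from the linked pages.

```python
import math


def fit_size(width: int, height: int, max_long_edge: int, max_pixels: int) -> tuple[int, int]:
    """Hypothetical helper: scale a size down to fit both limits. It never enlarges."""
    scale = min(
        1.0,  # leave an image that already fits at its own size
        max_long_edge / max(width, height),  # keep the longer side within its limit
        math.sqrt(max_pixels / (width * height)),  # keep the pixel count within its limit
    )
    # Round down so rounding doesn't push the result back over a limit.
    return max(1, math.floor(width * scale)), max(1, math.floor(height * scale))


# Assumption: both limits below are placeholders, not the API's values.
fit_size(2560, 1440, max_long_edge=1280, max_pixels=1_000_000)  # (1280, 720)
```

For full screenshots, compute the size once from the display size and reuse it, so the screenshot size stays the same for the whole session.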

### Input checks and results

Don’t rely on the SDK to check a call’s input. Have your driver check the fields it uses and refuse a call it can’t run: raise `ToolError` (throw it in TypeScript). Claude reads the message and can send a corrected call.

The SDK doesn’t limit a `duration`, a `repeat` count, or a `scroll_amount`, so your driver has to. Step 4 under [Run the computer toolset safely](https://platform.claude.com/docs/en/agents-and-tools/tool-use/browser-use-sdk#run-the-computer-toolset-safely) covers which values to refuse.
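
A driver could check those three fields with one helper, as in this minimal sketch. The `check_bounded()` name and the values in `LIMITS` are assumptions to tune for your desktop, and the local `ToolError` class stands in for the SDK’s so the sketch runs on its own.

```python
class ToolError(Exception):
    """Stand-in for anthropic.tools.ToolError, so this sketch runs on its own."""


# Assumption: illustrative upper bounds, with duration taken to be in seconds.
LIMITS = {"duration": 30, "repeat": 50, "scroll_amount": 100}


def check_bounded(name: str, value: object) -> None:
    """Hypothetical helper: refuse a numeric field that is malformed or out of range."""
    if value is None:
        return  # the call didn't set this field
    # bool is a subclass of int in Python, so rule it out explicitly.
    if isinstance(value, bool) or not isinstance(value, (int, float)):
        raise ToolError(f"{name} must be a number, got {value!r}")
    limit = LIMITS[name]
    if not 0 <= value <= limit:
        # State the allowed range so Claude can send a corrected call.
        raise ToolError(f"{name} must be between 0 and {limit}, got {value}")


check_bounded("duration", 2)  # within the limit, so nothing is raised
```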

What a tool returns determines what Claude reads:

| Tool | Returns | Claude reads |
| ----- | ----- | ----- |
| `screenshot`, `zoom` | `BetaScreenshotResult` | One image block |
| `cursor_position` | `BetaComputerCursorPositionResult` | `X={x},Y={y}` |
| Every other tool | Nothing, or one line of text | A short confirmation, such as `Clicked.`, then the returned line in a text block of its own |

### Run the computer toolset safely

What’s on the screen steers Claude’s next action. A page or a notification can attempt to make Claude type into the wrong window, or trigger an action with real effects.

<Warning>
  A driver that implements `type`, `key`, or `hold_key` needs a `confirm` callable. Without one, the constructor raises a configuration error, unless `configs` turns those tools off. The SDK never asks a person for approval itself: it runs every call that your `confirm` approves, and with no `confirm` it runs every call, including every click. Every computer tool you implement is on by default.
</Warning>

Before you run a driver against anything but a throwaway machine, take these five steps:

1. Isolate the desktop. Run it in a dedicated, minimal-privilege container or VM for each session, with no credentials and no host mounts. Install only the applications the task needs. Run the code that calls the API outside it.
2. Gate actions that have real effects with `confirm`. A purchase or a sent message is an ordinary `left_click`, `type`, or `key` call, and `confirm` receives the tool and its input, not the screen. Choose which tools need approval based on the applications Claude can reach on the desktop.
3. Keep terminals, run dialogs, and launchers off the desktop unless the task needs one. When one has keyboard focus, `type`, `key`, and `hold_key` run whatever Claude types, and a click can start a program. If the task needs one, ask a person before keyboard input and clicks, and isolate the desktop so that a command can reach no further than the task needs.
4. Refuse input your desktop shouldn’t honor, such as a point outside the screenshot, a `wait` of several minutes, or a very large `repeat` or `scroll_amount`. Raise `ToolError` (throw it in TypeScript) instead of moving the value into range.
5. Treat everything on the screen as untrusted, including window titles and clipboard text. Don’t run it or pass it on unchecked.

The SDK applies step 2 through the callable you pass. The other steps are up to your driver and your deployment. The precautions under [Security considerations for the computer use tool](https://platform.claude.com/docs/en/agents-and-tools/tool-use/computer-use-tool#security-considerations) apply as well.

The following `confirm` asks a person before any keyboard input, through your own `ask_user()` (TypeScript: `askUser()`) function, and approves every other call. `context.member` (TypeScript: `ctx.member`) is the tool’s name. To have a person approve clicks too, set `ASK_FIRST` to `KEYBOARD | CLICKS` (TypeScript: `new Set([...KEYBOARD, ...CLICKS])`).

<CodeGroup exclude="shell:cURL, shell:CLI, csharp, go, java, php, ruby">
  ```python Python
  from anthropic.tools.computer import BetaComputerConfirmContext

  KEYBOARD = {"type", "key", "hold_key"}
  CLICKS = {
      "left_click",
      "right_click",
      "middle_click",
      "double_click",
      "triple_click",
      "left_click_drag",
      "left_mouse_down",
      "left_mouse_up",
  }
  ASK_FIRST = KEYBOARD


  def confirm(context: BetaComputerConfirmContext) -> bool:
      if context.member not in ASK_FIRST:
          return True
      # shown is the function from "Gate consequential members".
      detail = shown(context.input.to_dict())
      return ask_user(f'Allow the "{context.member}" tool with this input?\n{detail}')


  desktop = MyDesktop(display, confirm=confirm)
  ```

  ```typescript TypeScript
  import type { BetaComputerConfirmContext } from "@anthropic-ai/sdk/helpers/beta/toolsets";

  const KEYBOARD = ["type", "key", "hold_key"];
  const CLICKS = [
    "left_click",
    "right_click",
    "middle_click",
    "double_click",
    "triple_click",
    "left_click_drag",
    "left_mouse_down",
    "left_mouse_up"
  ];
  const ASK_FIRST = new Set(KEYBOARD);

  async function confirm(ctx: BetaComputerConfirmContext): Promise<boolean> {
    if (!ASK_FIRST.has(ctx.member)) {
      return true;
    }
    // shown is the function from "Gate consequential members".
    return askUser(`Allow the "${ctx.member}" tool with this input?\n${shown(ctx.input)}`);
  }

  const desktop = new MyDesktop(display, { confirm });
  ```
</CodeGroup>

A refused call gets an error result, and the run continues. For a refused `type` call, Claude reads `The user did not grant permission to run 'type'. Do not retry it unless the user asks you to.`

This `confirm` approves every tool that isn’t in `ASK_FIRST`, including any tool you add later. To fail closed, automatically approve only the tools with no effect on the desktop (`screenshot`, `zoom`, `cursor_position`, and `wait`) and ask a person about every other tool.
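
A fail-closed version might look like this minimal sketch. The `make_confirm()` factory and the `NO_EFFECT` name are hypothetical. The factory takes your own `ask_user()` and `shown()` functions as arguments.

```python
from collections.abc import Callable
from typing import TYPE_CHECKING, Any

if TYPE_CHECKING:
    from anthropic.tools.computer import BetaComputerConfirmContext

# The only tools approved without asking: none of them changes the desktop.
NO_EFFECT = {"screenshot", "zoom", "cursor_position", "wait"}


def make_confirm(
    ask_user: Callable[[str], bool],
    shown: Callable[[dict[str, Any]], str],
) -> Callable[["BetaComputerConfirmContext"], bool]:
    """Hypothetical factory: build a confirm callable that asks by default."""

    def confirm(context: "BetaComputerConfirmContext") -> bool:
        if context.member in NO_EFFECT:
            return True
        # Every other tool, including one added later, goes to a person.
        detail = shown(context.input.to_dict())
        return ask_user(f'Allow the "{context.member}" tool with this input?\n{detail}')

    return confirm
```

Pass the result as before: `MyDesktop(display, confirm=make_confirm(ask_user, shown))`. Because the set lists what’s allowed instead of what’s gated, a tool you forget to list triggers a prompt instead of running unchecked.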

### Use both toolsets in one request

Pass both instances in `tools`. Each call carries its `toolset_name`, `browser` or `computer`, and the tool runner sends the call to the matching instance. After a failed call, the tool runner skips only the turn’s later calls to the same toolset, so a failed computer call doesn’t skip the turn’s browser calls.

<CodeGroup exclude="shell:cURL, shell:CLI, csharp, go, java, php, ruby">
  ```python Python
  # MyBrowser, backend, and url_policy are from the advanced example.
  # confirm is the function from "Run the computer toolset safely".
  with (
      MyBrowser(backend, url_policy=url_policy) as browser,
      MyDesktop(display, confirm=confirm) as desktop,
  ):
      runner = client.beta.messages.tool_runner(
          model="claude-opus-5-6",
          max_tokens=1024,
          tools=[browser, desktop],
          messages=[
              {
                  "role": "user",
                  "content": "Copy the heading on example.com into the open text editor.",
              }
          ],
          stream=True,
          run_tools_eagerly=True,  # so a call can start before the response ends
      )
      for stream in runner:
          print(stream.get_final_message())
  ```

  ```typescript TypeScript
  // MyBrowser, backend, and urlPolicy are from the advanced example.
  // confirm is the function from "Run the computer toolset safely".
  const browser = new MyBrowser(backend, { urlPolicy });
  const desktop = new MyDesktop(display, { confirm });
  try {
    const runner = client.beta.messages.toolRunner({
      model: "claude-opus-5-6",
      max_tokens: 1024,
      tools: [browser, desktop],
      messages: [
        { role: "user", content: "Copy the heading on example.com into the open text editor." }
      ],
      stream: true,
      runToolsEagerly: true // so a call can start before the response ends
    });
    for await (const stream of runner) {
      console.log(await stream.finalMessage());
    }
  } finally {
    await Promise.all([browser.close(), desktop.close()]);
  }
  ```
</CodeGroup>

If you write the loop yourself, answer each call with `tool_result` (TypeScript: `toolResult`) on the instance whose `toolset_name` (TypeScript: `toolsetName`) matches the call’s `toolset_name`. In each turn, track failed calls for each toolset separately, and answer a skipped call with that toolset’s own text. [Run without the tool runner](https://platform.claude.com/docs/en/agents-and-tools/tool-use/browser-use-sdk#run-without-the-tool-runner) has the browser’s text, and the Skipped calls bullet at the top of this section has the computer’s.
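
The per-toolset tracking can be sketched as follows. `Handler` and `answer_turn()` are hypothetical: `run` would wrap the instance’s `tool_result`, and `skip` would build the result that carries that toolset’s skipped-call text. A failed result sets `is_error`.

```python
from collections.abc import Callable
from dataclasses import dataclass
from typing import Any

from anthropic.types.beta import BetaToolResultBlockParam

Call = Any  # a tool_use block from the response's content


@dataclass
class Handler:
    """Hypothetical pair of callbacks for one toolset."""

    run: Callable[[Call], BetaToolResultBlockParam]  # runs the call and returns its result
    skip: Callable[[Call], BetaToolResultBlockParam]  # returns this toolset's skipped-call result


def answer_turn(
    calls: list[Call], handlers: dict[str, Handler]
) -> list[BetaToolResultBlockParam]:
    """Answer one turn's calls in order, skipping within a toolset after it fails."""
    failed: set[str] = set()  # toolsets with a failed call, reset on every turn
    results: list[BetaToolResultBlockParam] = []
    for call in calls:
        name = call.toolset_name  # "browser" or "computer"
        handler = handlers[name]
        if name in failed:
            results.append(handler.skip(call))
            continue
        result = handler.run(call)
        # A failed call's result sets is_error.
        if result.get("is_error"):
            failed.add(name)
        results.append(result)
    return results
```

Every call gets exactly one result, whether it ran or was skipped, and a failure in one toolset leaves the other toolset’s calls running.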

## Reference

The constructor options have the same meaning in both SDKs:

| Python | TypeScript | Sets |
| ----- | ----- | ----- |
| `configs` | `configs` | Which members are enabled |
| `confirm` | `confirm` | The callable that approves or refuses each call |
| `url_policy` | `urlPolicy` | Your URL policy, which the SDK calls before each `navigate` to a URL |
| `file_policy` | `filePolicy` | Upload roots and download path exposure |
| `tool_configs` | `toolConfigs` | Fields for the `tools` entry, such as `cache_control` |
| The `_browser_state` method | `browserState` | The state report |

The browser class takes every option in the table. The computer class takes only `configs`, `confirm`, and `tool_configs` (TypeScript: `toolConfigs`).

You can’t change an option after construction. The [Python browser toolset guide](https://github.com/anthropics/anthropic-sdk-python/blob/main/browser-toolset.md), the [TypeScript browser toolset guide](https://github.com/anthropics/anthropic-sdk-typescript/blob/main/browser-toolset.md), the [Python computer toolset guide](https://github.com/anthropics/anthropic-sdk-python/blob/main/computer-toolset.md), and the [TypeScript computer toolset guide](https://github.com/anthropics/anthropic-sdk-typescript/blob/main/computer-toolset.md) describe each option. The Python guides also cover the async classes, `BetaAsyncAbstractBrowserToolset20260801` and `BetaAsyncAbstractComputerToolset20260801`.

## Limitations

* **The SDK doesn’t include a browser, a desktop, a ready-made driver, or a URL policy:** You supply them. See [Partner integrations](https://platform.claude.com/docs/en/agents-and-tools/tool-use/browser-use-sdk#partner-integrations), [Implement a driver](https://platform.claude.com/docs/en/agents-and-tools/tool-use/browser-use-sdk#implement-a-driver), and [Write a URL policy](https://platform.claude.com/docs/en/agents-and-tools/tool-use/browser-use-sdk#write-a-url-policy).
* **The URL policy sees only `navigate` calls:** It doesn’t see the requests a page makes, or pages that open any other way, such as from a link Claude clicks or a redirect. See [Intercept requests in the driver](https://platform.claude.com/docs/en/agents-and-tools/tool-use/browser-use-sdk#intercept-requests-in-the-driver).
* **An approval is based on the last state report:** The page can change after that report. The SDK doesn’t check the page again before the call runs.
* **Calls on one toolset run one at a time:** You can’t turn this off.
* **The SDK doesn’t fully check the tabs in a state report:** It doesn’t check that tab IDs are unique or how many tabs there are, and it doesn’t always check that one tab is active. The API rejects a report that breaks those rules.
* **For a computer call, `confirm` receives the tool and its input, not the screen:** The tool and input alone don’t tell you what a click at a given point does.
* **The SDK doesn’t resize a computer toolset’s images:** The API rejects an image over the model’s limits. See [Scale coordinates and size images](https://platform.claude.com/docs/en/agents-and-tools/tool-use/browser-use-sdk#scale-coordinates-and-size-images).

## Next steps

<CardGroup cols={2}>
  <Card title="Browser use tool" icon="browser" href="https://platform.claude.com/docs/en/agents-and-tools/tool-use/browser-use-tool">
    The member tools, the `browser_state` block, and the tool’s security considerations.
  </Card>

  <Card title="Computer use tool" icon="computer" href="https://platform.claude.com/docs/en/agents-and-tools/tool-use/computer-use-tool">
    The 17 tools, coordinates and image limits, and the tool’s security considerations.
  </Card>

  <Card title="Tool runner (SDK)" icon="arrows-clockwise" href="https://platform.claude.com/docs/en/agents-and-tools/tool-use/tool-runner">
    How the SDK runs the loop, and how to change the messages it sends.
  </Card>

  <Card title="Mitigate jailbreaks and prompt injections" icon="shield" href="https://platform.claude.com/docs/en/test-and-evaluate/strengthen-guardrails/mitigate-jailbreaks">
    Guardrails for any application that reads untrusted content.
  </Card>
</CardGroup>

## Availability

Browser and computer use SDK toolsets are in beta on select models.

### API support

* **[Managed Agents](https://platform.claude.com/docs/en/managed-agents/overview)**: Not available.

#### Claude API, [Claude Models on Google Cloud (Anthropic managed)](https://platform.claude.com/docs/en/build-with-claude/claude-models-on-google-cloud/anthropic-managed), [Claude Models on Google Cloud (Google managed)](https://platform.claude.com/docs/en/build-with-claude/claude-models-on-google-cloud/google-managed), [Microsoft Foundry (hosted on Anthropic)](https://platform.claude.com/docs/en/build-with-claude/claude-in-microsoft-foundry)

| API | Status | Models |
| ----- | ----- | ----- |
| [Messages API](https://platform.claude.com/docs/en/build-with-claude/working-with-messages) | Beta | [Claude Fable 5.2](https://platform.claude.com/docs/en/models/fable-5-2/overview), [Claude Mythos 5.2](https://platform.claude.com/docs/en/models/mythos-5-2/overview), [Claude Fable 5.1](https://platform.claude.com/docs/en/models/fable-5-1/overview), [Claude Mythos 5.1](https://platform.claude.com/docs/en/models/mythos-5-1/overview), [Claude Fable 5](https://platform.claude.com/docs/en/models/fable-5/overview), [Claude Mythos 5](https://platform.claude.com/docs/en/models/mythos-5/overview), [Claude Opus 5.6](https://platform.claude.com/docs/en/models/opus-5-6/overview), [Claude Opus 5.5](https://platform.claude.com/docs/en/models/opus-5-5/overview), [Claude Opus 5](https://platform.claude.com/docs/en/models/opus-5/overview), [Claude Opus 4.8](https://platform.claude.com/docs/en/models/opus-4-8/overview), [Claude Sonnet 5.6](https://platform.claude.com/docs/en/models/sonnet-5-6/overview), [Claude Sonnet 5.5](https://platform.claude.com/docs/en/models/sonnet-5-5/overview), [Claude Sonnet 5](https://platform.claude.com/docs/en/models/sonnet-5/overview), [Claude Haiku 5.5](https://platform.claude.com/docs/en/models/haiku-5-5/overview) |

#### [Amazon Bedrock](https://platform.claude.com/docs/en/build-with-claude/claude-in-amazon-bedrock)

| API | Status | Models |
| ----- | ----- | ----- |
| [Messages API](https://platform.claude.com/docs/en/build-with-claude/working-with-messages) | Beta | Claude Fable 5.1, Claude Mythos 5.1, Claude Fable 5, Claude Mythos 5, Claude Opus 5.5, Claude Opus 5, Claude Opus 4.8, Claude Sonnet 5.5, Claude Sonnet 5, Claude Haiku 5.5 |

#### [Claude Platform on AWS](https://platform.claude.com/docs/en/build-with-claude/claude-platform-on-aws)

| API | Status | Models |
| ----- | ----- | ----- |
| [Messages API](https://platform.claude.com/docs/en/build-with-claude/working-with-messages) | Beta | Claude Fable 5.2, Claude Fable 5.1, Claude Fable 5, Claude Opus 5.6, Claude Opus 5.5, Claude Opus 5, Claude Opus 4.8, Claude Sonnet 5.6, Claude Sonnet 5.5, Claude Sonnet 5, Claude Haiku 5.5 |

#### [Microsoft Foundry (hosted on Azure)](https://platform.claude.com/docs/en/build-with-claude/claude-in-microsoft-foundry)

| API | Status | Models |
| ----- | ----- | ----- |
| [Messages API](https://platform.claude.com/docs/en/build-with-claude/working-with-messages) | Beta | Claude Opus 5.5, Claude Opus 5, Claude Opus 4.8, Claude Sonnet 5.6, Claude Sonnet 5.5, Claude Sonnet 5, Claude Haiku 5.5 |