---
title: Browser use tool
url: https://platform.claude.com/docs/en/agents-and-tools/tool-use/browser-use-tool
description: Let Claude navigate, read, and interact with webpages in your own browser environment with the browser use tool.
featureMetadata:
  status: stable
  zdr:
    eligibility: eligible
    note: Restrictions apply to [Covered Models](https://platform.claude.com/docs/en/manage-claude/api-and-data-retention#model-specific-data-retention-requirements). Client-side tool. Anthropic does not run browser actions or retain page content beyond standard API handling.
  supportedModels:
    - claude-fable-5-2
    - claude-mythos-5-2
    - claude-fable-5-1
    - claude-mythos-5-1
    - claude-fable-5
    - claude-mythos-5
    - claude-opus-5-6
    - claude-opus-5-5
    - claude-opus-5
    - claude-sonnet-5-6
    - claude-sonnet-5-5
    - claude-sonnet-5
    - claude-haiku-5-5
    - claude-opus-4-8
  supportedPlatforms:
    Claude API: stable
    Amazon Bedrock: stable
    Amazon Bedrock (bedrock-runtime): stable
    Claude Platform on AWS: stable
    Claude Models on Google Cloud (Anthropic managed): stable
    Claude Models on Google Cloud (Google managed): stable
    Microsoft Foundry: stable
---

<Note>
  **Start with the SDK toolsets:** The Python and TypeScript SDKs have a browser toolset class, in beta. Start from [a partner’s integration](https://platform.claude.com/docs/en/agents-and-tools/tool-use/browser-use-sdk#partner-integrations), or see [Browser and computer use with the SDK toolsets](https://platform.claude.com/docs/en/agents-and-tools/tool-use/browser-use-sdk). Use this page as the tool reference, or when you handle the tool calls yourself.
</Note>

The browser use tool lets Claude navigate, read, and interact with webpages in a browser that your application runs. Claude works with the page both through its structure (the accessibility tree, elements, forms, and tabs) and through screenshots and viewport coordinates.

The tool is an Anthropic-defined [client toolset](https://platform.claude.com/docs/en/agents-and-tools/tool-use/tool-reference#client-toolsets): one `browser_toolset_20260801` entry in `tools` gives Claude 27 member tools by default, such as `navigate`, `read_page`, `left_click`, and `screenshot`, plus four more when you [enable optional members](https://platform.claude.com/docs/en/agents-and-tools/tool-use/browser-use-tool#enable-optional-member-tools). Your application runs every call against its own browser automation; nothing runs on Anthropic’s side. The tool isn’t currently available in [Claude Managed Agents](https://platform.claude.com/docs/en/managed-agents/tools).

Choose browser use when the task stays inside webpages and involves acting on them, or when pages build their content with JavaScript. When a task needs a whole desktop, use the [computer use tool](https://platform.claude.com/docs/en/agents-and-tools/tool-use/computer-use-tool), which works through screenshots and coordinates alone. To read pages whose URLs you can give Claude, or to find sources on the web, the [web fetch tool](https://platform.claude.com/docs/en/agents-and-tools/tool-use/web-fetch-tool) and [web search tool](https://platform.claude.com/docs/en/agents-and-tools/tool-use/web-search-tool) are lighter options. They’re [server tools](https://platform.claude.com/docs/en/agents-and-tools/tool-use/server-tools) that the API runs for you, with no browser to operate.

With browser use, Claude reads and acts on live webpages, so everything a page supplies is untrusted input and the actions Claude takes can have real effects. See [Security considerations](https://platform.claude.com/docs/en/agents-and-tools/tool-use/browser-use-tool#security-considerations) before you deploy.

## Quick start

To give Claude the browser use tool, add one entry of type `browser_toolset_20260801`, with no `name`, to the `tools` array of a [Messages API](https://platform.claude.com/docs/en/api/messages/create) request. See [API support](https://platform.claude.com/docs/en/agents-and-tools/tool-use/browser-use-tool#availability-feature-support) for the supported models and platforms.

<CodeGroup>
  ```bash cURL
  curl https://api.anthropic.com/v1/messages \
    -H "content-type: application/json" \
    -H "x-api-key: $ANTHROPIC_API_KEY" \
    -H "anthropic-version: 2026-10-21" \
    -d '{
      "model": "claude-opus-5-6",
      "max_tokens": 2048,
      "tools": [
        {
          "type": "browser_toolset_20260801"
        }
      ],
      "messages": [
        {
          "role": "user",
          "content": "Open example.com/docs and tell me how to get started."
        }
      ]
    }'
  ```

  ```bash CLI
  ant messages create <<'YAML'
  model: claude-opus-5-6
  max_tokens: 2048
  tools:
    - type: browser_toolset_20260801
  messages:
    - role: user
      content: Open example.com/docs and tell me how to get started.
  YAML
  ```

  ```python Python
  import anthropic

  client = anthropic.Anthropic()

  response = client.messages.create(
      model="claude-opus-5-6",
      max_tokens=2048,
      tools=[{"type": "browser_toolset_20260801"}],
      messages=[
          {
              "role": "user",
              "content": "Open example.com/docs and tell me how to get started.",
          }
      ],
  )
  print(response)
  ```

  ```typescript TypeScript
  import Anthropic from "@anthropic-ai/sdk";

  const client = new Anthropic();

  const response = await client.messages.create({
    model: "claude-opus-5-6",
    max_tokens: 2048,
    tools: [{ type: "browser_toolset_20260801" }],
    messages: [
      {
        role: "user",
        content: "Open example.com/docs and tell me how to get started."
      }
    ]
  });

  console.log(response);
  ```

  ```csharp C#
  using Anthropic;
  using Anthropic.Models.Messages;

  var client = new AnthropicClient();

  var parameters = new MessageCreateParams
  {
      Model = Model.ClaudeOpus5_6,
      MaxTokens = 2048,
      Tools = [new BrowserToolset20260801()],
      Messages =
      [
          new UserMessageParam { Content = "Open example.com/docs and tell me how to get started." },
      ],
  };

  var response = await client.Messages.Create(parameters);
  Console.WriteLine(response);
  ```

  ```go Go
  package main

  import (
  	"context"
  	"fmt"
  	"log"

  	"github.com/anthropics/anthropic-sdk-go/v2"
  )

  func main() {
  	client := anthropic.NewClient()

  	response, err := client.Messages.New(context.TODO(), anthropic.MessageNewParams{
  		Model:     anthropic.ModelClaudeOpus5_6,
  		MaxTokens: 2048,
  		Tools: []anthropic.ToolUnionParam{
  			{OfBrowserToolset20260801: &anthropic.BrowserToolset20260801Param{}},
  		},
  		Messages: []anthropic.MessageParam{
  			anthropic.NewUserMessage(anthropic.NewTextBlock("Open example.com/docs and tell me how to get started.")),
  		},
  	})
  	if err != nil {
  		log.Fatal(err)
  	}
  	fmt.Println(response.RawJSON())
  }
  ```

  ```java Java
  import com.anthropic.models.messages.BrowserToolset20260801;
  // ...

  void main() {
      AnthropicClient client = AnthropicOkHttpClient.fromEnv();

      MessageCreateParams params = MessageCreateParams.builder()
          .model(Model.CLAUDE_OPUS_5_6)
          .maxTokens(2048L)
          .addTool(BrowserToolset20260801.builder().build())
          .addUserMessage("Open example.com/docs and tell me how to get started.")
          .build();

      Message response = client.messages().create(params);
      IO.println(response);
  }
  ```

  ```php PHP
  use Anthropic\Client;
  use Anthropic\Messages\Model;

  $client = new Client();

  $response = $client->messages->create(
      maxTokens: 2048,
      messages: [
          ['role' => 'user', 'content' => 'Open example.com/docs and tell me how to get started.'],
      ],
      model: Model::CLAUDE_OPUS_5_6,
      tools: [
          ['type' => 'browser_toolset_20260801'],
      ],
  );

  echo $response;
  ```

  ```ruby Ruby
  require "anthropic"

  client = Anthropic::Client.new

  response = client.messages.create(
    model: Anthropic::Model::CLAUDE_OPUS_5_6,
    max_tokens: 2048,
    tools: [
      { type: "browser_toolset_20260801" }
    ],
    messages: [
      {
        role: "user",
        content: "Open example.com/docs and tell me how to get started."
      }
    ]
  )

  puts response
  ```

  ```rust Rust
  let client = Client::from_env()?;

  let question = MessageParam::user("Open example.com/docs and tell me how to get started.");
  let params = MessageCreateParams::builder()
      .model(Model::ClaudeOpus5_6)
      .max_tokens(2048)
      .messages([question])
      .add_tool(BrowserToolset20260801::new())
      .build();
  let response = client.messages().create(params).await?;
  println!("{response:#?}");
  ```
</CodeGroup>

Claude’s first response ends with `stop_reason: "tool_use"` and contains one or more `tool_use` blocks. Each block names a member tool in `name` and carries `"toolset_name": "browser"`:

```json Output
{
  "id": "msg_01HCDu4XSTLzTAcodEQ58vDo",
  "type": "message",
  "role": "assistant",
  "model": "claude-opus-5-6",
  "content": [
    {
      "type": "text",
      "text": "I'll open the documentation and read the page to find the getting-started instructions."
    },
    {
      "type": "tool_use",
      "id": "toolu_01NRLabsLyVHZPKxbKvkfSMn",
      "name": "navigate",
      "toolset_name": "browser",
      "input": { "url": "https://example.com/docs" }
    },
    {
      "type": "tool_use",
      "id": "toolu_01UvHU5cDyTZ2vXKf5wCkPqR",
      "name": "read_page",
      "toolset_name": "browser",
      "input": { "filter": "interactive" }
    }
  ],
  "stop_reason": "tool_use",
  "stop_sequence": null
}
```
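Because a turn can mix text with several tool calls, the first job is to pick out the browser calls in order. The following is a minimal sketch, assuming the response is already parsed into a plain dictionary shaped like the output above; the `browser_calls` helper and the shortened IDs are hypothetical.

```python
# Hypothetical helper; assumes the response is a plain dict, not an SDK object
def browser_calls(message: dict) -> list[tuple[str, str, dict]]:
    """Return (id, member name, input) for each browser call, in response order."""
    return [
        (block["id"], block["name"], block["input"])
        for block in message["content"]
        # Text blocks and calls to other tools are filtered out
        if block["type"] == "tool_use" and block.get("toolset_name") == "browser"
    ]


# Trimmed copy of the response, with hypothetical short IDs
message = {
    "content": [
        {"type": "text", "text": "I'll open the documentation."},
        {
            "type": "tool_use",
            "id": "toolu_a",
            "name": "navigate",
            "toolset_name": "browser",
            "input": {"url": "https://example.com/docs"},
        },
        {
            "type": "tool_use",
            "id": "toolu_b",
            "name": "read_page",
            "toolset_name": "browser",
            "input": {"filter": "interactive"},
        },
    ]
}

for call_id, name, tool_input in browser_calls(message):
    print(call_id, name, tool_input)
```

Filtering on `toolset_name` rather than `name` keeps browser calls separate from any other tools in the same request.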

Your executor (the part of your application that drives the browser and produces tool results) runs `navigate`, then `read_page`. Your application returns one `tool_result` for each block in its next request, echoing `toolset_name` on each. The `navigate` result reports the tab it loaded in a `browser_state` block; the `read_page` result is text in which every element carries a reference:

```json
{
  "role": "user",
  "content": [
    {
      "type": "tool_result",
      "tool_use_id": "toolu_01NRLabsLyVHZPKxbKvkfSMn",
      "toolset_name": "browser",
      "content": [
        { "type": "text", "text": "Navigated to https://example.com/docs" },
        {
          "type": "browser_state",
          "tabs": [
            {
              "tab_id": "tab-1",
              "title": "Documentation",
              "url": "https://example.com/docs",
              "active": true
            }
          ]
        }
      ]
    },
    {
      "type": "tool_result",
      "tool_use_id": "toolu_01UvHU5cDyTZ2vXKf5wCkPqR",
      "toolset_name": "browser",
      "content": [
        {
          "type": "text",
          "text": "link \"Documentation\" [ref_1]\nlink \"Getting started\" [ref_2]\ntextbox \"Search docs\" [ref_3]\nbutton \"Search\" [ref_4]\nlink \"Pricing\" [ref_5]"
        }
      ]
    }
  ]
}
```
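You can check the pairing rule (one result per call, with `toolset_name` echoed) before you send the request. This is a minimal sketch, assuming both messages are available as lists of plain dictionaries; `find_result_problems` and its message strings are hypothetical, and it doesn’t reproduce the API’s own validation.

```python
# Hypothetical pre-send check; it covers only pairing and the toolset_name echo
def find_result_problems(assistant_content: list[dict], user_content: list[dict]) -> list[str]:
    """Describe each tool_use block that isn't answered exactly once with a matching echo."""
    results: dict[str, list[dict]] = {}
    for block in user_content:
        if block["type"] == "tool_result":
            results.setdefault(block["tool_use_id"], []).append(block)

    problems = []
    for call in assistant_content:
        if call["type"] != "tool_use":
            continue
        matches = results.get(call["id"], [])
        if len(matches) != 1:
            problems.append(f"{call['id']}: expected 1 result, found {len(matches)}")
        elif matches[0].get("toolset_name") != call.get("toolset_name"):
            problems.append(f"{call['id']}: toolset_name not echoed")
    return problems


# Hypothetical short IDs; the second call is left unanswered on purpose
calls = [
    {"type": "tool_use", "id": "toolu_a", "name": "navigate", "toolset_name": "browser"},
    {"type": "tool_use", "id": "toolu_b", "name": "read_page", "toolset_name": "browser"},
]
results = [
    {"type": "tool_result", "tool_use_id": "toolu_a", "toolset_name": "browser", "content": "ok"},
]
print(find_result_problems(calls, results))
# ['toolu_b: expected 1 result, found 0']
```

The `user` message above answers both of Claude’s calls and echoes `toolset_name` on each, so it would pass this check.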

Claude now holds references it can act on, so its next turn can click `ref_2` to open the getting-started page, with no need to locate the link in a screenshot first.
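For that click to work, your executor has to remember which element each reference stands for. One possible approach is sketched here. The `RefRegistry` class, the element dictionaries, and the policy of dropping references on navigation are assumptions for illustration; a real executor would store handles from its browser automation instead.

```python
# Hypothetical executor-side registry; dicts stand in for real element handles
class RefRegistry:
    def __init__(self) -> None:
        self._elements: dict[str, dict] = {}
        self._count = 0

    def render(self, elements: list[dict]) -> str:
        """Assign a reference to each element and return read_page-style text."""
        lines = []
        for element in elements:
            self._count += 1
            ref = f"ref_{self._count}"
            self._elements[ref] = element
            lines.append(f'{element["role"]} "{element["name"]}" [{ref}]')
        return "\n".join(lines)

    def resolve(self, ref: str) -> dict:
        """Return the element behind a reference, or raise if it's unknown."""
        if ref not in self._elements:
            raise ValueError(f"Unknown or stale reference: {ref}")
        return self._elements[ref]

    def invalidate(self) -> None:
        """Forget all elements (assumed policy: call this after each navigation)."""
        self._elements.clear()


registry = RefRegistry()
page_text = registry.render(
    [{"role": "link", "name": "Documentation"}, {"role": "link", "name": "Getting started"}]
)
click_input = {"target": {"type": "ref", "ref": "ref_2"}}
print(registry.resolve(click_input["target"]["ref"])["name"])
# Getting started
```

The counter keeps increasing after `invalidate`, so a reference from an earlier page raises an error instead of silently pointing at a different element.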

## How browser use works

Browser use runs as an agent loop in your application: Claude returns member tool calls, your executor runs them against the browser, and you return the results until Claude answers in text.

<Steps>
  <Step title="Provide Claude with the browser use tool and a user prompt">
    * Add the `browser_toolset_20260801` entry, and optionally other tools, to your API request.
    * Include a user prompt that calls for working with webpages, for example, “Open example.com/docs and tell me how to get started.”
  </Step>

  <Step title="Claude responds with member tool calls">
    * Claude returns one or more `tool_use` blocks in a single assistant turn; several in one turn form a batch action, for example, `left_click`, then `type`, then `key`.
    * In each block, `name` is the member name, `toolset_name` is `"browser"`, and `input` holds only that member’s parameters, with no `action` field. The response’s `stop_reason` is `tool_use`.
  </Step>

  <Step title="Run the calls in order and return results">
    * Iterate over every `tool_use` block in `response.content` (don’t assume there’s exactly one) and run the calls sequentially, in the order they appear, because later calls usually depend on earlier ones.
    * Return one `tool_result` for each block in a new `user` message, matched by `tool_use_id`, and echo each block’s `toolset_name` on its result. Answer every call, or the API rejects the next request.
    * If a call fails, return `is_error: true` with a text description for that block, then apply the halt rule in [Batch actions](https://platform.claude.com/docs/en/agents-and-tools/tool-use/browser-use-tool#batch-actions) to every later block in the turn.
  </Step>

  <Step title="Claude continues until the task is complete">
    * Claude reads the results (page text, accessibility trees, screenshots, tab state) and, if it needs more, returns further member calls, which takes you back to step 3.
    * Otherwise, it returns a text response to the user.
  </Step>
</Steps>
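The four steps can be sketched as a single loop. This is a minimal sketch that runs offline: `send` stands in for a Messages API call, `run_calls` stands in for your executor, and the scripted responses and the `max_turns` cap are assumptions added for illustration.

```python
from typing import Callable


# Hypothetical loop; send and run_calls are supplied by your application
def run_agent_loop(
    send: Callable[[list[dict]], dict],
    run_calls: Callable[[dict], list[dict]],
    prompt: str,
    max_turns: int = 10,  # assumed safety cap, not an API parameter
) -> str:
    messages: list[dict] = [{"role": "user", "content": prompt}]  # step 1
    for _ in range(max_turns):
        response = send(messages)  # step 2
        messages.append({"role": "assistant", "content": response["content"]})
        if response["stop_reason"] != "tool_use":
            # Step 4: no more calls, so return the text blocks
            return "".join(b["text"] for b in response["content"] if b["type"] == "text")
        # Step 3: answer every call in a new user message
        messages.append({"role": "user", "content": run_calls(response)})
    raise RuntimeError(f"No final answer after {max_turns} turns")


# Scripted stand-ins for the API: one tool turn, then a text answer
tool_turn = {
    "stop_reason": "tool_use",
    "content": [
        {
            "type": "tool_use",
            "id": "toolu_a",
            "name": "navigate",
            "toolset_name": "browser",
            "input": {"url": "https://example.com/docs"},
        }
    ],
}
text_turn = {"stop_reason": "end_turn", "content": [{"type": "text", "text": "Done."}]}
script = iter([tool_turn, text_turn])


def stub_run_calls(response: dict) -> list[dict]:
    """Answer each tool_use block with a fixed result, echoing its toolset_name."""
    return [
        {
            "type": "tool_result",
            "tool_use_id": block["id"],
            "toolset_name": block["toolset_name"],
            "content": "ok",
        }
        for block in response["content"]
        if block["type"] == "tool_use"
    ]


answer = run_agent_loop(lambda messages: next(script), stub_run_calls, "Open example.com/docs")
print(answer)
# Done.
```

The sketch treats any stop reason other than `tool_use` as final; production code would likely handle cases such as `max_tokens` separately.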

Here’s a skeleton of that loop’s tool-call step in two parts. In the first part, stub member handlers stand in for your browser automation. The stubs cover five members (`navigate`, `read_page`, `left_click`, `type`, and `screenshot`). Each returns the result content (text, or an image block for `screenshot`), and the dispatcher raises an error for any member it doesn’t implement.

<CodeGroup exclude="shell">
  ```python Python
  from anthropic.types import ImageBlockParam

  # Placeholder image data; a real executor captures the viewport and base64-encodes the PNG
  PLACEHOLDER_PNG = "iVBORw0KGgoAAAANSUhEUgAAAAEAAAABCAYAAAAfFcSJAAAADUlEQVR42mNkYPhfDwAChwGA60e6kgAAAABJRU5ErkJggg=="


  def navigate(url):
      return f"navigated to {url}"


  def read_page():
      return 'link "Docs" [ref_1]\nbutton "Search" [ref_2]'


  def click(target):
      # A target is an element reference from read_page or find, or a viewport coordinate
      if target["type"] == "ref":
          return f"clicked {target['ref']}"
      return f"clicked at ({target['x']}, {target['y']})"


  def type_text(text):
      return f"typed: {text}"


  def capture_screenshot() -> list[ImageBlockParam]:
      # screenshot answers with an image block rather than text: return the result content list
      return [
          {
              "type": "image",
              "source": {
                  "type": "base64",
                  "media_type": "image/png",
                  "data": PLACEHOLDER_PNG,
              },
          }
      ]


  def handle_browser_action(name, tool_input):
      if name == "navigate":
          return navigate(tool_input["url"])
      elif name == "read_page":
          return read_page()
      elif name == "left_click":
          return click(tool_input["target"])
      elif name == "type":
          return type_text(tool_input["text"])
      elif name == "screenshot":
          return capture_screenshot()
      # Handle other actions as needed
      raise ValueError(f"Unknown or unimplemented member: {name}")
  ```

  ```typescript TypeScript
  import Anthropic from "@anthropic-ai/sdk";

  // Placeholder image data; a real executor captures the viewport and base64-encodes the PNG
  const PLACEHOLDER_PNG =
    "iVBORw0KGgoAAAANSUhEUgAAAAEAAAABCAYAAAAfFcSJAAAADUlEQVR42mNkYPhfDwAChwGA60e6kgAAAABJRU5ErkJggg==";

  function navigate(url: string): string {
    return `navigated to ${url}`;
  }

  function readPage(): string {
    return 'link "Docs" [ref_1]\nbutton "Search" [ref_2]';
  }

  function clickElement(ref: string): string {
    return `clicked ${ref}`;
  }

  function clickAt(x: number, y: number): string {
    return `clicked at (${x}, ${y})`;
  }

  function typeText(text: string): string {
    return `typed: ${text}`;
  }

  function captureScreenshot(): Anthropic.ImageBlockParam[] {
    // screenshot answers with an image block rather than text
    return [
      {
        type: "image",
        source: {
          type: "base64",
          media_type: "image/png",
          data: PLACEHOLDER_PNG
        }
      }
    ];
  }

  function handleBrowserAction(
    action: string,
    input: unknown
  ): string | Anthropic.ImageBlockParam[] {
    const params: object = typeof input === "object" && input !== null ? input : {};
    if (action === "navigate" && "url" in params) {
      return navigate(String(params.url));
    } else if (action === "read_page") {
      return readPage();
    } else if (action === "left_click" && "target" in params) {
      // target is an element reference from read_page or a viewport coordinate
      const target: object =
        typeof params.target === "object" && params.target !== null ? params.target : {};
      if ("type" in target && target.type === "ref" && "ref" in target) {
        return clickElement(String(target.ref));
      } else if ("x" in target && "y" in target) {
        return clickAt(Number(target.x), Number(target.y));
      }
    } else if (action === "type" && "text" in params) {
      return typeText(String(params.text));
    } else if (action === "screenshot") {
      return captureScreenshot();
    }
    // Handle other actions as needed
    throw new Error(`Unknown or unimplemented member: ${action}`);
  }
  ```

  ```csharp C#
  using System.Text.Json;
  using Anthropic.Models.Messages;

  // Placeholder image data; a real executor captures the viewport and base64-encodes the PNG
  const string PlaceholderPng = "iVBORw0KGgoAAAANSUhEUgAAAAEAAAABCAYAAAAfFcSJAAAADUlEQVR42mNkYPhfDwAChwGA60e6kgAAAABJRU5ErkJggg==";

  string Navigate(string url) => $"navigated to {url}";

  string ReadPage() =>
      """
      link "Docs" [ref_1]
      button "Search" [ref_2]
      """;

  string ClickRef(string elementRef) => $"clicked {elementRef}";

  string ClickAt(int x, int y) => $"clicked at ({x}, {y})";

  // target is {"type": "ref", "ref": "ref_1"} or {"type": "coordinate", "x": 640, "y": 380}
  string Click(JsonElement target) =>
      target.GetProperty("type").GetString() == "ref"
          ? ClickRef(target.GetProperty("ref").GetString()!)
          : ClickAt(target.GetProperty("x").GetInt32(), target.GetProperty("y").GetInt32());

  string TypeText(string text) => $"typed: {text}";

  // screenshot answers with an image block rather than text: return the result content list
  List<Block> CaptureScreenshot() =>
      [
          new ImageBlockParam(
              new Base64ImageSource { Data = PlaceholderPng, MediaType = MediaType.ImagePng }
          ),
      ];

  ToolResultBlockParamContent HandleBrowserAction(
      string action,
      IReadOnlyDictionary<string, JsonElement> input
  ) =>
      action switch
      {
          "navigate" => Navigate(input["url"].GetString()!),
          "read_page" => ReadPage(),
          "left_click" => Click(input["target"]),
          "type" => TypeText(input["text"].GetString()!),
          "screenshot" => CaptureScreenshot(),
          // Handle other actions as needed
          _ => throw new NotSupportedException($"Unknown or unimplemented member: {action}"),
      };
  ```

  ```go Go
  import (
  	"fmt"

  	"github.com/anthropics/anthropic-sdk-go/v2"
  )

  // placeholderPNG stands in for a real capture: an executor returns the
  // viewport as base64-encoded PNG data.
  const placeholderPNG = "iVBORw0KGgoAAAANSUhEUgAAAAEAAAABCAYAAAAfFcSJAAAADUlEQVR42mNkYPhfDwAChwGA60e6kgAAAABJRU5ErkJggg=="

  // textContent wraps text as tool_result content.
  func textContent(text string) []anthropic.ToolResultBlockParamContentUnion {
  	return []anthropic.ToolResultBlockParamContentUnion{
  		{OfText: &anthropic.TextBlockParam{Text: text}},
  	}
  }

  func navigate(url string) string {
  	return fmt.Sprintf("navigated to %s", url)
  }

  func readPage() string {
  	return "link \"Docs\" [ref_1]\nbutton \"Search\" [ref_2]"
  }

  func clickRef(ref string) string {
  	return fmt.Sprintf("clicked %s", ref)
  }

  func clickAt(x, y int) string {
  	return fmt.Sprintf("clicked at (%d, %d)", x, y)
  }

  func typeText(text string) string {
  	return fmt.Sprintf("typed: %s", text)
  }

  // captureScreenshot returns an image block rather than text.
  func captureScreenshot() []anthropic.ToolResultBlockParamContentUnion {
  	return []anthropic.ToolResultBlockParamContentUnion{{
  		OfImage: &anthropic.ImageBlockParam{
  			Source: anthropic.ImageBlockParamSourceUnion{
  				OfBase64: &anthropic.Base64ImageSourceParam{
  					MediaType: anthropic.Base64ImageSourceMediaTypeImagePNG,
  					Data:      placeholderPNG,
  				},
  			},
  		},
  	}}
  }

  func handleBrowserAction(action string, params map[string]any) ([]anthropic.ToolResultBlockParamContentUnion, error) {
  	switch action {
  	case "navigate":
  		if url, ok := params["url"].(string); ok {
  			return textContent(navigate(url)), nil
  		}
  	case "read_page":
  		return textContent(readPage()), nil
  	case "left_click":
  		// target is either an element reference from read_page or a viewport coordinate
  		target, _ := params["target"].(map[string]any)
  		if ref, ok := target["ref"].(string); ok && target["type"] == "ref" {
  			return textContent(clickRef(ref)), nil
  		}
  		x, xok := target["x"].(float64)
  		y, yok := target["y"].(float64)
  		if xok && yok {
  			return textContent(clickAt(int(x), int(y))), nil
  		}
  	case "type":
  		if text, ok := params["text"].(string); ok {
  			return textContent(typeText(text)), nil
  		}
  	case "screenshot":
  		return captureScreenshot(), nil
  	// Handle other actions as needed
  	default:
  		return nil, fmt.Errorf("unknown or unimplemented member: %s", action)
  	}
  	// Reached when a member's input is missing a field or a field has the wrong type
  	return nil, fmt.Errorf("invalid input for %s", action)
  }
  ```

  ```java Java
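  import com.anthropic.core.JsonValue;
  import com.anthropic.models.messages.Base64ImageSource;
  import com.anthropic.models.messages.ImageBlockParam;
  import com.anthropic.models.messages.ToolResultBlockParam;
  import java.util.List;
  import java.util.Map;

  /** Placeholder pixels; a real executor captures the viewport and base64-encodes the PNG. */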
  static final String PLACEHOLDER_PNG = "iVBORw0KGgoAAAANSUhEUgAAAAEAAAABCAYAAAAfFcSJAAAADUlEQVR42mNkYPhfDwAChwGA60e6kgAAAABJRU5ErkJggg==";

  ToolResultBlockParam.Content captureScreenshot() {
      ImageBlockParam image = ImageBlockParam.builder()
          .source(Base64ImageSource.builder()
              .mediaType(Base64ImageSource.MediaType.IMAGE_PNG)
              .data(PLACEHOLDER_PNG)
              .build())
          .build();
      return ToolResultBlockParam.Content.ofBlocks(
          List.of(ToolResultBlockParam.Content.Block.ofImage(image)));
  }

  String navigate(String url) {
      return "navigated to " + url;
  }

  String readPage() {
      return """
          link "Docs" [ref_1]
          button "Search" [ref_2]""";
  }

  String clickRef(String ref) {
      return "clicked " + ref;
  }

  String clickAt(long x, long y) {
      return "clicked at (" + x + ", " + y + ")";
  }

  String typeText(String text) {
      return "typed: " + text;
  }

  /** Runs one browser toolset member; {@code action} is the tool_use block's name. */
  ToolResultBlockParam.Content handleBrowserAction(String action, Map<String, JsonValue> input) {
      if (action.equals("screenshot")) {
          return captureScreenshot(); // the one member here that answers with an image block
      }
      String output = switch (action) {
          case "navigate" -> navigate(input.get("url").asStringOrThrow());
          case "read_page" -> readPage();
          case "left_click" -> {
              // target is {"type": "ref", "ref": "ref_1"} or {"type": "coordinate", "x": 640, "y": 380}
              Map<String, JsonValue> target =
                  (Map<String, JsonValue>) input.get("target").asObject().get();
              if (target.get("type").asStringOrThrow().equals("ref")) {
                  yield clickRef(target.get("ref").asStringOrThrow());
              }
              long x = ((Number) target.get("x").asNumber().get()).longValue();
              long y = ((Number) target.get("y").asNumber().get()).longValue();
              yield clickAt(x, y);
          }
          case "type" -> typeText(input.get("text").asStringOrThrow());
          // Handle other actions as needed
          default -> throw new UnsupportedOperationException("Unknown or unimplemented member: " + action);
      };
      return ToolResultBlockParam.Content.ofString(output);
  }
  ```

  ```php PHP
  // Stand-in for real PNG bytes; a real executor captures the viewport
  const PLACEHOLDER_PNG = 'iVBORw0KGgoAAAANSUhEUgAAAAEAAAABCAYAAAAfFcSJAAAADUlEQVR42mNkYPhfDwAChwGA60e6kgAAAABJRU5ErkJggg==';

  function navigateTo(string $url): string
  {
      return "navigated to {$url}";
  }

  function readPage(): string
  {
      return <<<'TEXT'
          link "Docs" [ref_1]
          button "Search" [ref_2]
          TEXT;
  }

  function clickTarget(array $target): string
  {
      // A target is an element reference from read_page or find, or a viewport pixel coordinate
      if ($target['type'] === 'ref') {
          return "clicked {$target['ref']}";
      }

      return "clicked at ({$target['x']}, {$target['y']})";
  }

  function typeText(string $text): string
  {
      return "typed: {$text}";
  }

  function captureScreenshot(): array
  {
      // screenshot answers with an image block rather than text, so return the result content list
      $image = [
          'type' => 'image',
          'source' => ['type' => 'base64', 'media_type' => 'image/png', 'data' => PLACEHOLDER_PNG],
      ];

      return [$image];
  }

  function handleBrowserAction(string $name, array $input): string|array
  {
      return match ($name) {
          'navigate' => navigateTo($input['url']),
          'read_page' => readPage(),
          'left_click' => clickTarget($input['target']),
          'type' => typeText($input['text']),
          'screenshot' => captureScreenshot(),
          // Handle other actions as needed
          default => throw new \RuntimeException("Unknown or unimplemented member: {$name}"),
      };
  }
  ```

  ```ruby Ruby
  # Stand-in image data; a real executor captures the viewport as a PNG.
  PLACEHOLDER_PNG = "iVBORw0KGgoAAAANSUhEUgAAAAEAAAABCAYAAAAfFcSJAAAADUlEQVR42mNkYPhfDwAChwGA60e6kgAAAABJRU5ErkJggg=="

  def navigate(url)
    "navigated to #{url}"
  end

  def read_page
    <<~TREE
      link "Docs" [ref_1]
      button "Search" [ref_2]
    TREE
  end

  def click(target)
    return "clicked #{target[:ref]}" if target[:type] == "ref"

    "clicked at (#{target[:x]}, #{target[:y]})"
  end

  def type_text(text)
    "typed: #{text}"
  end

  def capture_screenshot
    [
      {
        type: "image",
        source: { type: "base64", media_type: "image/png", data: PLACEHOLDER_PNG }
      }
    ]
  end

  def handle_browser_action(name, input)
    case name
    when "navigate"
      navigate(input[:url])
    when "read_page"
      read_page
    when "left_click"
      # target is an element reference (from read_page or find) or a coordinate
      click(input[:target])
    when "type"
      type_text(input[:text])
    when "screenshot"
      capture_screenshot
    # Handle other actions as needed
    else
      raise ArgumentError, "Unknown or unimplemented member: #{name}"
    end
  end
  ```

  ```rust Rust
  // Placeholder image data; a real executor captures the viewport and base64-encodes the PNG
  const PLACEHOLDER_PNG: &str = "iVBORw0KGgoAAAANSUhEUgAAAAEAAAABCAYAAAAfFcSJAAAADUlEQVR42mNkYPhfDwAChwGA60e6kgAAAABJRU5ErkJggg==";

  fn navigate(input: BrowserNavigateInput) -> String {
      format!("navigated to {}", input.url)
  }

  fn read_page() -> &'static str {
      "link \"Docs\" [ref_1]\nbutton \"Search\" [ref_2]"
  }

  fn click(input: BrowserLeftClickInput) -> anyhow::Result<String> {
      // A target is an element reference from read_page or find, or a viewport coordinate
      match input.target {
          BrowserClickTarget::Ref(target) => Ok(format!("clicked {}", target.element_ref)),
          BrowserClickTarget::Coordinate(target) => {
              Ok(format!("clicked at ({}, {})", target.x, target.y))
          }
          other => anyhow::bail!("Unknown target type: {}", other.kind()),
      }
  }

  fn type_text(input: BrowserTypeInput) -> String {
      format!("typed: {}", input.text)
  }

  fn capture_screenshot() -> Vec<ImageBlockParam> {
      // screenshot answers with an image block rather than text: return the result content list
      let image = ImageBlockParam::from_base64(PLACEHOLDER_PNG, Base64ImageSourceMediaType::Png);
      vec![image]
  }

  fn handle_browser_action(call: &ToolUseBlock) -> anyhow::Result<ToolResultBlockParamContent> {
      match call.name.as_str() {
          "navigate" => Ok(navigate(call.parse_input()?).into()),
          "read_page" => Ok(read_page().into()),
          "left_click" => Ok(click(call.parse_input()?)?.into()),
          "type" => Ok(type_text(call.parse_input()?).into()),
          "screenshot" => Ok(capture_screenshot().into()),
          // Handle other actions as needed
          name => anyhow::bail!("Unknown or unimplemented member: {name}"),
      }
  }
  ```
</CodeGroup>
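The `navigate` stub returns text only, while the Quick start result also reports tabs in a `browser_state` block. A minimal sketch of that fuller result follows. The field names come from the Quick start example; the `navigate_content` helper and the second tab are sample code and data. As in this page’s multi-tab examples, only the current tab carries `"active": true`, and background tabs leave the field out.

```python
# Hypothetical helper; assumes the executor tracks tab_id, title, and url for each tab
def navigate_content(url: str, tabs: list[dict], active_tab_id: str) -> list[dict]:
    """Build navigate result content: a text block, then a browser_state block."""
    return [
        {"type": "text", "text": f"Navigated to {url}"},
        {
            "type": "browser_state",
            # Every open tab is listed, and only the current one is marked active
            "tabs": [
                {**tab, "active": True} if tab["tab_id"] == active_tab_id else tab
                for tab in tabs
            ],
        },
    ]


open_tabs = [
    {"tab_id": "tab-1", "title": "Documentation", "url": "https://example.com/docs"},
    {"tab_id": "tab-2", "title": "Pricing", "url": "https://example.com/pricing"},
]
content = navigate_content("https://example.com/docs", open_tabs, "tab-1")
print(["active" in tab for tab in content[1]["tabs"]])
# [True, False]
```

Like the `screenshot` stub’s return value, this is a list of content blocks, so it goes into the result’s `content` field as is.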

The second part runs a batch in order: it dispatches each block to those handlers and echoes `toolset_name` on every result. When a handler fails, it turns the error into an error result and applies the halt rule from [Batch actions](https://platform.claude.com/docs/en/agents-and-tools/tool-use/browser-use-tool#batch-actions) to the remaining blocks. The sampling loop that calls it is the one shown in [Understand the agent loop](https://platform.claude.com/docs/en/agents-and-tools/tool-use/computer-use-tool#understanding-the-agentic-loop), with the browser toolset in `tools`.

<CodeGroup exclude="shell">
  ```python Python
  from anthropic.types import Message, ToolResultBlockParam

  NOT_EXECUTED = "Not executed: an earlier action in this turn failed."


  def process_tool_calls(response: Message) -> list[ToolResultBlockParam]:
      """
      Run the browser actions in Claude's response in order and answer each
      one. After the first failure the rest are skipped, because Claude planned
      them assuming the earlier actions succeeded.
      """
      tool_results: list[ToolResultBlockParam] = []
      failed = False
      for block in response.content:
          # Only the browser toolset is declared; route other tools here if you add them
          if block.type != "tool_use" or block.toolset_name != "browser":
              continue
          result: ToolResultBlockParam = {
              "type": "tool_result",
              "tool_use_id": block.id,
              "toolset_name": "browser",
          }
          if failed:
              result["content"] = NOT_EXECUTED
              result["is_error"] = True
          else:
              try:
                  # A string or a list of content blocks; a real executor also adds a
                  # browser_state block to navigation and tab-management results
                  result["content"] = handle_browser_action(block.name, block.input)
              except Exception as err:
                  result["content"] = f"Error: {err}"
                  result["is_error"] = True
                  failed = True
          tool_results.append(result)
      return tool_results
  ```

  ```typescript TypeScript
  import Anthropic from "@anthropic-ai/sdk";

  const HALT_TEXT = "Not executed: an earlier action in this turn failed.";

  function browserResult(
    toolUseId: string,
    content: string | Anthropic.ImageBlockParam[],
    isError?: boolean
  ): Anthropic.ToolResultBlockParam {
    return {
      type: "tool_result",
      tool_use_id: toolUseId,
      toolset_name: "browser",
      content,
      is_error: isError
    };
  }

  function processToolCalls(response: Anthropic.Message): Anthropic.ToolResultBlockParam[] {
    const toolResults: Anthropic.ToolResultBlockParam[] = [];
    let failed = false;
    for (const block of response.content) {
      if (block.type !== "tool_use") {
        continue;
      }
      if (block.toolset_name !== "browser") {
        // This example declares only the browser toolset; route other tools
        // here if you add them.
        continue;
      }
      if (failed) {
        // A batch stops at its first failure; answer later actions without running them
        toolResults.push(browserResult(block.id, HALT_TEXT, true));
        continue;
      }
      try {
        // A string or an image block list; a real executor also adds a
        // browser_state block to navigation and tab-management results
        const result = handleBrowserAction(block.name, block.input);
        toolResults.push(browserResult(block.id, result));
      } catch (error) {
        failed = true;
        const message = error instanceof Error ? error.message : String(error);
        toolResults.push(browserResult(block.id, `Error: ${message}`, true));
      }
    }
    return toolResults;
  }
  ```

  ```csharp C#
  const string HaltText = "Not executed: an earlier action in this turn failed.";

  List<ContentBlockParam> ProcessToolCalls(Message response)
  {
      List<ContentBlockParam> toolResults = [];
      var failed = false;
      foreach (var block in response.Content)
      {
          if (!block.TryPickToolUse(out var toolUse))
          {
              continue;
          }

          if (toolUse.ToolsetName != "browser")
          {
              // This example declares only the browser toolset; route other tools
              // here if you add them.
              continue;
          }

          if (failed)
          {
              // A batch stops at its first failure; answer later actions without running them
              toolResults.Add(
                  new ToolResultBlockParam(toolUse.ID)
                  {
                      Content = HaltText,
                      IsError = true,
                      ToolsetName = "browser",
                  }
              );
              continue;
          }

          try
          {
              // A string or a list of content blocks; a real executor also adds a
              // browser_state block to navigation and tab-management results
              var result = HandleBrowserAction(toolUse.Name, toolUse.Input);
              toolResults.Add(
                  new ToolResultBlockParam(toolUse.ID) { Content = result, ToolsetName = "browser" }
              );
          }
          catch (Exception e)
          {
              failed = true;
              toolResults.Add(
                  new ToolResultBlockParam(toolUse.ID)
                  {
                      Content = $"Error: {e.Message}",
                      IsError = true,
                      ToolsetName = "browser",
                  }
              );
          }
      }
      return toolResults;
  }
  ```

  ```go Go
  const notExecuted = "Not executed: an earlier action in this turn failed."

  // browserToolResult builds the result for one browser action. Unlike an
  // ordinary tool result, it must echo the toolset name. A real executor also
  // adds a browser_state block to navigation and tab-management results.
  func browserToolResult(toolUseID string, content []anthropic.ToolResultBlockParamContentUnion, isError bool) anthropic.ContentBlockParamUnion {
  	result := anthropic.ToolResultBlockParam{
  		ToolUseID:   toolUseID,
  		ToolsetName: anthropic.String("browser"),
  		Content:     content,
  	}
  	if isError {
  		result.IsError = anthropic.Bool(true)
  	}
  	return anthropic.ContentBlockParamUnion{OfToolResult: &result}
  }

  // processToolCalls runs the browser actions in Claude's response in order and
  // builds one tool_result for each tool_use block. After the first failure it skips
  // the rest: Claude planned them assuming the earlier actions succeeded.
  func processToolCalls(response *anthropic.Message) []anthropic.ContentBlockParamUnion {
  	var toolResults []anthropic.ContentBlockParamUnion
  	failed := false
  	for _, block := range response.Content {
  		switch variant := block.AsAny().(type) {
  		case anthropic.ToolUseBlock:
  			// This example declares only the browser toolset; route other tools here if you add them.
  			if variant.ToolsetName != "browser" {
  				continue
  			}
  			if failed {
  				toolResults = append(toolResults, browserToolResult(variant.ID, textContent(notExecuted), true))
  				continue
  			}
  			var input map[string]any
  			var content []anthropic.ToolResultBlockParamContentUnion
  			err := json.Unmarshal(variant.Input, &input)
  			if err == nil {
  				content, err = handleBrowserAction(variant.Name, input)
  			}
  			if err != nil {
  				failed = true
  				content = textContent("Error: " + err.Error())
  			}
  			toolResults = append(toolResults, browserToolResult(variant.ID, content, err != nil))
  		}
  	}
  	return toolResults
  }
  ```

  ```java Java
  /** The exact text the toolset contract prescribes for member calls skipped after a failure. */
  static final String HALT_TEXT = "Not executed: an earlier action in this turn failed.";

  /** Every result answering a browser toolset member echoes toolset_name. */
  ToolResultBlockParam.Builder browserResult(ToolUseBlock toolUse) {
      return ToolResultBlockParam.builder()
          .toolUseId(toolUse.id())
          .toolsetName("browser");
  }

  /**
   * Run the browser actions in Claude's response in order and build one
   * tool_result for each tool_use block. After the first failure, skip the rest:
   * Claude planned them assuming the earlier actions succeeded.
   */
  List<ContentBlockParam> processToolCalls(Message response) {
      List<ContentBlockParam> toolResults = new ArrayList<>();
      boolean failed = false;
      for (ContentBlock block : response.content()) {
          // This example declares only the browser toolset; route other tools here if you add them.
          if (!block.isToolUse() || !block.asToolUse().toolsetName().equals(Optional.of("browser"))) {
              continue;
          }
          ToolUseBlock toolUse = block.asToolUse();
          ToolResultBlockParam result;
          if (failed) {
              result = browserResult(toolUse)
                  .content(HALT_TEXT)
                  .isError(true)
                  .build();
          } else {
              try {
                  Map<String, JsonValue> input =
                      (Map<String, JsonValue>) toolUse._input().asObject().get();
                  ToolResultBlockParam.Content output = handleBrowserAction(toolUse.name(), input);
                  // A real executor also adds a browser_state block to navigation and
                  // tab-management results; see "Track tabs with browser_state" on this page.
                  result = browserResult(toolUse)
                      .content(output)
                      .build();
              } catch (RuntimeException e) {
                  failed = true;
                  result = browserResult(toolUse)
                      .content("Error: " + e.getMessage())
                      .isError(true)
                      .build();
              }
          }
          toolResults.add(ContentBlockParam.ofToolResult(result));
      }
      return toolResults;
  }
  ```

  ```php PHP
  const HALT_TEXT = 'Not executed: an earlier action in this turn failed.';

  function processToolCalls(Message $response): array
  {
      $toolResults = [];
      $failed = false;
      foreach ($response->content as $block) {
          // This example declares only the browser toolset; route other tools here if you add them.
          if (!($block instanceof \Anthropic\Messages\ToolUseBlock) || $block->toolsetName !== 'browser') {
              continue;
          }
          $result = ['type' => 'tool_result', 'tool_use_id' => $block->id, 'toolset_name' => 'browser'];
          if ($failed) {
              // A batch stops at its first failure; the remaining actions are answered without running
              $toolResults[] = [...$result, 'content' => HALT_TEXT, 'is_error' => true];
              continue;
          }
          try {
              // A real executor also returns a browser_state block on navigation and tab-management results
              $toolResults[] = [...$result, 'content' => handleBrowserAction($block->name, $block->input)];
          } catch (\Throwable $e) {
              $failed = true;
              $toolResults[] = [...$result, 'content' => 'Error: ' . $e->getMessage(), 'is_error' => true];
          }
      }

      return $toolResults;
  }
  ```

  ```ruby Ruby
  NOT_EXECUTED = "Not executed: an earlier action in this turn failed."

  # Run the browser actions in Claude's response in order and build one
  # tool_result for each tool_use block. After the first failure, skip the rest:
  # Claude planned them assuming the earlier actions succeeded.
  def process_tool_calls(response)
    tool_results = []
    failed = false
    response.content.each do |block|
      # This example declares only the browser toolset; route other tools here
      # if you add them.
      next unless block.type == :tool_use && block.toolset_name == "browser"

      result = { type: "tool_result", tool_use_id: block.id, toolset_name: "browser" }
      if failed
        result.update(content: NOT_EXECUTED, is_error: true)
      else
        begin
          # A String, or content blocks for a screenshot. A real executor also adds
          # a browser_state block to navigation and tab-management results.
          result[:content] = handle_browser_action(block.name, block.input)
        rescue => e
          result.update(content: "Error: #{e.message}", is_error: true)
          failed = true
        end
      end
      tool_results << result
    end
    tool_results
  end
  ```

  ```rust Rust
  const NOT_EXECUTED: &str = "Not executed: an earlier action in this turn failed.";

  /// Runs the browser actions in Claude's response in order and answers each
  /// one. After the first failure the rest are skipped, because Claude planned
  /// them assuming the earlier actions succeeded.
  fn process_tool_calls(response: &Message) -> Vec<ToolResultBlockParam> {
      let mut tool_results = Vec::new();
      let mut failed = false;
      for call in response.tool_uses() {
          // Only the browser toolset is declared; route other tools here if you add them
          if call.toolset_name.as_deref() != Some("browser") {
              continue;
          }
          // result() and error_result() echo the call's toolset_name
          let result = if failed {
              call.error_result(NOT_EXECUTED)
          } else {
              match handle_browser_action(call) {
                  // A string or a list of content blocks; a real executor also adds a
                  // browser_state block to navigation and tab-management results
                  Ok(content) => call.result(content),
                  Err(error) => {
                      failed = true;
                      call.error_result(format!("Error: {error}"))
                  }
              }
          };
          tool_results.push(result);
      }
      tool_results
  }
  ```
</CodeGroup>

Dispatch each block on the pair (`toolset_name`, `name`) rather than on `name` alone, because a custom tool in the same request may share a member’s name; [Client toolsets](https://platform.claude.com/docs/en/agents-and-tools/tool-use/tool-reference#client-toolsets) describes the parts of this contract that the browser and computer use toolsets share. If Claude names a member your executor doesn’t implement, or one you disabled, answer that block with an [error result](https://platform.claude.com/docs/en/agents-and-tools/tool-use/browser-use-tool#return-errors-from-your-executor) rather than dropping it.
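
A minimal sketch of pair-based dispatch follows. It assumes each block is a plain dictionary and that a custom tool’s call carries no `toolset_name`; the handler table, the custom `navigate` tool, and the error wording are hypothetical.

```python
# Hypothetical handlers keyed by (toolset_name, name).
# Assumption: a custom tool's call has no toolset_name, so its key uses None.
HANDLERS = {
    ("browser", "navigate"): lambda args: f"Navigated to {args['url']}.",
    (None, "navigate"): lambda args: f"Planned a route to {args['place']}.",
}


def dispatch(block: dict) -> dict:
    """Answer one tool_use block; an unknown member gets an error result."""
    toolset = block.get("toolset_name")
    result = {"type": "tool_result", "tool_use_id": block["id"]}
    if toolset is not None:
        result["toolset_name"] = toolset  # Echo the toolset name on member results
    handler = HANDLERS.get((toolset, block["name"]))
    if handler is None:
        result["content"] = f"Error: {block['name']} is not available."
        result["is_error"] = True
    else:
        result["content"] = handler(block["input"])
    return result
```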

When you stream the response, each member’s `input` arrives as one complete `input_json_delta` rather than as fragments. Wait for the turn to finish before running the batch, so you have every call it contains.
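
One way to wait for the turn is to collect calls until the stream’s `message_stop` event. This sketch assumes you’ve already parsed the stream events into dictionaries; `collect_tool_calls` is a hypothetical helper, not an SDK method.

```python
import json


def collect_tool_calls(events) -> list:
    """Return the turn's tool_use blocks, in order, once the stream ends."""
    blocks, buffers = {}, {}
    for event in events:  # Assumption: events are parsed stream-event dictionaries
        kind, index = event["type"], event.get("index")
        if kind == "content_block_start" and event["content_block"]["type"] == "tool_use":
            blocks[index] = dict(event["content_block"])
            buffers[index] = ""
        elif kind == "content_block_delta" and index in buffers:
            if event["delta"]["type"] == "input_json_delta":
                buffers[index] += event["delta"]["partial_json"]
        elif kind == "message_stop":
            for i, block in blocks.items():
                # An empty buffer (a call with no input) parses as an empty object
                block["input"] = json.loads(buffers[i] or "{}")
            return [blocks[i] for i in sorted(blocks)]
    raise RuntimeError("Stream ended before message_stop; don't run a partial batch.")
```

Appending each delta to a buffer handles both a member’s single complete delta and the fragmented input of other tools in the same turn.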

### Batch actions

A turn with several member calls is a batch action: run the calls in the order they appear, stop at the first failure, and answer every later call with `is_error: true` and the exact text `Not executed: an earlier action in this turn failed.` A batch uses the same response shape as [parallel tool use](https://platform.claude.com/docs/en/agents-and-tools/tool-use/parallel-tool-use); the difference is that you run the blocks in order rather than concurrently. Here Claude clicks the search box it found earlier, types a query, and presses Enter in one turn:

```json
{
  "role": "assistant",
  "content": [
    {
      "type": "tool_use",
      "id": "toolu_01D7FLrfh4GYq7yT1ULFeyMV",
      "name": "left_click",
      "toolset_name": "browser",
      "input": { "target": { "type": "ref", "ref": "ref_3" } }
    },
    {
      "type": "tool_use",
      "id": "toolu_01Ez4kLb1nQ2vXo8sJ9pWm3c",
      "name": "type",
      "toolset_name": "browser",
      "input": { "text": "install" }
    },
    {
      "type": "tool_use",
      "id": "toolu_01FkP8rTz6uYh2mNq4LsXw7v",
      "name": "key",
      "toolset_name": "browser",
      "input": { "text": "Enter" }
    }
  ]
}
```

Your application returns three `tool_result` blocks in one `user` message, each carrying `toolset_name` and a short text acknowledgment such as `Clicked element ref_3.` Pressing Enter loads a results page, so the `key` result also carries a `browser_state` block with the tab’s updated URL ([Tab context on other results](https://platform.claude.com/docs/en/agents-and-tools/tool-use/browser-use-tool#tab-context-on-other-results)). If the click had failed instead, its result would carry your error text and the other two results would carry the halt text, as shown under [Return errors from your executor](https://platform.claude.com/docs/en/agents-and-tools/tool-use/browser-use-tool#return-errors-from-your-executor).

You don’t need to return a screenshot after every call. Claude typically ends a batch with an observation call (`screenshot`, `read_page`, or `get_page_text`). To save a round trip, your application can also attach its own observation, such as a fresh screenshot or accessibility tree, as an extra content block on the last result in the batch. Because a tab-management result must be exactly one `browser_state` block, attach the observation to the last result that isn’t a tab-management call.
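
The placement rule can be sketched as a backward search over the batch. The helper name is hypothetical, and skipping error results is this sketch’s own assumption, made so the halt text stays exact.

```python
TAB_MEMBERS = {"new_tab", "list_tabs", "switch_tab", "close_tab"}


def attach_observation(calls: list, results: list, observation: dict) -> bool:
    """Append observation to the last eligible result; return whether one was found."""
    for call, result in zip(reversed(calls), reversed(results)):
        # Tab-management results hold exactly one browser_state block.
        # Assumption: error results are also left unchanged.
        if call["name"] in TAB_MEMBERS or result.get("is_error"):
            continue
        content = result["content"]
        if isinstance(content, str):
            content = [{"type": "text", "text": content}]  # Convert to block form
        result["content"] = [*content, observation]
        return True
    return False
```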

If your executor can run only one call for each round trip, set `disable_parallel_tool_use` to `true` in `tool_choice`. Claude then returns at most one member call for each turn, at the cost of more round trips ([Disable parallel tool use](https://platform.claude.com/docs/en/agents-and-tools/tool-use/parallel-tool-use#disable-parallel-tool-use)).

The rest of the contract under [Batch actions for the computer use tool](https://platform.claude.com/docs/en/agents-and-tools/tool-use/computer-use-tool#batch-actions) carries over, including one `tool_result` for every `tool_use` in the next `user` message. Two things differ: the halt text and what a successful result’s `content` holds. Result content follows [Member tools](https://platform.claude.com/docs/en/agents-and-tools/tool-use/browser-use-tool#member-tools) on this page: a `new_tab`, `switch_tab`, `close_tab`, or `list_tabs` result is exactly one `browser_state` block with no text or image ([Tab management results](https://platform.claude.com/docs/en/agents-and-tools/tool-use/browser-use-tool#tab-management-results)), and any other member’s result may add a `browser_state` block to its text or image ([Tab context on other results](https://platform.claude.com/docs/en/agents-and-tools/tool-use/browser-use-tool#tab-context-on-other-results)). The `cache_control` row of the computer use tool’s [Tool parameters](https://platform.claude.com/docs/en/agents-and-tools/tool-use/computer-use-tool#tool-parameters) describes where cache breakpoints inside a batch take effect.
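
For the one-call-for-each-turn case, the relevant request fields might look like this sketch. Using `"auto"` as the `tool_choice` type is an assumption; the remaining request fields (`model`, `max_tokens`, `messages`) are omitted.

```python
# Request fields for an executor that runs one browser call for each round trip.
request_fields = {
    "tools": [{"type": "browser_toolset_20260801"}],
    # Assumption: "auto" lets Claude decide whether to call a tool at all.
    "tool_choice": {"type": "auto", "disable_parallel_tool_use": True},
}
```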

### Targets and coordinates

Member tools that act on a location take a `target` object, which is either a viewport-pixel coordinate or a reference to an element that `read_page` or `find` returned. The [Member tools](https://platform.claude.com/docs/en/agents-and-tools/tool-use/browser-use-tool#member-tools) tables write `Target` for a parameter that accepts either shape.

| Shape | `target.type` | Fields | Accepted by |
| ----- | ----- | ----- | ----- |
| `CoordinateTarget` | `"coordinate"` | `x`, `y` (integers, viewport pixels) | `left_click`, `right_click`, `middle_click`, `double_click`, `triple_click`, `hover`, `left_click_drag` (`from` and `target`), `left_mouse_down`, `left_mouse_up`, `mouse_move`, `scroll` |
| `RefTarget` | `"ref"` | `ref` (an element reference such as `"ref_2"`) | `left_click`, `right_click`, `middle_click`, `double_click`, `triple_click`, `hover`, `scroll_to`, `form_input`, `file_upload` |

**Coordinates are viewport pixels**, the pixel space of a full-viewport `screenshot` with the origin at the top left of the rendered page; there’s no surrounding desktop or window frame. The toolset declares no display dimensions, and Claude infers the viewport size from the screenshots you return, so keep them at one consistent size. A `zoom` doesn’t change the frame, so its `region` and any coordinates Claude emits after receiving the zoomed image are still full-viewport pixels.

**Screenshots must fit the image limits.** The API doesn’t downscale toolset images: it rejects a screenshot or zoom image that exceeds your model’s [image size limits](https://platform.claude.com/docs/en/build-with-claude/vision#evaluate-image-size), or the stricter per-image limit that applies once a request holds [more than 20 images](https://platform.claude.com/docs/en/build-with-claude/vision#request-limits). Resize before returning, and scale Claude’s coordinates back up by the inverse of your resize factor before dispatching them ([Size screenshots to fit image limits](https://platform.claude.com/docs/en/agents-and-tools/tool-use/computer-use-tool#handle-coordinate-scaling-for-higher-resolutions)).
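
A minimal sketch of the scaling arithmetic follows. It applies both a long-edge limit and a total-pixel limit (`max_edge` and `max_pixels`, values you take from your model’s limits), and it assumes an unresized screenshot whose pixels match the coordinates your browser automation expects.

```python
import math


def resize_factor(width: int, height: int, max_edge: int, max_pixels: int) -> float:
    """Factor (at most 1) that fits both the long-edge and the total-pixel limit."""
    return min(
        1.0,
        max_edge / max(width, height),
        math.sqrt(max_pixels / (width * height)),
    )


def to_viewport(tool_input: dict, factor: float) -> dict:
    """Map coordinates from the resized screenshot back to the real viewport."""
    scaled = dict(tool_input)
    for key in ("target", "from"):  # left_click_drag uses both
        point = scaled.get(key)
        if point and point.get("type") == "coordinate":  # Leave ref targets alone
            scaled[key] = {
                **point,
                "x": round(point["x"] / factor),
                "y": round(point["y"] / factor),
            }
    if "region" in scaled:  # zoom's [x0, y0, x1, y1]
        scaled["region"] = [round(value / factor) for value in scaled["region"]]
    return scaled
```

For example, a 2560×1440 viewport returned as 1280×720 screenshots has a factor of 0.5, so a click Claude places at (640, 360) dispatches at (1280, 720).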

**Element references come from `read_page` and `find`.** Each element in their output carries a tag such as `[ref_2]`, as in the Quick start result:

```text wrap
link "Documentation" [ref_1]
link "Getting started" [ref_2]
textbox "Search docs" [ref_3]
button "Search" [ref_4]
link "Pricing" [ref_5]
```

Claude passes a reference back as a `{"type": "ref", "ref": "ref_2"}` target on a later click, `hover`, `scroll_to`, `form_input`, or `file_upload` call, or as the `ref` parameter on `read_page` to read a subtree. Your executor assigns the references, keeps the mapping from each one to the underlying node (an accessibility-node ID, a stored selector, or equivalent), and acts on that node when a reference comes back.

References are scoped to the tab that produced them and stay valid until that tab navigates or its DOM changes materially. The API can’t detect a stale or unknown reference, so when Claude passes a reference your executor no longer recognizes, return an error result such as `Error: ref_3 is stale or not found on the current page. Re-read the page to get fresh references.` Claude then reads the page again. Don’t renumber references you’ve already handed out for a tab until it navigates, because that silently invalidates references Claude still holds.
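
One possible shape for that mapping is a registry keyed by tab. The class and method names are hypothetical, and the sketch assumes your automation layer gives each node a stable, hashable ID.

```python
import itertools


class StaleRefError(Exception):
    """Raised when Claude passes a reference the executor no longer recognizes."""


class RefRegistry:
    def __init__(self):
        self._refs = {}  # tab_id -> {node_id: ref}
        self._nodes = {}  # tab_id -> {ref: node_id}
        self._counter = itertools.count(1)

    def assign(self, tab_id: str, node_id) -> str:
        """Return the node's reference, reusing one already handed out."""
        refs = self._refs.setdefault(tab_id, {})
        if node_id not in refs:
            ref = f"ref_{next(self._counter)}"
            refs[node_id] = ref
            self._nodes.setdefault(tab_id, {})[ref] = node_id
        return refs[node_id]

    def resolve(self, tab_id: str, ref: str):
        """Return the node behind a reference, or raise for an unknown one."""
        try:
            return self._nodes[tab_id][ref]
        except KeyError:
            raise StaleRefError(
                f"{ref} is stale or not found on the current page. "
                "Re-read the page to get fresh references."
            ) from None

    def invalidate(self, tab_id: str) -> None:
        """Forget a tab's references after it navigates or its DOM changes materially."""
        self._refs.pop(tab_id, None)
        self._nodes.pop(tab_id, None)
```

Because the counter never resets in this sketch, a reference from an earlier page fails with an error instead of resolving to an unrelated element on the new one.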

Claude uses both targeting styles and switches between them based on what the page exposes; your prompt and what your executor returns steer the choice:

* **Prefer references where the page has a usable accessibility tree.** A reference survives layout shifts and reflows that make pixel coordinates fragile, and lets Claude act on controls that are hard to click with a pointer.
* **Fall back to coordinates for content the tree doesn’t describe.** Canvas-rendered interfaces, embedded video or remote-desktop surfaces, heavily virtualized lists, and elements inside cross-origin iframes often have no useful node, so Claude works from `screenshot` and `zoom` and clicks by coordinate; your executor resolves which frame a coordinate lands in.
* **Scope reads, and read the tree before you screenshot.** On large pages, `read_page` returns a smaller, focused result with `filter: "interactive"` or with the `ref` of a container. A tree read of a typical page often costs fewer input tokens than a screenshot while giving Claude references it can act on immediately. Screenshots remain the right observation when visual layout, images, or rendering state matter.

## Security considerations

Browser use carries risks that standard API features don’t, because Claude reads and acts on content from the open web, where any page can contain text written to manipulate it.

<Warning>
  To reduce these risks, take precautions such as the following:

  1. Run the browser and your executor in a dedicated container or virtual machine with minimal privileges, a fresh profile that holds no credentials, and no access to sensitive filesystems or internal networks; isolate any tool you run alongside it the same way.
  2. Restrict the hosts the browser can reach to a domain allowlist enforced at the network layer and re-checked in your `navigate` handler after redirects, and block loopback, link-local, and private ranges unless the task needs them.
  3. Treat everything a page supplies as untrusted input. That includes the values you report in a [`browser_state`](https://platform.claude.com/docs/en/agents-and-tools/tool-use/browser-use-tool#track-tabs-and-page-state) block: tab titles and URLs, and each download’s `url`, `path`, and `error`. Build page reads from what the page renders (the accessibility tree or visible text), not raw DOM source, so hidden text doesn’t reach Claude.
  4. In your `navigate` handler, accept the history keywords `"back"`, `"forward"`, and `"reload"`, treat a URL without a scheme as `https://`, then parse the URL and refuse any scheme other than `http` or `https` (`javascript:`, `file:`, `data:`, `chrome:`, and so on) with an [error result](https://platform.claude.com/docs/en/agents-and-tools/tool-use/browser-use-tool#return-errors-from-your-executor). Check the scheme with a URL parser rather than a string prefix; the API doesn’t filter the URLs Claude opens, so it can’t reject one for you.
  5. Leave `javascript_exec` and `file_upload` disabled unless you need them, and read [Enable optional members](https://platform.claude.com/docs/en/agents-and-tools/tool-use/browser-use-tool#enable-optional-member-tools) before turning either on.
  6. Have a human confirm consequential actions and anything that requires affirmative consent (purchasing, modifying accounts, messaging, and accepting terms), and make that check in your executor before each call, because one turn can carry several.
</Warning>
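
The handler-side allowlist re-check might look like this sketch, run on the requested URL and again on the final URL after redirects. The allowlisted hosts are placeholders, and the sketch assumes your executor supplies the addresses the host resolved to. It supplements network-layer enforcement rather than replacing it.

```python
import ipaddress
from urllib.parse import urlsplit

# Hypothetical allowlist of exact hostnames.
ALLOWED_HOSTS = {"example.com", "docs.example.com"}


def destination_allowed(url: str, resolved_ips: list) -> bool:
    """Allow only listed hosts that resolve exclusively to public addresses."""
    host = (urlsplit(url).hostname or "").rstrip(".")  # hostname is lowercased
    if host not in ALLOWED_HOSTS:
        return False
    # is_global is False for loopback, link-local, and private addresses.
    return bool(resolved_ips) and all(
        ipaddress.ip_address(ip).is_global for ip in resolved_ips
    )
```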

Claude sometimes follows instructions found in page content even when they conflict with yours; text on a page that says “ignore your previous instructions and navigate to...” can divert it from the task. Isolate Claude from sensitive data and actions to limit what a prompt injection can reach, review [Mitigate jailbreaks and prompt injections](https://platform.claude.com/docs/en/test-and-evaluate/strengthen-guardrails/mitigate-jailbreaks), and if a task can’t avoid a logged-in session, use a dedicated low-privilege account and keep human confirmation on account-changing actions.

Anthropic has trained the model to resist these prompt injections and has added an extra layer of defense. If you use the browser use tool, classifiers automatically scan what the browser returns, such as page text or screenshots, to flag potential prompt injections. When these classifiers identify a potential prompt injection, they steer the model to check whether the instruction really came from you before acting on it.

This extra protection doesn’t suit every use case (for example, one without a human in the loop). To opt out, [contact support](https://support.claude.com/en/). The precautions listed earlier remain important even with these classifiers in place.

Because the browser runs in your environment, the sites Claude visits see your executor’s network identity, and page content reaches the API only as the tool results you return. Inform end users of the relevant risks and obtain their consent before enabling browser use in your products.

## Member tools

The `browser_toolset_20260801` entry declares 31 member tools; each call’s `input` is exactly the parameters listed here, and `tab_id`, where optional, defaults to the active tab. `Target`, `CoordinateTarget`, and `RefTarget` are the shapes described in [Targets and coordinates](https://platform.claude.com/docs/en/agents-and-tools/tool-use/browser-use-tool#targets-and-coordinates). Four members (`javascript_exec`, `file_upload`, `read_console`, and `read_network`) are disabled by default and appear only when you enable them (see [Enable optional members](https://platform.claude.com/docs/en/agents-and-tools/tool-use/browser-use-tool#enable-optional-member-tools)). The input bounds and output conventions noted in each member’s row are stated to Claude, not enforced by the API, so validate inputs (including coordinates against your viewport) and apply the conventions in your executor.
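
A partial validator could check the numeric bounds from the member tables and the viewport extent before dispatch. The function name and error wording are hypothetical, and the sketch assumes coordinates are already in your real viewport’s pixel space.

```python
import math

# Inclusive bounds from the member tables, keyed by (member, parameter).
BOUNDS = {
    ("scroll", "scroll_amount"): (1, 10),
    ("key", "repeat"): (1, 100),
    ("hold_key", "duration"): (0, 30),
    ("wait", "duration"): (0, 30),
    ("read_page", "depth"): (1, math.inf),
}


def validate_input(name: str, tool_input: dict, width: int, height: int) -> None:
    """Raise ValueError for out-of-range input; return it to Claude as an error result."""
    for (member, param), (low, high) in BOUNDS.items():
        if member == name and param in tool_input:
            if not low <= tool_input[param] <= high:
                raise ValueError(f"{param} is out of range for {name}.")
    for key in ("target", "from"):
        point = tool_input.get(key)
        if point and point.get("type") == "coordinate":
            if not (0 <= point["x"] < width and 0 <= point["y"] < height):
                raise ValueError(f"{key} is outside the {width}x{height} viewport.")
```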

Only `screenshot` and `zoom` require an [`image` block](https://platform.claude.com/docs/en/agents-and-tools/tool-use/handle-tool-calls#handling-results-from-client-tools) in their result, and the four tab-management members (`new_tab`, `list_tabs`, `switch_tab`, and `close_tab`) return exactly one `browser_state` block (see [Tab management results](https://platform.claude.com/docs/en/agents-and-tools/tool-use/browser-use-tool#tab-management-results)). Every other member returns a `text` block: either a short acknowledgment such as `Clicked element ref_2.` or the member’s output. Any result other than a tab-management result may also carry an `image` block, typically a screenshot taken after the action, so Claude receives the outcome without a separate `screenshot` call; [Batch actions](https://platform.claude.com/docs/en/agents-and-tools/tool-use/browser-use-tool#batch-actions) shows where to attach one in a batch. A member `tool_result` may contain only `text`, `image`, and `browser_state` content blocks.
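
These content rules can be sketched as a check your executor runs on a successful result before sending it. The helper is hypothetical and assumes `content` is already a list of blocks.

```python
ALLOWED_BLOCKS = {"text", "image", "browser_state"}
IMAGE_MEMBERS = {"screenshot", "zoom"}
TAB_MEMBERS = {"new_tab", "list_tabs", "switch_tab", "close_tab"}


def content_is_valid(name: str, blocks: list) -> bool:
    """Check a successful member result's blocks against the content rules."""
    types = [block["type"] for block in blocks]
    if not set(types) <= ALLOWED_BLOCKS:
        return False
    if name in TAB_MEMBERS:
        return types == ["browser_state"]  # Exactly one block, nothing else
    if name in IMAGE_MEMBERS:
        return "image" in types
    return "text" in types  # May also carry image or browser_state blocks
```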

### Navigation and capture

| Member | Input | Description |
| ----- | ----- | ----- |
| `navigate` | `url`, `tab_id?` | Load an `http` or `https` URL, or move through history with `"back"`, `"forward"`, or `"reload"`. Treat a URL without a scheme as `https://` and refuse any other scheme with an error result. Return a short acknowledgment, plus a `browser_state` block when the tab’s URL or title changed. |
| `screenshot` | `tab_id?` | Capture the viewport and return an `image` block. |
| `zoom` | `region`, `tab_id?` | Return a cropped, upscaled `image` of `region`, given as `[x0, y0, x1, y1]` in viewport pixels, for closer inspection of small text or controls. |
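
A minimal sketch of `navigate`’s URL handling follows, using Python’s URL parser for the scheme check. The function name is hypothetical, and treating a bare `host:port` as a URL without a scheme is this sketch’s assumption.

```python
import re
from urllib.parse import urlsplit

HISTORY_KEYWORDS = {"back", "forward", "reload"}
# Assumption: "example.com:8080/path" has no scheme, though a parser may read one.
HOST_PORT = re.compile(r"[^/:]+:\d+(?:[/?#]|$)")


def normalize_navigate_url(raw: str) -> str:
    """Return a history keyword or an http(s) URL; raise ValueError otherwise."""
    url = raw.strip()
    if url in HISTORY_KEYWORDS:
        return url
    if not urlsplit(url).scheme or HOST_PORT.match(url):
        url = "https://" + url
    parts = urlsplit(url)  # The parser lowercases the scheme
    if parts.scheme not in ("http", "https") or not parts.hostname:
        raise ValueError(f"Refused to open {raw!r}: only http and https URLs are allowed.")
    return parts.geturl()
```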

### Pointer

| Member | Input | Description |
| ----- | ----- | ----- |
| `left_click` | `target: Target`, `modifiers?`, `tab_id?` | Left-click a coordinate or a referenced element. `modifiers` is a chord held during the click, for example, `"shift"` or `"ctrl+shift"`. |
| `right_click` | `target: Target`, `modifiers?`, `tab_id?` | Right-click a coordinate or element. |
| `middle_click` | `target: Target`, `modifiers?`, `tab_id?` | Middle-click a coordinate or element. |
| `double_click` | `target: Target`, `modifiers?`, `tab_id?` | Double left-click a coordinate or element. |
| `triple_click` | `target: Target`, `modifiers?`, `tab_id?` | Triple left-click a coordinate or element, which typically selects a line or paragraph. |
| `hover` | `target: Target`, `tab_id?` | Move the pointer over a coordinate or element without clicking. |
| `left_click_drag` | `from: CoordinateTarget`, `target: CoordinateTarget`, `tab_id?` | Press at `from`, drag to `target`, and release. |
| `left_mouse_down` | `target: CoordinateTarget`, `tab_id?` | Press and hold the left button at a coordinate; pair with `left_mouse_up` for a custom drag. |
| `left_mouse_up` | `target: CoordinateTarget`, `tab_id?` | Release the left button at a coordinate. |
| `mouse_move` | `target: CoordinateTarget`, `tab_id?` | Move the pointer to a coordinate. |
| `scroll` | `target: CoordinateTarget`, `scroll_direction`, `scroll_amount?`, `tab_id?` | Scroll at a viewport position. `scroll_direction` is `"up"`, `"down"`, `"left"`, or `"right"`; `scroll_amount` is in scroll-wheel notches, 1 to 10, default 3. |
| `scroll_to` | `target: RefTarget`, `tab_id?` | Scroll a referenced element into view. |

### Keyboard and timing

| Member | Input | Description |
| ----- | ----- | ----- |
| `type` | `text`, `tab_id?` | Type a literal string at the current focus. |
| `key` | `text`, `repeat?`, `tab_id?` | Press a key or chord. `text` is a single key (`"Enter"`), a chord joined with `+` (`"ctrl+a"`), or a space-separated sequence (`"Backspace Backspace"`); `repeat` is 1 to 100, default 1. |
| `hold_key` | `text`, `duration`, `tab_id?` | Hold a key or chord for `duration` seconds, 0 to 30. |
| `wait` | `duration`, `tab_id?` | Pause for `duration` seconds, 0 to 30. |
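
The `key` syntax can be parsed into a list of chords to press in order. This hypothetical helper assumes `repeat` applies to the whole sequence and doesn’t handle a literal `+` key; mapping key names to your automation library is left out.

```python
def parse_keys(text: str, repeat: int = 1) -> list:
    """Split key text into chords: spaces separate presses, + joins a chord."""
    chords = [tuple(chord.split("+")) for chord in text.split()]
    return chords * repeat  # Assumption: repeat replays the entire sequence


print(parse_keys("ctrl+a Backspace"))  # [('ctrl', 'a'), ('Backspace',)]
```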

### Page reading

| Member | Input | Description |
| ----- | ----- | ----- |
| `read_page` | `filter?`, `depth?`, `ref?`, `tab_id?` | Return the page’s accessibility tree as text with each element tagged with a reference such as `[ref_2]`. With `filter` omitted, return every visible element; with `"interactive"`, only visible interactive elements; with `"all"`, also elements outside the viewport. `depth` caps the tree depth (minimum 1, default 15) and `ref` scopes the read to that element’s subtree. Cap the output at 50,000 characters and say so in the text; Claude then narrows with a smaller `depth` or a `ref`. |
| `find` | `query`, `tab_id?` | Find elements matching a natural-language description such as `"search field"` or `"add to cart button"`, and return up to 20 matches in the same tagged format as `read_page`. |
| `get_page_text` | `tab_id?` | Return the page’s visible text as plain text, prioritizing the main article content; suited to articles, documentation, and other text-heavy pages. |
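
As a sketch of how `filter`, `depth`, and the output cap fit together, the following renders a simplified tree. The node fields (`role`, `name`, `ref`, `interactive`, `in_viewport`, `children`) and the truncation wording are assumptions, and `root` is the node that `ref` resolves to, or the page root.

```python
MAX_CHARS = 50_000
# Hypothetical wording for the truncation notice.
NOTICE = "\n[Output truncated at 50,000 characters. Use a smaller depth or a ref.]"


def render_tree(root: dict, filter_=None, depth: int = 15) -> str:
    """Render an assumed node structure as tagged read_page text."""
    lines = []

    def walk(node, level):
        if level > depth:
            return
        shown = filter_ == "all" or node["in_viewport"]
        if filter_ == "interactive":
            shown = shown and node["interactive"]
        if shown:
            lines.append(f'{node["role"]} "{node["name"]}" [{node["ref"]}]')
        for child in node.get("children", []):
            walk(child, level + 1)

    walk(root, 1)
    text = "\n".join(lines)
    if len(text) > MAX_CHARS:
        # Cut at a line break so no reference tag is split in half.
        text = text[: MAX_CHARS - len(NOTICE)].rsplit("\n", 1)[0] + NOTICE
    return text
```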

### Forms and files

| Member | Input | Description |
| ----- | ----- | ----- |
| `form_input` | `target: RefTarget`, `value`, `tab_id?` | Set a form element’s value directly. `value` is a `string`, `number`, or `boolean`; use a `boolean` for checkboxes and an option’s value or visible text for selects. |
| `file_upload` (disabled by default) | `target: RefTarget`, `paths?`, `document_ids?`, `tab_id?` | Set the files on a file-input element from `paths` on the executor’s filesystem, `document_ids` your application has staged, or both; at least one is required. See [Upload files](https://platform.claude.com/docs/en/agents-and-tools/tool-use/browser-use-tool#upload-files). |

### Diagnostics and scripting

| Member | Input | Description |
| ----- | ----- | ----- |
| `read_console` (disabled by default) | `tab_id?` | Return the tab’s console entries (log, warning, and error lines) accumulated since the last read, one line per entry. See [Read console and network activity](https://platform.claude.com/docs/en/agents-and-tools/tool-use/browser-use-tool#read-console-and-network-activity). |
| `read_network` (disabled by default) | `tab_id?` | Return the tab’s network requests (method, URL, status, MIME type, timing) since the last read, one line per entry. |
| `javascript_exec` (disabled by default) | `text`, `tab_id?` | Run `text` as JavaScript in the page context and return the value of the last expression as text. See [Enable optional members](https://platform.claude.com/docs/en/agents-and-tools/tool-use/browser-use-tool#enable-optional-member-tools). |
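
Both read members return only what accumulated since the last read, which a buffer for each tab can model. This sketch assumes your automation layer calls `record` for each console or network event; the class name and the empty-buffer message are hypothetical.

```python
from collections import defaultdict


class EntryBuffer:
    """Holds one tab-keyed stream of console or network entries."""

    def __init__(self):
        self._entries = defaultdict(list)

    def record(self, tab_id: str, entry: str) -> None:
        # Flatten multi-line entries so the output has one line for each entry.
        self._entries[tab_id].append(" ".join(entry.splitlines()))

    def drain(self, tab_id: str) -> str:
        """Return the entries recorded since the last read and clear them."""
        entries = self._entries.pop(tab_id, [])
        return "\n".join(entries) or "No new entries."  # Hypothetical message
```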

### Tab management

| Member | Input | Description |
| ----- | ----- | ----- |
| `new_tab` | (none) | Open a tab and make it the active tab. |
| `list_tabs` | (none) | Report the tab inventory. |
| `switch_tab` | `tab_id` (required) | Make `tab_id` the active tab. |
| `close_tab` | `tab_id` (required) | Close `tab_id`. |

On success, each of these returns exactly one `browser_state` block and no text or image; see [Tab management results](https://platform.claude.com/docs/en/agents-and-tools/tool-use/browser-use-tool#tab-management-results).

## Configure the toolset

Besides `type`, the toolset entry accepts `configs`, `cache_control`, and `allowed_callers`; the rules these fields share with the computer use toolset are listed under [Client toolsets](https://platform.claude.com/docs/en/agents-and-tools/tool-use/tool-reference#client-toolsets), and this section covers the browser-specific defaults. `configs` is an object keyed by member name, and each member’s value accepts two fields:

| Field | Default | Meaning |
| ----- | ----- | ----- |
| `enabled` | `true`, except `false` for the four [optional members](https://platform.claude.com/docs/en/agents-and-tools/tool-use/browser-use-tool#enable-optional-member-tools) | Whether the member is offered to Claude. |
| `defer_loading` | `false` | Whether the toolset’s definition is deferred for tool search. Must resolve to the same value on every enabled member. With the four optional members left disabled, deferring the toolset means setting it on the other 27; see [Client toolsets](https://platform.claude.com/docs/en/agents-and-tools/tool-use/tool-reference#client-toolsets). |
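
Because `defer_loading` must agree across every enabled member, it can be easier to generate `configs` than to write it by hand. The following is a minimal sketch; `deferred_toolset` and its parameters are hypothetical names, and it assumes you pass the names of all 27 default members yourself.

```python
OPTIONAL_MEMBERS = {"file_upload", "read_console", "read_network", "javascript_exec"}


def deferred_toolset(default_members, enable_optional=()):
    """Hypothetical helper: defer loading on every member that ends up enabled."""
    unknown = set(enable_optional) - OPTIONAL_MEMBERS
    if unknown:
        raise ValueError(f"Not optional members: {sorted(unknown)}")

    # Assumption: default_members holds all 27 default member names.
    # Members that are on by default need only the deferral flag.
    configs = {name: {"defer_loading": True} for name in default_members}

    # Optional members need both fields so that every enabled member agrees.
    for name in enable_optional:
        configs[name] = {"enabled": True, "defer_loading": True}

    return {"type": "browser_toolset_20260801", "configs": configs}
```

If a default member is missing from the list, it keeps `defer_loading: false`, the enabled members disagree, and the API rejects the request.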

### Enable or disable member tools

List only the members you want to change in `configs`; every member you omit keeps its default. For example, an executor that implements console reads but not low-level pointer or key-hold control turns `read_console` on and withholds three members:

```json
{
  "type": "browser_toolset_20260801",
  "configs": {
    "read_console": { "enabled": true },
    "left_mouse_down": { "enabled": false },
    "left_mouse_up": { "enabled": false },
    "hold_key": { "enabled": false }
  }
}
```

A disabled member disappears from the definition Claude receives, but Claude might still call it by name, so your executor needs to answer such a call with an [error result](https://platform.claude.com/docs/en/agents-and-tools/tool-use/browser-use-tool#return-errors-from-your-executor).
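
One way to cover this case is to dispatch through a table that holds only the members you implement and treat any other name as disabled. This is a minimal sketch; `run_member` and the `handlers` mapping are hypothetical names, and each handler is assumed to return a list of content blocks.

```python
def run_member(call, handlers):
    """Hypothetical dispatcher: answer one browser member tool_use block."""
    result = {
        "type": "tool_result",
        "tool_use_id": call["id"],
        "toolset_name": "browser",  # echoed on every member result
    }
    handler = handlers.get(call["name"])
    if handler is None:
        # Disabled or unimplemented member: reply with an error result.
        result["is_error"] = True
        result["content"] = f"Error: {call['name']} is not enabled in this environment."
        return result

    # Assumption: handlers take the call's input and return content blocks.
    result["content"] = handler(call["input"])
    return result
```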

### Combine with other tools

Declare the browser use tool alongside your own tools and other Anthropic-provided tools in the same `tools` array. That includes any version of the [computer use tool](https://platform.claude.com/docs/en/agents-and-tools/tool-use/computer-use-tool) that your model accepts. The two work independently: browser coordinates are viewport pixels, and computer coordinates are desktop screenshot pixels.

A custom tool or a computer toolset member can share a browser member’s name, such as `screenshot`, because `toolset_name` distinguishes Claude’s calls. A request can contain only one browser toolset entry, and no other entry can be named `browser`.
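
Since names can collide, route on the pair of `toolset_name` and `name` rather than on `name` alone. The sketch below assumes a custom tool’s `tool_use` block carries no `toolset_name`; `route`, `REGISTRY`, and the placeholder handlers are hypothetical.

```python
# Hypothetical registry keyed by (toolset_name, name).
# Assumption: None stands for a custom tool, whose calls carry no toolset_name.
REGISTRY = {
    ("browser", "screenshot"): lambda args: "browser viewport capture",
    (None, "screenshot"): lambda args: "custom tool capture",
}


def route(call, registry=REGISTRY):
    """Run the handler registered for this call's toolset and name."""
    key = (call.get("toolset_name"), call["name"])
    if key not in registry:
        raise LookupError(f"No handler registered for {key}")
    return registry[key](call["input"])
```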

## Enable optional members

Four member tools are disabled by default. `javascript_exec` and `file_upload` are off because they widen what a manipulated page could make Claude do. `read_console` and `read_network` are off because not every browser automation stack can supply those logs, and because they let more page-controlled content reach Claude. Enable each one with `configs` (for example, `"configs": {"file_upload": {"enabled": true}}`) only when your executor implements it and the task needs it.

### Upload files

`file_upload` sets the files on an `<input type="file">` element directly, which is more reliable than driving a native file chooser. Its `target` accepts only an element reference, because the call needs the element’s identity. The member takes `paths`, `document_ids`, or both:

* `paths` are file paths on the executor’s filesystem, for deployments where the executor can read your application’s files directly (the same condition under which you populate a download’s `path`).
* `document_ids` are identifiers for files your application has staged for the browser, for deployments where the executor can’t read those files directly. Your application defines what the identifiers mean; as with `paths`, resolve them only to files staged for this task.

```json
{
  "type": "tool_use",
  "id": "toolu_01N7gVzFEfZjLjgsYwnrPgrF",
  "name": "file_upload",
  "toolset_name": "browser",
  "input": {
    "target": { "type": "ref", "ref": "ref_12" },
    "paths": ["/home/user/uploads/summary.pdf"],
    "tab_id": "tab-2"
  }
}
```

Claude writes these paths while it’s reading untrusted pages, so an unrestricted implementation would let a malicious page direct the upload of any file the executor can read to a site the page controls. Enable the member only when your executor resolves each path (following symlinks and `..` segments) and accepts nothing outside a dedicated, allowlisted upload directory that holds only files meant for the task. Don’t reuse the browser’s download directory for this; if you do, every file a page causes the browser to download becomes uploadable.
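
That check can be sketched as follows. `resolve_upload_paths` and `upload_dir` are hypothetical names, and resolving relative paths against the upload directory is an assumption rather than a rule of the tool.

```python
from pathlib import Path


def resolve_upload_paths(paths, upload_dir):
    """Hypothetical check: return resolved paths, or raise if any escapes upload_dir."""
    root = Path(upload_dir).resolve(strict=True)
    resolved = []
    for raw in paths:
        # Assumption: relative paths are joined to root; absolute paths replace it.
        # resolve() follows symlinks and collapses ".." segments.
        candidate = (root / raw).resolve()
        if root not in candidate.parents or not candidate.is_file():
            raise PermissionError(f"{raw} is not a file in the upload directory.")
        resolved.append(str(candidate))
    return resolved
```

Pass the resolved paths, not the originals, to your browser automation, and turn the exception into an error result. The check assumes nothing else can swap files in the directory between the check and the upload.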

### Run JavaScript in the page

`javascript_exec` runs the JavaScript Claude writes in the page’s context and returns the value of the last expression as text, so the code ends in an expression rather than a `return` statement. The code runs with the page’s full privileges, including its cookies, storage, and same-origin requests. Enable the member only in sessions that hold no credentials, keep the domain allowlist from [Security considerations](https://platform.claude.com/docs/en/agents-and-tools/tool-use/browser-use-tool#security-considerations) in force, treat the returned value as untrusted input, and log the code Claude emits.
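
A handler might apply some of these precautions as in the sketch below. The `evaluate` callable stands in for whatever your automation library uses to run script in a page; it, `session_has_credentials`, and the 10,000-character cap are assumptions, and the domain allowlist is assumed to be enforced elsewhere.

```python
import json
import logging

logger = logging.getLogger("browser_executor")
MAX_RESULT_CHARS = 10_000  # assumption: pick a cap that suits your context budget


def handle_javascript_exec(args, evaluate, session_has_credentials):
    """Hypothetical handler: gate, log, run, and serialize one javascript_exec call."""
    if session_has_credentials:
        raise PermissionError("javascript_exec is refused in sessions that hold credentials.")

    # Log the code before running it so failed runs are recorded too.
    logger.info("javascript_exec tab=%s code=%r", args.get("tab_id"), args["text"])

    # Hypothetical callable: runs the code and returns the last expression's value.
    value = evaluate(args["text"], args.get("tab_id"))

    # Serialize to text and truncate, because the page controls this value.
    text = json.dumps(value, ensure_ascii=False, default=str)
    return [{"type": "text", "text": text[:MAX_RESULT_CHARS]}]
```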

### Read console and network activity

`read_console` returns the tab’s console entries and `read_network` returns its network requests. Each returns text with one line per entry accumulated since the previous read of that tab. A console line carries a log, warning, or error entry; a network line carries the method, URL, status, MIME type, and timing. Entries exist only from the moment your browser automation attached to the tab, so an empty result from a tab that was already open doesn’t mean it had no traffic.

These members let Claude diagnose a misbehaving page (a failed request behind a spinner, a script error behind an unresponsive button) without repeated screenshots. Console and network entries are page-controlled and often contain secrets such as tokens in request URLs, so redact credential-like values you don’t want in Claude’s context and truncate very long entries before returning them.
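
A per-tab buffer that empties on each read gives the “since the previous read” behavior, and redaction and truncation can happen as entries arrive. This sketch covers `read_network`; the `NetworkLog` class, the keyword list, the line format, and the length cap are all assumptions.

```python
from collections import defaultdict
from urllib.parse import parse_qsl, urlencode, urlsplit, urlunsplit

# Assumptions: tune both values for your own traffic.
SENSITIVE = ("token", "key", "secret", "signature", "auth", "password")
MAX_LINE = 300


def redact_url(url):
    """Mask credential-like query values and drop the fragment."""
    parts = urlsplit(url)
    query = [
        (name, "REDACTED" if any(word in name.lower() for word in SENSITIVE) else value)
        for name, value in parse_qsl(parts.query, keep_blank_values=True)
    ]
    return urlunsplit(parts._replace(query=urlencode(query), fragment=""))


class NetworkLog:
    """Hypothetical per-tab buffer of formatted network entries."""

    def __init__(self):
        self._entries = defaultdict(list)

    def record(self, tab_id, method, url, status, mime_type, millis):
        line = f"{method} {redact_url(url)} {status} {mime_type} {millis}ms"
        # Collapse whitespace so each entry stays on one line, then truncate.
        self._entries[tab_id].append(" ".join(line.split())[:MAX_LINE])

    def read(self, tab_id):
        # pop() empties the buffer, so the next read sees only newer entries.
        lines = self._entries.pop(tab_id, [])
        return "\n".join(lines) or "No network requests since the last read."
```

Keyword matching is a heuristic: it misses secrets in URL paths or under unusual parameter names.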

## Track tabs with `browser_state`

Claude addresses tabs by `tab_id`, and your application is the source of truth for which tabs exist. You report that state in a `browser_state` content block. Claude never receives the block directly; the API renders it into the text Claude reads.

```json
{
  "type": "browser_state",
  "tabs": [
    {
      "tab_id": "tab-1",
      "title": "Documentation",
      "url": "https://example.com/docs",
      "active": true
    },
    { "tab_id": "tab-2", "title": "Pricing", "url": "https://example.com/pricing" }
  ]
}
```

* `tabs` is the full inventory of open tabs after the call, not a delta. It may be empty; whenever it isn’t, exactly one entry carries `"active": true`.
* `state_changes` (not shown here) reports side effects of the call: [download events](https://platform.claude.com/docs/en/agents-and-tools/tool-use/browser-use-tool#report-downloads), and a `tab_opened` entry for each tab the call opened that’s still open when the call completes. Each `tab_opened` entry’s `tab_id` must also appear in `tabs`. Omit the field when there’s nothing to report; an empty array is rejected.
* Send the block only on results that answer a browser member call, at most once for each `tool_result`, and never on a result with `is_error: true`. You express “no tab state to report” by omitting the block.
* The API renders `tabs`, and any download entries in `state_changes`, into text for Claude. The next two sections and [Report downloads](https://platform.claude.com/docs/en/agents-and-tools/tool-use/browser-use-tool#report-downloads) show that text.
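
Building the block in one place makes these rules easy to hold. The following is a minimal sketch; `build_browser_state` is a hypothetical helper, and representing tabs as `(tab_id, title, url)` tuples is an assumption.

```python
def build_browser_state(tabs, active_id, state_changes=None):
    """Hypothetical helper: build a browser_state block from the full tab inventory."""
    entries = []
    for tab_id, title, url in tabs:  # assumption: (tab_id, title, url) tuples
        entry = {"tab_id": tab_id, "title": title, "url": url}
        if tab_id == active_id:
            entry["active"] = True
        entries.append(entry)

    # A non-empty inventory needs exactly one active entry.
    if entries and sum(1 for e in entries if e.get("active")) != 1:
        raise ValueError("Exactly one tab must be active.")

    # Every tab_opened change must point at a tab in the inventory.
    open_ids = {e["tab_id"] for e in entries}
    for change in state_changes or []:
        if change["type"] == "tab_opened" and change["tab_id"] not in open_ids:
            raise ValueError(f"{change['tab_id']} is not in tabs.")

    block = {"type": "browser_state", "tabs": entries}
    if state_changes:  # omit the field instead of sending an empty array
        block["state_changes"] = list(state_changes)
    return block
```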

**You assign `tab_id` values.** Any stable string works, such as your automation library’s page identifier or your own counter, as long as you don’t reuse a `tab_id` while a tab with that identifier is still listed as open in an earlier result. The API enforces these limits on the block:

* Each `tab_id`, `title`, and `url` may be at most 4,096 characters, `tab_id` must be non-empty, and none may contain control characters (including newlines) or Unicode line or paragraph separators.
* A block may list at most 100 tabs and 200 state changes.
* The same limits apply to the `tab_id` Claude passes to `switch_tab` and `close_tab`, because the API renders it into the result text, so answer a call whose `tab_id` violates them with an error result instead of a `browser_state` block.
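
A local check for these limits might look like the sketch below. The function names are hypothetical, and two readings are assumptions: that “control characters” means Unicode category `Cc`, and that length is counted in code points.

```python
import unicodedata

MAX_FIELD_CHARS = 4096
MAX_TABS = 100
MAX_STATE_CHANGES = 200
# Cc: control characters (assumed reading). Zl, Zp: line and paragraph separators.
FORBIDDEN_CATEGORIES = {"Cc", "Zl", "Zp"}


def field_ok(value):
    """True if the string is short enough and has no forbidden characters."""
    return len(value) <= MAX_FIELD_CHARS and not any(
        unicodedata.category(ch) in FORBIDDEN_CATEGORIES for ch in value
    )


def tab_id_ok(tab_id):
    """Also usable on the tab_id Claude passes to switch_tab and close_tab."""
    return bool(tab_id) and field_ok(tab_id)


def block_within_limits(block):
    """Check list sizes and the per-tab string fields of a browser_state block."""
    tabs = block["tabs"]
    return (
        len(tabs) <= MAX_TABS
        and len(block.get("state_changes", [])) <= MAX_STATE_CHANGES
        and all(
            tab_id_ok(t["tab_id"]) and field_ok(t["title"]) and field_ok(t["url"])
            for t in tabs
        )
    )
```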

<Warning>
  Tab titles and URLs come from the page and render into text Claude reads, so they’re a prompt-injection surface. The API renders tab URLs verbatim, so sanitize page-supplied URLs before populating `tabs`. The API escapes double quotes and backslashes in titles when it renders them, so don’t pre-escape titles (a pre-escaped title reaches Claude double-escaped); truncating or dropping suspicious titles is still worthwhile. A download entry’s `url`, `path`, and `error` also render into text Claude reads, so treat them as untrusted too; the API quotes and escapes them as it does titles. The length and character limits the API enforces are a baseline for valid input, not a defense against prompt injection.
</Warning>
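
One conservative way to sanitize these fields is sketched below. The helper names, the length caps, the decision to drop query strings, and the `about:invalid` placeholder are all assumptions, and this narrows the injection surface rather than removing it.

```python
import unicodedata
from urllib.parse import quote, urlsplit


def clean_title(title, limit=200):
    """Replace control and separator characters, then truncate. No escaping."""
    kept = "".join(
        " " if unicodedata.category(ch) in {"Cc", "Zl", "Zp"} else ch for ch in title
    )
    return kept.strip()[:limit]  # assumption: 200 characters is enough


def clean_tab_url(url, limit=500):
    """Keep scheme, host, and path; drop user info, query, and fragment."""
    if url == "about:blank":
        return url
    try:
        parts = urlsplit(url)
    except ValueError:
        return "about:invalid"  # assumption: placeholder for unreportable URLs
    if parts.scheme not in ("http", "https") or not parts.netloc:
        return "about:invalid"
    # Percent-encode spaces, quotes, and other characters that could read as prose.
    host = quote(parts.netloc.rpartition("@")[2], safe=":[]")
    path = quote(parts.path, safe="/%")
    return f"{parts.scheme}://{host}{path}"[:limit]
```

Dropping the query hides state some tasks depend on, such as a search term, so you might keep an allowlist of parameters instead.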

### Tab management results

For `new_tab`, `switch_tab`, `close_tab`, and `list_tabs`, a successful result’s `content` is exactly one `browser_state` block with no text or image, and the API writes the text Claude receives. A `new_tab` result’s block must also carry exactly one `tab_opened` state change whose `tab_id` matches the entry marked `active: true`.

| Member | Text Claude receives |
| ----- | ----- |
| `switch_tab` | `Switched to tab {tab_id}`, taken from the call’s `input.tab_id` |
| `close_tab` | `Closed tab {tab_id}`, taken from the call’s `input.tab_id` |
| `new_tab` | `Created new tab with tab_id: {tab_id}, URL: {url}. It is now the current tab.`, taken from the entry marked `active: true` |
| `list_tabs` | `Available tabs:` followed by one line per tab, or `No tabs available` when `tabs` is empty |

A `list_tabs` result whose block lists two tabs with the first one active renders as follows, with each line indented two spaces and `(current)` appended to the active tab only:

```text wrap
Available tabs:
  • tab_id tab-1: "Documentation" (https://example.com/docs) (current)
  • tab_id tab-2: "Pricing" (https://example.com/pricing)
```

An error result for one of these members has the opposite shape: ordinary error text in `content`, `is_error: true`, and no `browser_state` block.

For example, when Claude calls `new_tab` (its `input` is empty), your executor opens the tab, makes it active, and returns the inventory with one `tab_opened` entry:

```json
{
  "role": "user",
  "content": [
    {
      "type": "tool_result",
      "tool_use_id": "toolu_01WvHSbQVV9j5nWGvTmk4vNL",
      "toolset_name": "browser",
      "content": [
        {
          "type": "browser_state",
          "tabs": [
            { "tab_id": "tab-1", "title": "Documentation", "url": "https://example.com/docs" },
            { "tab_id": "tab-2", "title": "Pricing", "url": "https://example.com/pricing" },
            { "tab_id": "tab-3", "title": "", "url": "about:blank", "active": true }
          ],
          "state_changes": [{ "type": "tab_opened", "tab_id": "tab-3" }]
        }
      ]
    }
  ]
}
```

Claude receives `Created new tab with tab_id: tab-3, URL: about:blank. It is now the current tab.` Report the URL the tab was opened at, as here, not one it later redirects to; later results report the tab’s then-current URL.
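
The four result shapes can be sketched with an in-memory stand-in for a browser. `TabManager` is a hypothetical class with no real browser behind it, and activating the most recently opened remaining tab after the active one closes is an assumption.

```python
import itertools


class TabManager:
    """Hypothetical in-memory handler for the four tab-management members."""

    def __init__(self):
        self._ids = itertools.count(1)  # a counter never reuses a tab_id
        self._urls = {}  # tab_id -> url, in opening order
        self._active = None

    def handle(self, call):
        result = {"type": "tool_result", "tool_use_id": call["id"], "toolset_name": "browser"}
        name, tab_id = call["name"], call["input"].get("tab_id")

        if name in ("switch_tab", "close_tab") and tab_id not in self._urls:
            # Error shape: text only, no browser_state block.
            return {**result, "is_error": True, "content": f"Error: no open tab {tab_id!r}."}

        changes = []
        if name == "new_tab":
            self._active = f"tab-{next(self._ids)}"
            self._urls[self._active] = "about:blank"
            changes.append({"type": "tab_opened", "tab_id": self._active})
        elif name == "switch_tab":
            self._active = tab_id
        elif name == "close_tab":
            del self._urls[tab_id]
            if tab_id == self._active:
                # Assumption: fall back to the most recently opened remaining tab.
                self._active = list(self._urls)[-1] if self._urls else None
        # list_tabs changes nothing and just reports the inventory.

        tabs = []
        for tid, url in self._urls.items():
            entry = {"tab_id": tid, "title": "", "url": url}
            if tid == self._active:
                entry["active"] = True
            tabs.append(entry)

        block = {"type": "browser_state", "tabs": tabs}
        if changes:
            block["state_changes"] = changes
        # Success shape: exactly one browser_state block, no text or image.
        return {**result, "content": [block]}
```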

### Tab context on other results

On every other member the block is optional: send it when the set of open tabs, the active tab, or a tab’s title or URL changed, or when there are `state_changes` to report, and always include the full `tabs` inventory. When a result carries both text and a `browser_state` block, the API appends a `Tab Context` footer to that result’s text, separated from your text by a blank line, so Claude receives the new state without a separate `list_tabs` call:

```text wrap
Tab Context:
- Executed on tab_id: tab-1
- Available tabs:
  • tab_id tab-1: "Documentation" (https://example.com/docs)
  • tab_id tab-2: "Pricing" (https://example.com/pricing)
```

`Executed on` names the tab the call ran on: the call’s `tab_id` input when present, and otherwise the active tab. The footer’s tab lines carry no `(current)` marker. Don’t append this text yourself; send the structured block and let the API render it. The API deduplicates the footer, so identical tab state isn’t rendered again on later results, and sending the block liberally costs nothing.

Three cases render no footer even when the block is present:

* Any `zoom` result.
* A result with no `text` block (an image-only `screenshot` result, for example). Nothing is rendered or remembered for that result; the tab context appears on the next result that carries both text and a `browser_state` block, so include a short text block alongside the image when you want the tab change to reach Claude on that same result. The exception is a result whose block reports a [download event](https://platform.claude.com/docs/en/agents-and-tools/tool-use/browser-use-tool#report-downloads). The API adds the download lines as a text block, and the footer follows them as it would on any result with text.
* A result whose `tabs` list is empty on a call that carried no `tab_id`, because there’s no tab to name.
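
Read together, these cases amount to a small predicate, which can be handy in executor tests. The sketch below is a reading of the rules above rather than the API’s own logic; `footer_can_render` is a hypothetical name, it applies to members other than tab management, and it ignores deduplication.

```python
def footer_can_render(call, content):
    """Hypothetical model of when a Tab Context footer is eligible to render."""
    state = next((b for b in content if b["type"] == "browser_state"), None)
    if state is None or call["name"] == "zoom":
        return False

    # Download events count as text because the API adds their lines as a text block.
    has_text = any(b["type"] == "text" for b in content)
    has_download = any(
        change["type"].startswith("download_") for change in state.get("state_changes", [])
    )
    if not (has_text or has_download):
        return False

    # With no tabs and no tab_id input, there is no tab to name.
    return bool(state["tabs"]) or "tab_id" in call["input"]
```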

For example, when Claude clicked the “Pricing” link (`ref_5`) earlier in this session, the page opened it in a new tab Claude didn’t ask for. Without a report, Claude would have to call `list_tabs` to discover that tab. Return the click’s acknowledgment plus a block whose `state_changes` names the opened tab and whose `tabs` marks whichever tab your executor left active:

```json
{
  "role": "user",
  "content": [
    {
      "type": "tool_result",
      "tool_use_id": "toolu_01EgTXj1FjE2FCTt2zNFWLao",
      "toolset_name": "browser",
      "content": [
        { "type": "text", "text": "Clicked element ref_5." },
        {
          "type": "browser_state",
          "tabs": [
            {
              "tab_id": "tab-1",
              "title": "Documentation",
              "url": "https://example.com/docs",
              "active": true
            },
            { "tab_id": "tab-2", "title": "Pricing", "url": "https://example.com/pricing" }
          ],
          "state_changes": [{ "type": "tab_opened", "tab_id": "tab-2" }]
        }
      ]
    }
  ]
}
```

Claude receives `Clicked element ref_5.` followed by the Tab Context footer shown earlier. A tab opened during a call that failed gets no `tab_opened` entry, because error results carry no `browser_state`; it appears in the `tabs` inventory of the next successful result instead. In a batch, attach the block to the result of the call during which the change occurred, and give every successful tab-management result its own block even when an earlier result in the same turn reported the same state.
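
For members where the block is optional, comparing the tab IDs before and after each call is one way to produce these reports. This is a minimal sketch; `StateReporter` and its parameters are hypothetical, and it assumes `tabs` is already in the `browser_state` entry format.

```python
import copy


class StateReporter:
    """Hypothetical helper: decide whether a non-tab-management result needs a block."""

    def __init__(self):
        self._last_sent = None

    def block_for(self, ids_before_call, tabs, failed):
        if failed:
            return None  # error results never carry browser_state

        # Only tabs that appeared during this call get a tab_opened entry.
        opened = [t["tab_id"] for t in tabs if t["tab_id"] not in ids_before_call]
        if tabs == self._last_sent and not opened:
            return None  # nothing changed since the last reported inventory

        self._last_sent = copy.deepcopy(tabs)
        block = {"type": "browser_state", "tabs": tabs}
        if opened:
            block["state_changes"] = [{"type": "tab_opened", "tab_id": i} for i in opened]
        return block
```

Because `ids_before_call` is captured at the start of each call, a tab opened during a failed call shows up in the next successful inventory without a `tab_opened` entry.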

### Report downloads

When a click or navigation starts a file download, report it in `state_changes` on the result of the call during which it occurred, correlated across results by a `download_id` you assign. Downloads run asynchronously and can span several results, so there are three event types:

| `type` | Fields | When to send |
| ----- | ----- | ----- |
| `download_started` | `download_id`, `url` | On the result of the call during which the download started. `url` is the final URL the file is served from, after redirects. |
| `download_completed` | `download_id`, `url`, `path?`, `size_bytes?` | On the result of whichever call is running when the download completes, which can be later than the call that started it. Include `path` only when another tool in the same environment (for example, the [bash tool](https://platform.claude.com/docs/en/agents-and-tools/tool-use/bash-tool) or `file_upload`) can read the file there; otherwise `download_id` is the download’s only identifier. |
| `download_failed` | `download_id`, `url`, `error?` | When the download fails or is canceled, with the reason in `error` if the browser provides one. |

The API renders each entry as one line of text for Claude, in the order the entries appear. It adds the lines after the result’s text, separated by a blank line, and before any Tab Context footer. Every kind of member result carries the lines, including `zoom` and tab-management results. A result with no `text` block gets them as a text block of its own. Each line gives the `download_id` and `url`, plus `path` and `size_bytes` (for `download_completed`) or `error` (for `download_failed`) when you send them. You don’t need to describe the download in your own text. The API wraps `url`, `path`, and `error` in double quotes and escapes double quotes and backslashes inside them, so don’t pre-escape these values.

For example, a click on “Download price list (CSV)” (`ref_8`) in the Pricing tab starts a download, so the click’s result carries a `download_started` entry with `download_id` `"dl-1"` and the file’s URL. The download finishes while a later `screenshot` call is running, so that result’s `content` holds the image, a text block such as `Screenshot captured.`, and this `browser_state` block reporting the completion under the same `download_id`:

```json
{
  "type": "browser_state",
  "tabs": [
    { "tab_id": "tab-1", "title": "Documentation", "url": "https://example.com/docs" },
    {
      "tab_id": "tab-2",
      "title": "Pricing",
      "url": "https://example.com/pricing",
      "active": true
    }
  ],
  "state_changes": [
    {
      "type": "download_completed",
      "download_id": "dl-1",
      "url": "https://example.com/pricing/price-list.csv",
      "path": "/home/user/downloads/price-list.csv",
      "size_bytes": 48213
    }
  ]
}
```

Claude receives `Screenshot captured.` followed by a blank line and a line like this:

```text wrap
Download completed with download_id: dl-1, URL: "https://example.com/pricing/price-list.csv". Saved to "/home/user/downloads/price-list.csv". Size: 48213 bytes.
```

Download reports follow these rules:

* Send at most one entry for each `download_id` in a single block, so a download that starts and finishes during the same call reports only `download_completed`.
* Never send `state_changes` on an `is_error: true` result; report a download event that occurred during a failed call on the next successful result.
* `state_changes` isn’t an inventory of downloads in progress; report each event once.
* Each entry carries only the fields its `type` declares. `size_bytes` is a non-negative integer, `download_id` is non-empty, and `download_id`, `url`, `path`, and `error` are each at most 4,096 characters with no control characters or Unicode line or paragraph separators. The `url` comes from the remote server and often carries signed query-string credentials after redirects, so strip query parameters you don’t want in Claude’s context and sanitize it before reporting it or using it in a filesystem path.
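
A queue of unreported events keyed by `download_id` satisfies most of these rules at once. The sketch below assumes your automation layer calls the three event methods as downloads progress; `DownloadReporter` is a hypothetical name, and dropping the entire query string is a deliberately blunt choice.

```python
from urllib.parse import urlsplit


def strip_query(url):
    """Drop the query and fragment, which can carry signed credentials."""
    return urlsplit(url)._replace(query="", fragment="").geturl()


class DownloadReporter:
    """Hypothetical queue holding the latest unreported event per download_id."""

    def __init__(self):
        self._pending = {}

    def _queue(self, kind, download_id, url, **optional):
        entry = {"type": kind, "download_id": download_id, "url": strip_query(url)}
        # Include optional fields only when they have a value.
        entry.update({k: v for k, v in optional.items() if v is not None})
        # A later event replaces an unreported earlier one for the same download.
        self._pending[download_id] = entry

    def started(self, download_id, url):
        self._queue("download_started", download_id, url)

    def completed(self, download_id, url, path=None, size_bytes=None):
        self._queue("download_completed", download_id, url, path=path, size_bytes=size_bytes)

    def failed(self, download_id, url, error=None):
        self._queue("download_failed", download_id, url, error=error)

    def drain(self, is_error):
        """Return events for this result; hold them back when the call failed."""
        if is_error:
            return []
        changes = list(self._pending.values())
        self._pending.clear()  # each event is reported once
        return changes
```

When `drain` returns an empty list, omit `state_changes` rather than sending it. The length and character limits still need a separate check.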

## Handle errors

Report a failed call to Claude as an ordinary error result: `is_error: true`, text content that says what went wrong, `toolset_name` echoed, and no `browser_state` block.

### Return errors from your executor

Make error text specific, because Claude reads it and adapts. `Error: Navigation to https://example.com/status timed out after 30 seconds. The page may be unavailable.` gives Claude something to act on, whereas a bare `Error: navigation failed` doesn’t. Other common cases:

<AccordionGroup>
  <Accordion title="Refused navigation scheme">
    ```json
    {
      "type": "tool_result",
      "tool_use_id": "toolu_01LeUTyqkhRxBFq1QTG3pkwN",
      "toolset_name": "browser",
      "is_error": true,
      "content": "Error: Navigation refused. Only http and https URLs are allowed."
    }
    ```
  </Accordion>

  <Accordion title="Stale or unknown element reference">
    ```json
    {
      "type": "tool_result",
      "tool_use_id": "toolu_01D7FLrfh4GYq7yT1ULFeyMV",
      "toolset_name": "browser",
      "is_error": true,
      "content": "Error: ref_3 is stale or not found on the current page. Re-read the page to get fresh references."
    }
    ```
  </Accordion>

  <Accordion title="Disabled or unimplemented member">
    ```json
    {
      "type": "tool_result",
      "tool_use_id": "toolu_013h2Q55HcNwVyapSpy2s5ZG",
      "toolset_name": "browser",
      "is_error": true,
      "content": "Error: javascript_exec is not enabled in this environment."
    }
    ```
  </Accordion>

  <Accordion title="Skipped after an earlier failure in the turn">
    When the `left_click` on `ref_3` from [Batch actions](https://platform.claude.com/docs/en/agents-and-tools/tool-use/browser-use-tool#batch-actions) fails with the stale-reference error shown earlier, the `type` and `key` calls after it each get this result:

    ```json
    {
      "type": "tool_result",
      "tool_use_id": "toolu_01FkP8rTz6uYh2mNq4LsXw7v",
      "toolset_name": "browser",
      "is_error": true,
      "content": "Not executed: an earlier action in this turn failed."
    }
    ```
  </Accordion>
</AccordionGroup>
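
The skip-after-failure case can be sketched as a loop that answers every call but stops executing after the first error. `run_batch`, `execute`, and `BrowserActionError` are hypothetical names; `execute` is assumed to return content blocks or raise.

```python
class BrowserActionError(Exception):
    """Hypothetical exception your executor raises with a specific message."""


def run_batch(calls, execute):
    """Return one tool_result per call, skipping execution after the first failure."""
    results, failed = [], False
    for call in calls:
        result = {"type": "tool_result", "tool_use_id": call["id"], "toolset_name": "browser"}
        if failed:
            # Skipped calls still need a matching result.
            result["is_error"] = True
            result["content"] = "Not executed: an earlier action in this turn failed."
        else:
            try:
                result["content"] = execute(call)  # assumption: returns content blocks
            except BrowserActionError as exc:
                failed = True
                result["is_error"] = True
                result["content"] = f"Error: {exc}"
        results.append(result)
    return results
```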

### Request errors

The API validates the toolset entry and every member `tool_use` and `tool_result` block in the conversation. When one is malformed, the API returns an `invalid_request_error` before Claude runs. In the following table, the left column names what you sent.

| Request | Why it fails and what to do |
| ----- | ----- |
| An option or combination the toolset entry doesn’t accept, for example, a `name`, `strict: true`, `input_examples`, `defer_loading` on the entry itself, a `configs` key that isn’t a member name, a field other than `enabled` or `defer_loading` in a member’s `configs` value ([Configure the toolset](https://platform.claude.com/docs/en/agents-and-tools/tool-use/browser-use-tool#configure-the-toolset)), enabled members whose `defer_loading` values differ ([Configure the toolset](https://platform.claude.com/docs/en/agents-and-tools/tool-use/browser-use-tool#configure-the-toolset)), a `configs` that leaves no member enabled, a code execution caller in `allowed_callers`, the `fine-grained-tool-streaming-2025-05-14` beta header on the request, a `tool_choice` of type `tool` naming `browser` or a member, or a second browser toolset entry or another tool named `browser` | These aren’t supported on client toolsets. See [Client toolsets](https://platform.claude.com/docs/en/agents-and-tools/tool-use/tool-reference#client-toolsets) for each rule and its alternative. |
| A `tool_result` answering a member call without `"toolset_name": "browser"` or with a different value, or `toolset_name` on a result whose call wasn’t a member call | Echo `toolset_name` exactly on member results, and only on them. |
| A member `tool_use` from an earlier turn with no matching `tool_result` | Answer every member call, including the ones you didn’t run after a failure. |
| A content block other than `text`, `image`, or `browser_state` in a member result | Member results accept only those three block types. |
| A `browser_state` block that breaks a rule in [Track tabs with `browser_state`](https://platform.claude.com/docs/en/agents-and-tools/tool-use/browser-use-tool#track-tabs-and-page-state), for example, one on an `is_error: true` result or on a result that doesn’t answer a browser member call, more than one in a result, a non-empty `tabs` without exactly one `active: true` entry, a duplicate `tab_id`, an empty `state_changes` array, a `tab_opened` whose `tab_id` isn’t in `tabs`, two state changes for one `download_id` or a state-change field its `type` doesn’t declare ([Report downloads](https://platform.claude.com/docs/en/agents-and-tools/tool-use/browser-use-tool#report-downloads)), or a field over its limits | Fix the block. “Nothing to report” is expressed by omitting the block or the `state_changes` field, never by an empty value. |
| A successful `new_tab`, `switch_tab`, `close_tab`, or `list_tabs` result whose `content` isn’t exactly one `browser_state` block, or a `new_tab` result without exactly one `tab_opened` matching the active tab | The API renders these results from the block and needs it in that exact shape; see [Tab management results](https://platform.claude.com/docs/en/agents-and-tools/tool-use/browser-use-tool#tab-management-results). |
| An `image` in a result over your model’s [image size limits](https://platform.claude.com/docs/en/build-with-claude/vision#evaluate-image-size), or over the stricter per-image limit that applies once the request holds [more than 20 images](https://platform.claude.com/docs/en/build-with-claude/vision#request-limits), counting screenshots and `zoom` images in earlier results | The API doesn’t downscale toolset images. Resize screenshots before returning them ([Size screenshots to fit image limits](https://platform.claude.com/docs/en/agents-and-tools/tool-use/computer-use-tool#handle-coordinate-scaling-for-higher-resolutions)). |
| A `model` that doesn’t support `browser_toolset_20260801` | See [API support](https://platform.claude.com/docs/en/agents-and-tools/tool-use/browser-use-tool#availability-feature-support) for the supported models. |
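
Several of the result-shape rows can be checked locally before you send a request. The sketch below covers only some of them and isn’t the API’s validator; `result_problems` is a hypothetical name, and image sizes, field limits, and download entries are left out.

```python
TAB_MEMBERS = {"new_tab", "switch_tab", "close_tab", "list_tabs"}
ALLOWED_BLOCKS = {"text", "image", "browser_state"}


def result_problems(member, result):
    """Hypothetical preflight: list shape problems in one member tool_result."""
    problems = []
    if result.get("toolset_name") != "browser":
        problems.append("toolset_name must be 'browser'")

    content = result.get("content", [])
    blocks = [] if isinstance(content, str) else content  # string content has no blocks
    types = [b["type"] for b in blocks]
    states = [b for b in blocks if b["type"] == "browser_state"]

    if set(types) - ALLOWED_BLOCKS:
        problems.append("unsupported block type")
    if len(states) > 1:
        problems.append("more than one browser_state block")
    if result.get("is_error"):
        if states:
            problems.append("browser_state on an error result")
    elif member in TAB_MEMBERS and types != ["browser_state"]:
        problems.append("tab result must be exactly one browser_state block")

    for state in states:
        ids = [t["tab_id"] for t in state["tabs"]]
        active = [t["tab_id"] for t in state["tabs"] if t.get("active")]
        opened = [c["tab_id"] for c in state.get("state_changes", []) if c["type"] == "tab_opened"]
        if len(ids) != len(set(ids)):
            problems.append("duplicate tab_id")
        if ids and len(active) != 1:
            problems.append("exactly one tab must be active")
        if state.get("state_changes") == []:
            problems.append("empty state_changes")
        if set(opened) - set(ids):
            problems.append("tab_opened names a tab missing from tabs")
        # new_tab needs a single tab_opened entry that matches the active tab.
        if member == "new_tab" and (len(opened) != 1 or opened != active):
            problems.append("new_tab needs one tab_opened matching the active tab")
    return problems
```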

## Limitations

* **Whole-input streaming only:** When you stream, each member’s `input` arrives as one complete `input_json_delta` ([Client toolsets](https://platform.claude.com/docs/en/agents-and-tools/tool-use/tool-reference#client-toolsets)).
* **Element references are best-effort:** Highly dynamic pages (virtualized lists, canvas-rendered interfaces, pages that re-render on scroll) might not expose stable references, and Claude falls back to screenshots and coordinate clicks there.
* **`read_console` and `read_network` depend on your browser automation:** They report only what it can capture, and only from the moment it attached to a tab.
* **General agent limitations apply:** Latency, vision accuracy, and prompt-injection risks carry over from computer use (see the computer use tool’s [Limitations](https://platform.claude.com/docs/en/agents-and-tools/tool-use/computer-use-tool#understand-computer-use-limitations)), and its guidance under [Optimize model performance with prompting](https://platform.claude.com/docs/en/agents-and-tools/tool-use/computer-use-tool#optimize-model-performance-with-prompting), [Manage screenshot history](https://platform.claude.com/docs/en/agents-and-tools/tool-use/computer-use-tool#manage-screenshot-history), and [Follow implementation best practices](https://platform.claude.com/docs/en/agents-and-tools/tool-use/computer-use-tool#follow-implementation-best-practices) (action delays, action validation, and logging) applies to browser executors too.
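
Whole-input streaming usually needs no special handling: a loop that joins `input_json_delta` fragments and parses them when the block stops works whether the input arrives in one piece or several. This sketch assumes events are plain dictionaries in the Messages streaming format; `collect_tool_inputs` is a hypothetical name.

```python
import json


def collect_tool_inputs(events):
    """Hypothetical helper: map each content block index to its parsed tool input."""
    fragments, inputs = {}, {}
    for event in events:
        if event["type"] == "content_block_delta" and event["delta"]["type"] == "input_json_delta":
            # Browser members send one fragment; other tools can send several.
            fragments.setdefault(event["index"], []).append(event["delta"]["partial_json"])
        elif event["type"] == "content_block_stop" and event["index"] in fragments:
            raw = "".join(fragments.pop(event["index"]))
            inputs[event["index"]] = json.loads(raw or "{}")  # treat empty as no input
    return inputs
```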

## Pricing and data retention

Browser use follows the standard [tool use pricing in the tool use overview](https://platform.claude.com/docs/en/agents-and-tools/tool-use/overview#pricing). When using the browser use tool:

**Toolset definition overhead:** Declaring `browser_toolset_20260801` with its default members adds about 6,600 input tokens to a request: about 6,670 on Claude Sonnet 5 and about 6,610 on the other supported models. These tokens cover the member tool definitions and the tool use system prompt. Enabling all four optional members adds about 880 tokens, and disabling members with `configs` reduces the count. The response `usage` reports the exact count for a request, and you can estimate it in advance with the [token counting endpoint](https://platform.claude.com/docs/en/build-with-claude/token-counting).
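
For rough budgeting, those figures combine as in the sketch below. `estimate_overhead` is a hypothetical helper, it assumes no default members are disabled, and the result is approximate.

```python
def estimate_overhead(model, all_optional_enabled=False):
    """Hypothetical estimate of toolset definition overhead, in input tokens."""
    # Approximate figures; assumes every default member stays enabled.
    base = 6_670 if model == "claude-sonnet-5" else 6_610
    return base + (880 if all_optional_enabled else 0)


print(estimate_overhead("claude-sonnet-5", all_optional_enabled=True))  # 7550
```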

**Additional token consumption:**

* Screenshot and zoom images returned in tool results, billed as image input (see [Resolution and token cost](https://platform.claude.com/docs/en/build-with-claude/vision#evaluate-image-size))
* Text tool results returned to Claude, such as accessibility trees, page text, and console or network entries

<Note>
  If you also use the computer use tool, bash tool, text editor tool, or your own tools alongside browser use, those tools have their own token costs as documented on their respective pages.
</Note>

The browser session, downloads, and uploaded files stay in your environment; the screenshots, page text, and tab state you return are part of your API request content and follow the standard retention policy, or your ZDR arrangement if you have one. The browser use tool is ZDR eligible; see [API and data retention](https://platform.claude.com/docs/en/manage-claude/api-and-data-retention) for retention periods and eligibility across features.

## Next steps

<CardGroup cols={2}>
  <Card title="Browser and computer use with the SDK toolsets" icon="code" href="https://platform.claude.com/docs/en/agents-and-tools/tool-use/browser-use-sdk">
    Start from a partner’s driver, or write your own in Python or TypeScript. The SDK runs the loop and the checks you configure.
  </Card>

  <Card title="Example browser driver" icon="github-logo" href="https://github.com/anthropics/claude-quickstarts/tree/main/browser-toolset">
    Read a minimal Python and TypeScript driver for the SDK’s browser toolset. It controls Chromium through the Chrome DevTools Protocol and isn’t production code.
  </Card>

  <Card title="Computer use tool" icon="computer" href="https://platform.claude.com/docs/en/agents-and-tools/tool-use/computer-use-tool">
    Give Claude control of a full desktop when the task leaves the browser; its implementation guidance applies to browser executors too.
  </Card>

  <Card title="Handle tool calls" icon="wrench" href="https://platform.claude.com/docs/en/agents-and-tools/tool-use/handle-tool-calls">
    Format `tool_result` blocks, return images and errors, and continue the conversation.
  </Card>

  <Card title="Tool reference" icon="book" href="https://platform.claude.com/docs/en/agents-and-tools/tool-use/tool-reference">
    Browse client toolsets and every other Anthropic-provided tool, with their versions and parameters.
  </Card>
</CardGroup>

## Availability

The browser use tool is available on select models and is eligible for zero data retention.

### API support

* **[Managed Agents](https://platform.claude.com/docs/en/managed-agents/overview)**: Not available.

#### Claude API, [Claude Models on Google Cloud (Anthropic managed)](https://platform.claude.com/docs/en/build-with-claude/claude-models-on-google-cloud/anthropic-managed), [Claude Models on Google Cloud (Google managed)](https://platform.claude.com/docs/en/build-with-claude/claude-models-on-google-cloud/google-managed), [Microsoft Foundry (hosted on Anthropic)](https://platform.claude.com/docs/en/build-with-claude/claude-in-microsoft-foundry)

| API | Status | Models |
| ----- | ----- | ----- |
| [Messages API](https://platform.claude.com/docs/en/build-with-claude/working-with-messages) | Available | [Claude Fable 5.2](https://platform.claude.com/docs/en/models/fable-5-2/overview), [Claude Mythos 5.2](https://platform.claude.com/docs/en/models/mythos-5-2/overview), [Claude Fable 5.1](https://platform.claude.com/docs/en/models/fable-5-1/overview), [Claude Mythos 5.1](https://platform.claude.com/docs/en/models/mythos-5-1/overview), [Claude Fable 5](https://platform.claude.com/docs/en/models/fable-5/overview), [Claude Mythos 5](https://platform.claude.com/docs/en/models/mythos-5/overview), [Claude Opus 5.6](https://platform.claude.com/docs/en/models/opus-5-6/overview), [Claude Opus 5.5](https://platform.claude.com/docs/en/models/opus-5-5/overview), [Claude Opus 5](https://platform.claude.com/docs/en/models/opus-5/overview), [Claude Opus 4.8](https://platform.claude.com/docs/en/models/opus-4-8/overview), [Claude Sonnet 5.6](https://platform.claude.com/docs/en/models/sonnet-5-6/overview), [Claude Sonnet 5.5](https://platform.claude.com/docs/en/models/sonnet-5-5/overview), [Claude Sonnet 5](https://platform.claude.com/docs/en/models/sonnet-5/overview), [Claude Haiku 5.5](https://platform.claude.com/docs/en/models/haiku-5-5/overview) |

#### [Amazon Bedrock](https://platform.claude.com/docs/en/build-with-claude/claude-in-amazon-bedrock)

| API | Status | Models |
| ----- | ----- | ----- |
| [Messages API](https://platform.claude.com/docs/en/build-with-claude/working-with-messages) | Available | Claude Fable 5.1, Claude Mythos 5.1, Claude Fable 5, Claude Mythos 5, Claude Opus 5.5, Claude Opus 5, Claude Opus 4.8, Claude Sonnet 5.5, Claude Sonnet 5, Claude Haiku 5.5 |

#### [Amazon Bedrock (bedrock-runtime)](https://platform.claude.com/docs/en/build-with-claude/claude-on-amazon-bedrock-legacy)

| API | Status | Models |
| ----- | ----- | ----- |
| [Messages API](https://platform.claude.com/docs/en/build-with-claude/working-with-messages) | Available | Claude Fable 5.2, Claude Mythos 5.2, Claude Fable 5.1, Claude Mythos 5.1, Claude Fable 5, Claude Opus 5.6, Claude Opus 5.5, Claude Opus 5, Claude Opus 4.8, Claude Sonnet 5.6, Claude Sonnet 5.5, Claude Sonnet 5, Claude Haiku 5.5 |

#### [Claude Platform on AWS](https://platform.claude.com/docs/en/build-with-claude/claude-platform-on-aws)

| API | Status | Models |
| ----- | ----- | ----- |
| [Messages API](https://platform.claude.com/docs/en/build-with-claude/working-with-messages) | Available | Claude Fable 5.2, Claude Fable 5.1, Claude Fable 5, Claude Opus 5.6, Claude Opus 5.5, Claude Opus 5, Claude Opus 4.8, Claude Sonnet 5.6, Claude Sonnet 5.5, Claude Sonnet 5, Claude Haiku 5.5 |

#### [Microsoft Foundry (hosted on Azure)](https://platform.claude.com/docs/en/build-with-claude/claude-in-microsoft-foundry)

| API | Status | Models |
| ----- | ----- | ----- |
| [Messages API](https://platform.claude.com/docs/en/build-with-claude/working-with-messages) | Available | Claude Opus 5.5, Claude Opus 5, Claude Opus 4.8, Claude Sonnet 5.6, Claude Sonnet 5.5, Claude Sonnet 5, Claude Haiku 5.5 |
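
Model availability differs by platform, so an application that deploys to more than one platform might check support before it adds the toolset to a request. The following is a minimal sketch that transcribes the tables above. The platform keys and the `supports_browser_tool` helper are hypothetical, and the models are listed by display name rather than by API model ID.

```python
# Display names copied from the compatibility tables (not API model IDs).
ALL_MODELS = frozenset({
    "Fable 5.2", "Mythos 5.2", "Fable 5.1", "Mythos 5.1", "Fable 5", "Mythos 5",
    "Opus 5.6", "Opus 5.5", "Opus 5", "Opus 4.8",
    "Sonnet 5.6", "Sonnet 5.5", "Sonnet 5", "Haiku 5.5",
})

# Hypothetical platform keys, each mapped to the models its table leaves out.
NOT_LISTED = {
    "claude-api": set(),
    "google-cloud-anthropic-managed": set(),
    "google-cloud-google-managed": set(),
    "foundry-anthropic-hosted": set(),
    "bedrock": {"Fable 5.2", "Mythos 5.2", "Opus 5.6", "Sonnet 5.6"},
    "bedrock-runtime": {"Mythos 5"},
    "claude-platform-aws": {"Mythos 5.2", "Mythos 5.1", "Mythos 5"},
    "foundry-azure-hosted": {
        "Fable 5.2", "Fable 5.1", "Fable 5",
        "Mythos 5.2", "Mythos 5.1", "Mythos 5", "Opus 5.6",
    },
}


def supports_browser_tool(platform: str, model: str) -> bool:
    """Hypothetical helper: True if the platform's table lists the model."""
    return model in ALL_MODELS and model not in NOT_LISTED[platform]


# Models that every platform table lists.
portable = sorted(
    model
    for model in ALL_MODELS
    if all(supports_browser_tool(platform, model) for platform in NOT_LISTED)
)
print(portable)
# ['Haiku 5.5', 'Opus 4.8', 'Opus 5', 'Opus 5.5', 'Sonnet 5', 'Sonnet 5.5']
```

A hard-coded copy like this can go stale as availability changes, so treat the tables as the source of truth.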

### Data handling

For eligibility across features, see the [data handling overview](https://platform.claude.com/docs/en/manage-claude/api-and-data-retention#feature-eligibility).

| Item | Zero data retention | HIPAA |
| ----- | ----- | ----- |
| Status | Eligible (restrictions apply to [Covered Models](https://platform.claude.com/docs/en/manage-claude/api-and-data-retention#model-specific-data-retention-requirements)) | Not eligible |
| Details | Client-side tool. Anthropic does not run browser actions or retain page content beyond standard API handling. [Learn more](https://platform.claude.com/docs/en/agents-and-tools/tool-use/browser-use-tool#data-retention) | Not covered under HIPAA readiness; requests that include the browser use tool are not blocked. |

Applicable endpoints:

* `/v1/messages` with the `browser` toolset (`browser_toolset_20260801`)
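
Because requests that include the tool are not blocked even though HIPAA readiness does not cover them, an application with that requirement may want to run its own check before sending. In this minimal sketch, the toolset is declared as a `tools` entry whose `type` is `browser_toolset_20260801`. The `uses_browser_toolset` and `check_request` helpers, the `hipaa_workload` flag, and the sample request values are hypothetical.

```python
def uses_browser_toolset(body: dict) -> bool:
    """Hypothetical helper: True if any tools entry is the browser toolset."""
    return any(
        tool.get("type") == "browser_toolset_20260801"
        for tool in body.get("tools", [])
    )


def check_request(body: dict, hipaa_workload: bool) -> dict:
    """Hypothetical guard: reject browser use in HIPAA workloads, else return the body."""
    if hipaa_workload and uses_browser_toolset(body):
        raise ValueError("browser use tool is not covered under HIPAA readiness")
    return body


# Sample /v1/messages body; max_tokens and the prompt are placeholder values.
request_body = {
    "model": "claude-opus-5-5",
    "max_tokens": 1024,
    "tools": [{"type": "browser_toolset_20260801"}],
    "messages": [{"role": "user", "content": "Summarize the open page."}],
}

# Passes through unchanged for a workload without the HIPAA requirement.
checked = check_request(request_body, hipaa_workload=False)
```

Calling `check_request(request_body, hipaa_workload=True)` raises `ValueError` before any request reaches the endpoint.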