---
title: Code execution tool
url: https://platform.claude.com/docs/en/agents-and-tools/tool-use/code-execution-tool
description: Run Python and Bash code in a sandboxed container to analyze data, generate files, and iterate on solutions.
featureMetadata:
  status: stable
  zdr:
    eligibility: not-eligible
    note: Container data retained up to 30 days.
  supportedModels:
    - claude-fable-5-2
    - claude-mythos-5-2
    - claude-fable-5-1
    - claude-mythos-5-1
    - claude-fable-5
    - claude-mythos-5
    - claude-mythos-preview
    - claude-opus-5-6
    - claude-opus-5-5
    - claude-opus-5
    - claude-sonnet-5-6
    - claude-sonnet-5-5
    - claude-sonnet-5
    - claude-haiku-5-5
    - claude-haiku-4-5-20251001
    - claude-opus-4-8
    - claude-opus-4-7
    - claude-opus-4-6
    - claude-sonnet-4-6
    - claude-opus-4-5-20251101
  supportedPlatforms:
    Claude API: stable
    Claude Platform on AWS: stable
    Claude Models on Google Cloud (Anthropic managed): stable
    Microsoft Foundry (hosted on Anthropic): stable
  details:
    - Every supported model accepts all three [tool versions](https://platform.claude.com/docs/en/agents-and-tools/tool-use/code-execution-tool#tool-versions). On Claude Haiku 4.5, programmatic tool calling and REPL state persistence aren't available, so the newer versions behave like `code_execution_20250825` there.
---

The code execution tool lets Claude run Bash commands and create, view, and edit files (including code) in a secure, sandboxed environment. With it, Claude can analyze data, create visualizations, perform complex calculations, run system commands, and process uploaded files directly within the API conversation.

**Code execution is free when used with web search or web fetch (`web_search_20260209`, `web_fetch_20260209`, or later).** When one of those tools is in your request, code execution in that request adds no charges beyond standard token costs. This covers both the code execution behind dynamic filtering and any code Claude runs directly. Standard code execution pricing applies when neither tool is included.
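
As a minimal sketch of this pricing rule, the following checks a request’s `tools` list for a qualifying web tool. The helper `code_execution_is_free` is hypothetical (not part of any SDK), and it assumes that “or later” means the date suffix in the tool type is `20260209` or greater. The `web_search` value for `name` is also an assumption.

```python
import re

# Assumption: "or later" is decided by comparing the YYYYMMDD suffix of the type.
FREE_SINCE = 20260209
WEB_TOOL = re.compile(r"(?:web_search|web_fetch)_(\d{8})")


def code_execution_is_free(tools: list[dict]) -> bool:
    """Hypothetical helper: True if a qualifying web tool is in the request."""
    for tool in tools:
        match = WEB_TOOL.fullmatch(tool.get("type", ""))
        if match and int(match.group(1)) >= FREE_SINCE:
            return True
    return False


tools = [
    {"type": "web_search_20260209", "name": "web_search"},  # name is assumed
    {"type": "code_execution_20260120", "name": "code_execution"},
]
print(code_execution_is_free(tools))  # True
```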

Code execution also powers dynamic filtering in the [web search](https://platform.claude.com/docs/en/agents-and-tools/tool-use/web-search-tool) and [web fetch](https://platform.claude.com/docs/en/agents-and-tools/tool-use/web-fetch-tool) tools: Claude filters results inside the code execution environment before they reach the context window. When dynamic filtering runs, the API automatically provisions the code execution it needs, so you don’t have to add the code execution tool to your request for filtering.

<Note>
  Use the [feedback form](https://forms.gle/LTAU6Xn2puCJMi1n6) to share your feedback on this feature.
</Note>

## Tool versions

The code execution tool has three current versions, and every [supported model](https://platform.claude.com/docs/en/agents-and-tools/tool-use/code-execution-tool#availability-feature-support) accepts all three. Each version builds on the previous one:

* `code_execution_20250825` supports Bash commands and file operations.
* `code_execution_20260120` adds REPL state persistence and [programmatic tool calling](https://platform.claude.com/docs/en/agents-and-tools/tool-use/programmatic-tool-calling) from within the sandbox. Claude Haiku 4.5 accepts the `code_execution_20260120` and `code_execution_20260521` tool types, but it doesn’t support programmatic tool calling or the REPL state persistence that depends on it, so on that model the newer versions behave like `code_execution_20250825`.
* `code_execution_20260521` uses the same runtime as `code_execution_20260120`. The difference is that its tool description tells Claude about the 90-second wall-clock limit on each Python cell in programmatic tool calling, so Claude can budget long-running cells. A cell that exceeds the limit returns a normal code execution result with a non-zero `return_code` and a `detection_timeout` status message in its output. This is separate from the `execution_time_exceeded` [error code](https://platform.claude.com/docs/en/agents-and-tools/tool-use/code-execution-tool#errors), which the API returns when a whole tool call exceeds the maximum execution time.
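
Because the two timeouts surface differently, it can help to tell them apart when you handle results. This is a minimal sketch: `classify_result` and the labels it returns are hypothetical, and the `error_code`, `stdout`, and `stderr` field names are assumptions about the result’s JSON shape.

```python
def classify_result(content: dict) -> str:
    """Hypothetical helper: label the inner content of a tool result block."""
    # Assumption: tool-level failures carry an "error_code" field.
    error_code = content.get("error_code")
    if error_code == "execution_time_exceeded":
        return "tool_call_timeout"
    if error_code is not None:
        return "tool_error"

    # A cell timeout is a normal result: non-zero return_code plus a status message.
    # Assumption: that message appears in "stdout" or "stderr".
    if content.get("return_code", 0) != 0:
        output = content.get("stdout", "") + content.get("stderr", "")
        return "cell_timeout" if "detection_timeout" in output else "nonzero_exit"
    return "ok"


# Illustrative inputs, not captured API output.
print(classify_result({"return_code": 1, "stderr": "detection_timeout"}))  # cell_timeout
print(classify_result({"error_code": "execution_time_exceeded"}))  # tool_call_timeout
```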

For [Claude Mythos Preview](https://anthropic.com/glasswing), code execution is supported on the Claude API and Microsoft Foundry.

None of the three tool versions requires an `anthropic-beta` header. The legacy code execution beta headers remain valid opt-ins.

The examples on this page use `code_execution_20250825`, which covers the Bash and file operations they demonstrate and behaves the same way on every supported model. Use `code_execution_20260120` or later when you need programmatic tool calling or REPL state persistence. The current [web search](https://platform.claude.com/docs/en/agents-and-tools/tool-use/web-search-tool) and [web fetch](https://platform.claude.com/docs/en/agents-and-tools/tool-use/web-fetch-tool) tools (`web_search_20260209`, `web_fetch_20260209`, and later) require `code_execution_20260120` or later as their code execution version.
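
One way to encode that choice is sketched here. The function `choose_code_execution_tool` and its parameters are hypothetical, and picking `code_execution_20260521` for the “`code_execution_20260120` or later” case is a choice made for this example, not a requirement.

```python
def choose_code_execution_tool(
    programmatic_tool_calling: bool = False,
    repl_state: bool = False,
    current_web_tools: bool = False,
) -> dict:
    """Hypothetical helper: build the tool entry for a request's `tools` list."""
    if programmatic_tool_calling or repl_state or current_web_tools:
        # Any of these needs code_execution_20260120 or later; this sketch
        # chooses the newest of the three current versions.
        version = "code_execution_20260521"
    else:
        # Bash commands and file operations only.
        version = "code_execution_20250825"
    return {"type": version, "name": "code_execution"}


print(choose_code_execution_tool()["type"])  # code_execution_20250825
print(choose_code_execution_tool(repl_state=True)["type"])  # code_execution_20260521
```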

Older tool versions aren’t guaranteed to stay compatible with newer models. When you adopt a new model, check [Tool versions](https://platform.claude.com/docs/en/agents-and-tools/tool-use/code-execution-tool#tool-versions) and [API support](https://platform.claude.com/docs/en/agents-and-tools/tool-use/code-execution-tool#availability-feature-support), and prefer the newest tool version your integration supports.

To check whether a model accepts the code execution tool before you send a request, read its `capabilities.server_tools.code_execution.supported` value from the Models API. Don’t use the top-level `capabilities.code_execution` value for this: that field reports whether code running in this tool can call your request’s other tools, as in programmatic tool calling. [Using the Models API](https://platform.claude.com/docs/en/models/overview#using-the-models-api) describes both fields.
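
A minimal sketch of that check, assuming you have already parsed one model’s Models API entry into a dictionary. The helper `accepts_code_execution` and the sample entry are hypothetical, and the shape shown for the top-level `capabilities.code_execution` value is an assumption.

```python
def accepts_code_execution(model_info: dict) -> bool:
    """Hypothetical helper: read capabilities.server_tools.code_execution.supported."""
    node = model_info
    for key in ("capabilities", "server_tools", "code_execution"):
        # Treat a missing or null level as "not supported" instead of raising.
        node = node.get(key) or {}
    return node.get("supported") is True


# Hypothetical entry in which the two fields disagree.
model_info = {
    "capabilities": {
        "code_execution": {"supported": False},  # assumed shape; not the field to read
        "server_tools": {"code_execution": {"supported": True}},
    }
}
print(accepts_code_execution(model_info))  # True
```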

<Note>
  If you’re using `code_execution_20250522` (Python only), see [Upgrade to latest tool version](https://platform.claude.com/docs/en/agents-and-tools/tool-use/code-execution-tool#upgrade-to-latest-tool-version) to migrate from it.
</Note>

## Quick start

This example asks Claude to calculate the mean and standard deviation of a list of numbers:

<CodeGroup>
  ```bash cURL
  curl --fail-with-body -sS https://api.anthropic.com/v1/messages \
    -H "x-api-key: $ANTHROPIC_API_KEY" \
    -H "anthropic-version: 2026-10-21" \
    -H "content-type: application/json" \
    -d '{
      "model": "claude-opus-5-6",
      "max_tokens": 4096,
      "messages": [
        {
          "role": "user",
          "content": "Use the code execution tool to calculate the mean and standard deviation of [1, 2, 3, 4, 5, 6, 7, 8, 9, 10]"
        }
      ],
      "tools": [
        {
          "type": "code_execution_20250825",
          "name": "code_execution"
        }
      ]
    }'
  ```

  ```bash CLI
  ant messages create \
    --model claude-opus-5-6 \
    --max-tokens 4096 \
    --message '{
      role: user,
      content: "Use the code execution tool to calculate the mean and standard
        deviation of [1, 2, 3, 4, 5, 6, 7, 8, 9, 10]"
    }' \
    --tool '{type: code_execution_20250825, name: code_execution}'
  ```

  ```python Python
  import anthropic

  client = anthropic.Anthropic()

  response = client.messages.create(
      model="claude-opus-5-6",
      max_tokens=4096,
      messages=[
          {
              "role": "user",
              "content": "Use the code execution tool to calculate the mean and standard deviation of [1, 2, 3, 4, 5, 6, 7, 8, 9, 10]",
          }
      ],
      tools=[{"type": "code_execution_20250825", "name": "code_execution"}],
  )

  print(response.to_json())
  ```

  ```typescript TypeScript
  import Anthropic from "@anthropic-ai/sdk";

  const client = new Anthropic();

  const response = await client.messages.create({
    model: "claude-opus-5-6",
    max_tokens: 4096,
    messages: [
      {
        role: "user",
        content:
          "Use the code execution tool to calculate the mean and standard deviation of [1, 2, 3, 4, 5, 6, 7, 8, 9, 10]"
      }
    ],
    tools: [{ type: "code_execution_20250825", name: "code_execution" }]
  });

  console.log(JSON.stringify(response));
  ```

  ```csharp C#
  AnthropicClient client = new();

  var message = await client.Messages.Create(new()
  {
      Model = Model.ClaudeOpus5_6,
      MaxTokens = 4096,
      Messages = [new UserMessageParam { Content = "Use the code execution tool to calculate the mean and standard deviation of [1, 2, 3, 4, 5, 6, 7, 8, 9, 10]" }],
      Tools = [new CodeExecutionTool20250825()]
  });

  Console.WriteLine(message);
  ```

  ```go Go
  package main

  import (
  	"context"
  	"fmt"
  	"log"

  	"github.com/anthropics/anthropic-sdk-go/v2"
  )

  func main() {
  	client := anthropic.NewClient()

  	response, err := client.Messages.New(context.Background(), anthropic.MessageNewParams{
  		Model:     anthropic.ModelClaudeOpus5_6,
  		MaxTokens: 4096,
  		Messages: []anthropic.MessageParam{
  			anthropic.NewUserMessage(anthropic.NewTextBlock("Use the code execution tool to calculate the mean and standard deviation of [1, 2, 3, 4, 5, 6, 7, 8, 9, 10]")),
  		},
  		Tools: []anthropic.ToolUnionParam{
  			{OfCodeExecutionTool20250825: &anthropic.CodeExecutionTool20250825Param{}},
  		},
  	})
  	if err != nil {
  		log.Fatal(err)
  	}
  	fmt.Println(response.RawJSON())
  }
  ```

  ```java Java
  AnthropicClient client = AnthropicOkHttpClient.fromEnv();

  MessageCreateParams params = MessageCreateParams.builder()
      .model(Model.CLAUDE_OPUS_5_6)
      .maxTokens(4096L)
      .addUserMessage("Use the code execution tool to calculate the mean and standard deviation of [1, 2, 3, 4, 5, 6, 7, 8, 9, 10]")
      .addTool(CodeExecutionTool20250825.builder().build())
      .build();

  Message response = client.messages().create(params);
  IO.println(ObjectMappers.jsonMapper().valueToTree(response));
  ```

  ```php PHP
  $client = new Client();

  $message = $client->messages->create(
      maxTokens: 4096,
      messages: [
          [
              'role' => 'user',
              'content' => 'Use the code execution tool to calculate the mean and standard deviation of [1, 2, 3, 4, 5, 6, 7, 8, 9, 10]',
          ],
      ],
      model: Model::CLAUDE_OPUS_5_6,
      tools: [new CodeExecutionTool20250825()],
  );

  echo json_encode($message, JSON_PRETTY_PRINT), PHP_EOL;
  ```

  ```ruby Ruby
  require "anthropic"

  client = Anthropic::Client.new

  message = client.messages.create(
    model: Anthropic::Model::CLAUDE_OPUS_5_6,
    max_tokens: 4096,
    messages: [
      {
        role: "user",
        content: "Use the code execution tool to calculate the mean and standard deviation of [1, 2, 3, 4, 5, 6, 7, 8, 9, 10]"
      }
    ],
    tools: [Anthropic::CodeExecutionTool20250825.new]
  )

  puts message.to_json
  ```

  ```rust Rust
  let client = Client::from_env()?;

  let prompt = "Use the code execution tool to calculate the mean and standard deviation of \
      [1, 2, 3, 4, 5, 6, 7, 8, 9, 10]";
  let question = MessageParam::user(prompt);
  let params = MessageCreateParams::builder()
      .model(Model::ClaudeOpus5_6)
      .max_tokens(4096)
      .messages([question])
      .add_tool(CodeExecutionTool20250825::new())
      .build();
  let response = client.messages().create(params).await?;
  println!("{}", serde_json::to_string_pretty(&response)?);
  ```
</CodeGroup>
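
To sanity-check the answer, you can compute the same statistics locally. This sketch is not the code Claude will necessarily write. The prompt doesn’t say which standard deviation to use, so the sketch computes both the population and the sample version, and Claude may report either one.

```python
import statistics

values = [1, 2, 3, 4, 5, 6, 7, 8, 9, 10]

mean = statistics.mean(values)
population_sd = statistics.pstdev(values)  # divides the squared deviations by n
sample_sd = statistics.stdev(values)  # divides the squared deviations by n - 1

print(f"mean={mean}")  # mean=5.5
print(f"population={population_sd:.4f}")  # population=2.8723
print(f"sample={sample_sd:.4f}")  # sample=3.0277
```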

The response interleaves `server_tool_use` blocks (the commands Claude ran) with their tool result blocks, followed by Claude’s text. The top level also includes a `container` object whose `id` you can [reuse across requests](https://platform.claude.com/docs/en/agents-and-tools/tool-use/code-execution-tool#container-reuse). See [Response format](https://platform.claude.com/docs/en/agents-and-tools/tool-use/code-execution-tool#response-format) for the block shapes.
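
The following sketch shows one way to walk that structure once the response JSON is parsed into a dictionary. The helper `summarize` and the sample response are hypothetical, and it assumes that each call has `id` and `input` fields and that each result points back to its call through `tool_use_id`.

```python
def summarize(response: dict) -> dict:
    """Hypothetical helper: pair calls with results, then collect text and container ID."""
    blocks = response["content"]
    # Assumption: result block types end in "_tool_result" and carry "tool_use_id".
    results = {
        b["tool_use_id"]: b["content"]
        for b in blocks
        if b["type"].endswith("_tool_result")
    }
    calls = [
        (b["input"], results.get(b["id"]))
        for b in blocks
        if b["type"] == "server_tool_use"
    ]
    text = "".join(b["text"] for b in blocks if b["type"] == "text")
    return {"calls": calls, "text": text, "container_id": response["container"]["id"]}


# Illustrative response with placeholder IDs, not captured API output.
response = {
    "container": {"id": "example-container"},
    "content": [
        {"type": "server_tool_use", "id": "call-1", "input": {"command": "echo 5.5"}},
        {
            "type": "bash_code_execution_tool_result",
            "tool_use_id": "call-1",
            "content": {"type": "bash_code_execution_result", "return_code": 0},
        },
        {"type": "text", "text": "The mean is 5.5."},
    ],
}
summary = summarize(response)
print(summary["text"])  # The mean is 5.5.
```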

## How code execution works

When you add the code execution tool to your API request:

1. Claude evaluates whether code execution would help answer your question.

2. The tool automatically provides Claude with the following capabilities:

   * **Bash commands:** Run shell commands for system operations
   * **File operations:** Create, view, and edit files directly, including writing code

3. Claude can use any combination of these capabilities in a single request.

4. All operations run in a secure, sandboxed container. The container has no internet access, so Claude can’t download packages at runtime: only the [pre-installed libraries](https://platform.claude.com/docs/en/agents-and-tools/tool-use/code-execution-tool#pre-installed-libraries) are available.

5. The API runs every command server-side and returns the results to Claude within the same request, so you never run the code or send back `tool_result` blocks for it yourself. The timing differs in one case: when Claude calls one of your client tools alongside code execution, the API returns the code execution call without its result. The result arrives in a later response, after you send back the `tool_result` blocks for your client tools.

6. Each request runs in a new container unless you pass an earlier response’s container ID back (see [Container reuse](https://platform.claude.com/docs/en/agents-and-tools/tool-use/code-execution-tool#container-reuse)).

7. Claude returns its answer along with any charts, calculations, or analysis it generated.
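
The client tool case in step 5 can be sketched as follows: answer only your own tools and leave the code execution call pending. The helper functions, the `lookup_order` tool, and the IDs are hypothetical, and the `tool_use` block type and the `id`, `name`, `input`, and `tool_use_id` fields are assumptions about the block shapes.

```python
def split_calls(content: list[dict]) -> tuple[list[dict], list[dict]]:
    """Hypothetical helper: return (server calls with no result yet, client calls)."""
    answered = {
        b["tool_use_id"] for b in content if b["type"].endswith("_tool_result")
    }
    pending = [
        b for b in content
        if b["type"] == "server_tool_use" and b["id"] not in answered
    ]
    # Assumption: client tool calls arrive as "tool_use" blocks.
    client_calls = [b for b in content if b["type"] == "tool_use"]
    return pending, client_calls


def client_results_message(client_calls: list[dict], handlers: dict) -> dict:
    """Hypothetical helper: run each client tool and wrap its output as a tool_result."""
    return {
        "role": "user",
        "content": [
            {
                "type": "tool_result",
                "tool_use_id": call["id"],
                "content": handlers[call["name"]](**call["input"]),
            }
            for call in client_calls
        ],
    }


# Illustrative content: one pending code execution call and one client tool call.
content = [
    {"type": "server_tool_use", "id": "call-1", "input": {"command": "ls"}},
    {"type": "tool_use", "id": "call-2", "name": "lookup_order", "input": {"order": 7}},
]
pending, client_calls = split_calls(content)
message = client_results_message(
    client_calls, {"lookup_order": lambda order: f"order {order} shipped"}
)
print(message["content"][0]["content"])  # order 7 shipped
```

The pending list is informational: nothing is sent back for those calls.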

The container has Python pre-installed. Claude writes Python with the file operations sub-tool and runs it with a Bash command. With `code_execution_20260120` or later and [programmatic tool calling](https://platform.claude.com/docs/en/agents-and-tools/tool-use/programmatic-tool-calling), the Python interpreter state (such as variable bindings) also persists across requests that reuse the container.
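
A minimal sketch of building a follow-up request that reuses the container, assuming the ID is passed back in a top-level `container` request field (check the Container reuse section for the exact parameter). The helper `follow_up_request` and the sample values are hypothetical.

```python
def follow_up_request(request: dict, response: dict, user_text: str) -> dict:
    """Hypothetical helper: continue the conversation in the same container."""
    return {
        **request,
        # Assumption: the request field that carries the ID is named "container".
        "container": response["container"]["id"],
        "messages": [
            *request["messages"],
            {"role": "assistant", "content": response["content"]},
            {"role": "user", "content": user_text},
        ],
    }


first = {
    "model": "claude-opus-5-6",
    "max_tokens": 4096,
    "messages": [{"role": "user", "content": "Write 42 to answer.txt"}],
    "tools": [{"type": "code_execution_20260120", "name": "code_execution"}],
}
# Illustrative response with a placeholder container ID.
first_response = {
    "container": {"id": "example-container"},
    "content": [{"type": "text", "text": "Done."}],
}
second = follow_up_request(first, first_response, "Now read answer.txt back")
print(second["container"])  # example-container
```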

### When Claude runs code

Claude runs code when the request benefits from computation or file handling:

* Non-trivial math (large numbers, many steps, precision-sensitive results)
* Data analysis, file parsing, or visualization
* Algorithm execution or simulation
* Explicit requests to “run,” “compute,” or “execute”

Claude answers directly without running code for:

* Simple arithmetic and well-known math facts
* Factual, conversational, or creative requests
* Simple unit conversions or translations

If you want Claude to run code for a borderline request, ask explicitly (for example, “run code to verify this”).

## Work with files

### Upload and analyze your own files

To analyze your own data files (such as CSV, Excel, or images), upload them through the Files API and reference them in your request.

The container’s Python environment can process many uploaded file types, including:

* CSV
* Excel (.xlsx, .xls)
* JSON
* XML
* Images (JPEG, PNG, GIF, WebP)
* Text files (.txt, .md, .py, and others)

#### Upload and analyze files

1. **Upload your file** using the [Files API](https://platform.claude.com/docs/en/build-with-claude/files).
2. **Reference the file** in your message using a `container_upload` content block.
3. **Include the code execution tool** in your API request.

<CodeGroup>
  ```bash cURL
  # First, upload a file and capture its ID from the response (requires jq)
  FILE_ID=$(curl --fail-with-body -sS https://api.anthropic.com/v1/files \
    -H "x-api-key: $ANTHROPIC_API_KEY" \
    -H "anthropic-version: 2026-10-21" \
    -F "file=@data.csv" | jq -r '.id')

  # Then use the file with code execution
  curl --fail-with-body -sS https://api.anthropic.com/v1/messages \
    -H "x-api-key: $ANTHROPIC_API_KEY" \
    -H "anthropic-version: 2026-10-21" \
    -H "content-type: application/json" \
    -d '{
      "model": "claude-opus-5-6",
      "max_tokens": 4096,
      "messages": [{
        "role": "user",
        "content": [
          {"type": "text", "text": "Analyze this CSV data"},
          {"type": "container_upload", "file_id": "'"$FILE_ID"'"}
        ]
      }],
      "tools": [{
        "type": "code_execution_20250825",
        "name": "code_execution"
      }]
    }'
  ```

  ```bash CLI
  # First, upload a file
  ant files upload --file ./data.csv

  # Then use the file with code execution: FILE_ID is the ID from the upload response
  ant messages create <<YAML
  model: claude-opus-5-6
  max_tokens: 4096
  messages:
    - role: user
      content:
        - type: text
          text: Analyze this CSV data
        - type: container_upload
          file_id: $FILE_ID
  tools:
    - type: code_execution_20250825
      name: code_execution
  YAML
  ```

  ```python Python
  from pathlib import Path

  import anthropic

  client = anthropic.Anthropic()

  # Upload a file
  file_object = client.files.upload(file=Path("data.csv"))

  # Use the file_id with code execution
  response = client.messages.create(
      model="claude-opus-5-6",
      max_tokens=4096,
      messages=[
          {
              "role": "user",
              "content": [
                  {"type": "text", "text": "Analyze this CSV data"},
                  {"type": "container_upload", "file_id": file_object.id},
              ],
          }
      ],
      tools=[{"type": "code_execution_20250825", "name": "code_execution"}],
  )

  print(response.to_json())
  ```

  ```typescript TypeScript
  import { createReadStream } from "node:fs";
  import Anthropic from "@anthropic-ai/sdk";
  // ...
  const client = new Anthropic();

  // Upload a file
  const fileObject = await client.files.upload({
    file: createReadStream("data.csv")
  });

  // Use the file_id with code execution
  const response = await client.messages.create({
    model: "claude-opus-5-6",
    max_tokens: 4096,
    messages: [
      {
        role: "user",
        content: [
          { type: "text", text: "Analyze this CSV data" },
          { type: "container_upload", file_id: fileObject.id }
        ]
      }
    ],
    tools: [
      {
        type: "code_execution_20250825",
        name: "code_execution"
      }
    ]
  });

  console.log(JSON.stringify(response));
  ```

  ```csharp C#
  AnthropicClient client = new();

  // Upload a file
  var fileObject = await client.Files.Upload(new FileUploadParams
  {
      File = File.OpenRead("data.csv")
  });

  // Use the file_id with code execution
  var parameters = new MessageCreateParams
  {
      Model = Model.ClaudeOpus5_6,
      MaxTokens = 4096,
      Messages = [
          new UserMessageParam
          {
              Content = new([
                  new TextBlockParam { Text = "Analyze this CSV data" },
                  new ContainerUploadBlockParam { FileID = fileObject.ID }
              ])
          }
      ],
      Tools = [new CodeExecutionTool20250825()]
  };

  var response = await client.Messages.Create(parameters);
  Console.WriteLine(response);
  ```

  ```go Go
  package main

  import (
  	"context"
  	"fmt"
  	"log"
  	"os"

  	"github.com/anthropics/anthropic-sdk-go/v2"
  )

  func main() {
  	ctx := context.Background()
  	client := anthropic.NewClient()

  	// Upload a file
  	file, err := os.Open("data.csv")
  	if err != nil {
  		log.Fatal(err)
  	}
  	defer file.Close()

  	fileObject, err := client.Files.Upload(ctx, anthropic.FileUploadParams{
  		File: file,
  	})
  	if err != nil {
  		log.Fatal(err)
  	}

  	// Use the file_id with code execution
  	response, err := client.Messages.New(ctx, anthropic.MessageNewParams{
  		Model:     anthropic.ModelClaudeOpus5_6,
  		MaxTokens: 4096,
  		Messages: []anthropic.MessageParam{
  			anthropic.NewUserMessage(
  				anthropic.NewTextBlock("Analyze this CSV data"),
  				anthropic.NewContainerUploadBlock(fileObject.ID),
  			),
  		},
  		Tools: []anthropic.ToolUnionParam{
  			{OfCodeExecutionTool20250825: &anthropic.CodeExecutionTool20250825Param{}},
  		},
  	})
  	if err != nil {
  		log.Fatal(err)
  	}

  	fmt.Println(response.RawJSON())
  }
  ```

  ```java Java
  AnthropicClient client = AnthropicOkHttpClient.fromEnv();

  // Upload a file
  FileMetadata fileObject = client.files().upload(
      FileUploadParams.builder()
          .file(Path.of("data.csv"))
          .build()
  );

  // Use the file_id with code execution
  Message response = client.messages().create(
      MessageCreateParams.builder()
          .model(Model.CLAUDE_OPUS_5_6)
          .maxTokens(4096L)
          .addUserMessageOfContentBlockParams(List.of(
              ContentBlockParam.ofText(TextBlockParam.builder()
                  .text("Analyze this CSV data")
                  .build()),
              ContentBlockParam.ofContainerUpload(ContainerUploadBlockParam.builder()
                  .fileId(fileObject.id())
                  .build())
          ))
          .addTool(CodeExecutionTool20250825.builder().build())
          .build()
  );

  IO.println(ObjectMappers.jsonMapper().valueToTree(response));
  ```

  ```php PHP
  $client = new Client();

  // Upload a file
  $fileObject = $client->files->upload(
      file: FileParam::fromResource(fopen('data.csv', 'r')),
  );

  // Use the file_id with code execution
  $response = $client->messages->create(
      model: Model::CLAUDE_OPUS_5_6,
      maxTokens: 4096,
      messages: [
          [
              'role' => 'user',
              'content' => [
                  TextBlockParam::with(text: 'Analyze this CSV data'),
                  ContainerUploadBlockParam::with(fileID: $fileObject->id),
              ],
          ],
      ],
      tools: [new CodeExecutionTool20250825()],
  );

  echo json_encode($response), PHP_EOL;
  ```

  ```ruby Ruby
  require "anthropic"
  require "pathname"

  client = Anthropic::Client.new

  # Upload a file
  file_object = client.files.upload(
    file: Pathname("data.csv")
  )

  # Use the file_id with code execution
  response = client.messages.create(
    model: Anthropic::Model::CLAUDE_OPUS_5_6,
    max_tokens: 4096,
    messages: [
      {
        role: "user",
        content: [
          { type: "text", text: "Analyze this CSV data" },
          { type: "container_upload", file_id: file_object.id }
        ]
      }
    ],
    tools: [
      Anthropic::CodeExecutionTool20250825.new
    ]
  )

  puts response.to_json
  ```

  ```rust Rust
  let client = Client::from_env()?;

  // Upload a file
  let upload = Upload::from_path("data.csv").await?;
  let file = client.files().upload(upload).await?;

  // Use the file_id with code execution
  let question = MessageParam::user([
      ContentBlockParam::text("Analyze this CSV data"),
      ContentBlockParam::container_upload(file.id),
  ]);
  let params = MessageCreateParams::builder()
      .model(Model::ClaudeOpus5_6)
      .max_tokens(4096)
      .messages([question])
      .add_tool(CodeExecutionTool20250825::new())
      .build();
  let response = client.messages().create(params).await?;
  println!("{}", serde_json::to_string_pretty(&response)?);
  ```
</CodeGroup>
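
The examples above reference a single file. As a sketch of extending the same message shape to several uploads, the hypothetical helper `upload_message` adds one `container_upload` block per file ID. It assumes that a message can carry more than one such block, and the IDs shown are placeholders.

```python
def upload_message(prompt: str, file_ids: list[str]) -> dict:
    """Hypothetical helper: a user message with a prompt and one block per file."""
    # Assumption: multiple container_upload blocks are accepted in one message.
    uploads = [{"type": "container_upload", "file_id": fid} for fid in file_ids]
    return {"role": "user", "content": [{"type": "text", "text": prompt}, *uploads]}


# Placeholder IDs; real ones come from the Files API upload responses.
message = upload_message("Compare these two CSV files", ["file-a", "file-b"])
print(len(message["content"]))  # 3
```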

### Retrieve generated files

When Claude saves files to its output directory during code execution (see [How generated files are captured](https://platform.claude.com/docs/en/agents-and-tools/tool-use/code-execution-tool#how-generated-files-are-captured)), each file’s ID appears in the code execution tool result, and you can download it with the [Files API](https://platform.claude.com/docs/en/build-with-claude/files):

<CodeGroup exclude="shell">
  <CodeGroupItem language="cURL">
    Downloading every generated file requires looping over the file IDs in the tool result, which is more logic than a single shell command can hold. Use the [Anthropic SDK](https://platform.claude.com/docs/en/cli-sdks-libraries/overview) for this.
  </CodeGroupItem>

  <CodeGroupItem language="CLI">
    Downloading every generated file requires looping over the file IDs in the tool result, which is more logic than a single shell command can hold. Use the [Anthropic SDK](https://platform.claude.com/docs/en/cli-sdks-libraries/overview) for this.
  </CodeGroupItem>

  ```python Python
  from anthropic import Anthropic
  from anthropic.types import Message

  client = Anthropic()

  # Request code execution that creates files
  response = client.messages.create(
      model="claude-opus-5-6",
      max_tokens=4096,
      messages=[
          {
              "role": "user",
              "content": "Create a matplotlib visualization and save it as output.png",
          }
      ],
      tools=[{"type": "code_execution_20250825", "name": "code_execution"}],
  )


  # Extract file IDs from the response
  def extract_file_ids(response: Message) -> list[str]:
      file_ids: list[str] = []
      for item in response.content:
          if item.type == "bash_code_execution_tool_result":
              content_item = item.content
              if content_item.type == "bash_code_execution_result":
                  for output_block in content_item.content:
                      file_ids.append(output_block.file_id)
      return file_ids


  # Download the created files
  for file_id in extract_file_ids(response):
      file_metadata = client.files.retrieve_metadata(file_id)
      file_content = client.files.download(file_id)
      file_content.write_to_file(file_metadata.filename)
      print(f"Downloaded: {file_metadata.filename}")
  ```

  ```typescript TypeScript
  import { writeFile } from "node:fs/promises";
  import Anthropic from "@anthropic-ai/sdk";

  const client = new Anthropic();

  // Request code execution that creates files
  const response = await client.messages.create({
    model: "claude-opus-5-6",
    max_tokens: 4096,
    messages: [
      {
        role: "user",
        content: "Create a matplotlib visualization and save it as output.png"
      }
    ],
    tools: [
      {
        type: "code_execution_20250825",
        name: "code_execution"
      }
    ]
  });

  // Extract the file IDs from the response and download each created file
  for (const block of response.content) {
    if (block.type === "bash_code_execution_tool_result") {
      const result = block.content;
      if (result.type === "bash_code_execution_result") {
        for (const outputBlock of result.content) {
          const [fileMetadata, fileResponse] = await Promise.all([
            client.files.retrieveMetadata(outputBlock.file_id),
            client.files.download(outputBlock.file_id)
          ]);
          await writeFile(fileMetadata.filename, await fileResponse.bytes());
          console.log(`Downloaded: ${fileMetadata.filename}`);
        }
      }
    }
  }
  ```

  ```csharp C#
  AnthropicClient client = new();

  var parameters = new MessageCreateParams
  {
      Model = Model.ClaudeOpus5_6,
      MaxTokens = 4096,
      Messages = [new UserMessageParam { Content = "Create a matplotlib visualization and save it as output.png" }],
      Tools = [new CodeExecutionTool20250825()]
  };

  var response = await client.Messages.Create(parameters);

  // Collect the file IDs from the tool results
  List<string> fileIds = [];
  foreach (var block in response.Content)
  {
      if (!block.TryPickBashCodeExecutionToolResult(out var toolResult))
          continue;
      if (!toolResult.Content.TryPickBashCodeExecutionResultBlock(out var result))
          continue;
      foreach (var output in result.Content)
      {
          fileIds.Add(output.FileID);
      }
  }

  // Download each created file
  foreach (var fileId in fileIds)
  {
      var fileMetadata = await client.Files.RetrieveMetadata(fileId);
      using var download = await client.Files.Download(fileId);
      var downloadStream = await download.ReadAsStream();
      await using var target = File.Create(fileMetadata.Filename);
      await downloadStream.CopyToAsync(target);
      Console.WriteLine($"Downloaded: {fileMetadata.Filename}");
  }
  ```

  ```go Go
  package main

  import (
  	"context"
  	"fmt"
  	"io"
  	"log"
  	"os"

  	"github.com/anthropics/anthropic-sdk-go/v2"
  )

  func main() {
  	client := anthropic.NewClient()
  	ctx := context.Background()

  	// Request code execution that creates files
  	response, err := client.Messages.New(ctx, anthropic.MessageNewParams{
  		Model:     anthropic.ModelClaudeOpus5_6,
  		MaxTokens: 4096,
  		Messages: []anthropic.MessageParam{
  			anthropic.NewUserMessage(anthropic.NewTextBlock("Create a matplotlib visualization and save it as output.png")),
  		},
  		Tools: []anthropic.ToolUnionParam{
  			{OfCodeExecutionTool20250825: &anthropic.CodeExecutionTool20250825Param{}},
  		},
  	})
  	if err != nil {
  		log.Fatal(err)
  	}

  	fileIDs := extractFileIDs(response)

  	// Download the created files
  	for _, fileID := range fileIDs {
  		fileMetadata, err := client.Files.GetMetadata(ctx, fileID, anthropic.FileGetMetadataParams{})
  		if err != nil {
  			log.Fatal(err)
  		}

  		fileContent, err := client.Files.Download(ctx, fileID, anthropic.FileDownloadParams{})
  		if err != nil {
  			log.Fatal(err)
  		}

  		outFile, err := os.Create(fileMetadata.Filename)
  		if err != nil {
  			log.Fatal(err)
  		}

  		_, err = io.Copy(outFile, fileContent.Body)
  		if err != nil {
  			log.Fatal(err)
  		}
  		outFile.Close()
  		fileContent.Body.Close()

  		fmt.Printf("Downloaded: %s\n", fileMetadata.Filename)
  	}
  }
  // ...

  func extractFileIDs(response *anthropic.Message) []string {
  	var fileIDs []string
  	for _, item := range response.Content {
  		switch variant := item.AsAny().(type) {
  		case anthropic.BashCodeExecutionToolResultBlock:
  			// Collect the file IDs from the tool result
  			for _, file := range variant.Content.Content {
  				if file.FileID != "" {
  					fileIDs = append(fileIDs, file.FileID)
  				}
  			}
  		}
  	}
  	return fileIDs
  }
  ```

  ```java Java
  void main() throws Exception {
      AnthropicClient client = AnthropicOkHttpClient.fromEnv();

      MessageCreateParams params = MessageCreateParams.builder()
          .model(Model.CLAUDE_OPUS_5_6)
          .maxTokens(4096L)
          .addUserMessage("Create a matplotlib visualization and save it as output.png")
          .addTool(CodeExecutionTool20250825.builder().build())
          .build();

      Message response = client.messages().create(params);

      List<String> fileIds = extractFileIds(response);

      for (String fileId : fileIds) {
          FileMetadata fileMetadata = client.files().retrieveMetadata(fileId);
          try (HttpResponse fileContent = client.files().download(fileId)) {
              Files.copy(
                  fileContent.body(),
                  Path.of(fileMetadata.filename()),
                  StandardCopyOption.REPLACE_EXISTING);
          }
          IO.println("Downloaded: " + fileMetadata.filename());
      }
  }

  List<String> extractFileIds(Message response) {
      List<String> fileIds = new ArrayList<>();
      // Collect the file IDs from the tool results
      for (ContentBlock item : response.content()) {
          item.bashCodeExecutionToolResult().ifPresent(toolResult -> {
              if (toolResult.content().isBashCodeExecutionResultBlock()) {
                  BashCodeExecutionResultBlock result =
                      toolResult.content().asBashCodeExecutionResultBlock();
                  for (BashCodeExecutionOutputBlock output : result.content()) {
                      fileIds.add(output.fileId());
                  }
              }
          });
      }
      return fileIds;
  }
  ```

  ```php PHP
  $client = new Client();

  // Request code execution that creates files
  $response = $client->messages->create(
      maxTokens: 4096,
      messages: [
          [
              'role' => 'user',
              'content' => 'Create a matplotlib visualization and save it as output.png',
          ],
      ],
      model: Model::CLAUDE_OPUS_5_6,
      tools: [new CodeExecutionTool20250825()],
  );

  /**
   * Extract file IDs from the response.
   *
   * @return list<string>
   */
  function extractFileIds(Message $response): array
  {
      $fileIds = [];
      foreach ($response->content as $block) {
          if ($block->type !== 'bash_code_execution_tool_result') {
              continue;
          }
          $resultBlock = $block->content;
          if ($resultBlock->type !== 'bash_code_execution_result') {
              continue;
          }
          foreach ($resultBlock->content as $outputBlock) {
              $fileIds[] = $outputBlock->fileID;
          }
      }
      return $fileIds;
  }

  // Download the created files
  foreach (extractFileIds($response) as $fileId) {
      $fileMetadata = $client->files->retrieveMetadata($fileId);
      $fileContent = $client->files->download($fileId);

      file_put_contents($fileMetadata->filename, $fileContent);
      echo "Downloaded: {$fileMetadata->filename}\n";
  }
  ```

  ```ruby Ruby
  require "anthropic"

  client = Anthropic::Client.new

  response = client.messages.create(
    model: Anthropic::Model::CLAUDE_OPUS_5_6,
    max_tokens: 4096,
    messages: [
      {
        role: "user",
        content: "Create a matplotlib visualization and save it as output.png"
      }
    ],
    tools: [
      {
        type: "code_execution_20250825",
        name: "code_execution"
      }
    ]
  )

  def extract_file_ids(response)
    file_ids = []
    response.content.each do |item|
      if item.type == :bash_code_execution_tool_result
        # Collect the file IDs from the tool result
        content_item = item.content
        if content_item[:type].to_s == "bash_code_execution_result"
          Array(content_item[:content]).each do |output_block|
            file_ids << output_block[:file_id]
          end
        end
      end
    end
    file_ids
  end

  extract_file_ids(response).each do |file_id|
    file_metadata = client.files.retrieve_metadata(file_id)
    file_content = client.files.download(file_id)

    File.open(file_metadata.filename, "wb") do |f|
      f.write(file_content.read)
    end

    puts "Downloaded: #{file_metadata.filename}"
  end
  ```

  ```rust Rust
  // Initialize the client
  let client = Client::from_env()?;

  // Request code execution that creates files
  let question =
      MessageParam::user("Create a matplotlib visualization and save it as output.png");
  let params = MessageCreateParams::builder()
      .model(Model::ClaudeOpus5_6)
      .max_tokens(4096)
      .messages([question])
      .add_tool(CodeExecutionTool20250825::new())
      .build();
  let response = client.messages().create(params).await?;

  // Extract file IDs from the response
  let file_ids: Vec<_> = response
      .content
      .iter()
      .filter_map(|block| match block {
          ContentBlock::BashCodeExecutionToolResult(block)
              if let BashCodeExecutionToolResultBlockContent::Result(result) = &block.content =>
          {
              Some(&result.content)
          }
          _ => None,
      })
      .flatten()
      .map(|output| &output.file_id)
      .collect();

  // Download the created files
  for file_id in file_ids {
      let metadata = client.files().retrieve_metadata(file_id).await?;
      let content = client.files().download(file_id).await?;
      content.save_to(&metadata.filename).await?;
      println!("Downloaded: {}", metadata.filename);
  }
  ```
</CodeGroup>

#### How generated files are captured

Each `bash_code_execution` call gets a new, empty directory, available to the command as `$OUTPUT_DIR`. When the command completes, the files at the top level of that directory are captured and returned as the `file_id` entries in the result’s `content` list. Files written anywhere else stay in the container and aren’t returned.

The tool description tells Claude to share files by copying them into `$OUTPUT_DIR`. If your application depends on receiving a file, prompt Claude to copy it into `$OUTPUT_DIR` and list the directory in the same command, so the `ls` output confirms the capture (Claude doesn’t receive the `content` list):

```bash
python /tmp/make_report.py && cp /tmp/report.pdf "$OUTPUT_DIR/" && ls "$OUTPUT_DIR"
```

A file Claude wrote elsewhere is still in the container, so you can [reuse the container](https://platform.claude.com/docs/en/agents-and-tools/tool-use/code-execution-tool#container-reuse) and ask Claude to copy it into `$OUTPUT_DIR`.
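
One way to automate this recovery is to check whether the response captured any files and, if it didn’t, build a follow-up request against the same container. The following minimal sketch assumes the response is a parsed JSON dictionary and that you know the file’s path inside the container. The helper names and the prompt wording are hypothetical.

```python
from typing import Optional


def captured_file_ids(response: dict) -> list[str]:
    """Hypothetical helper: collect file IDs captured from $OUTPUT_DIR."""
    file_ids = []
    for block in response.get("content", []):
        if block.get("type") != "bash_code_execution_tool_result":
            continue
        result = block["content"]
        # Error results have a different type and no file list
        if result.get("type") == "bash_code_execution_result":
            file_ids.extend(entry["file_id"] for entry in result["content"])
    return file_ids


def recovery_request(response: dict, path: str) -> Optional[dict]:
    """Hypothetical helper: request parameters that ask Claude to copy a missed file."""
    container = response.get("container")
    # Nothing to recover if files were captured or no container was started
    if captured_file_ids(response) or not container:
        return None
    # Assumption: illustrative prompt wording
    prompt = f"Copy {path} into $OUTPUT_DIR and list $OUTPUT_DIR in the same command."
    return {
        "container": container["id"],
        "model": "claude-opus-5-6",
        "max_tokens": 4096,
        "messages": [{"role": "user", "content": prompt}],
        "tools": [{"type": "code_execution_20250825", "name": "code_execution"}],
    }
```

This check only detects the case where no files were captured at all. To confirm that one specific file was captured, compare filenames from the Files API metadata instead.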

### Content Credentials on generated files

On the Claude API, supported image, video, and audio files that Claude produces in the code execution sandbox carry [C2PA](https://c2pa.org/) Content Credentials when you download them through the [Files API](https://platform.claude.com/docs/en/build-with-claude/files). [Supported formats](https://opensource.contentauthenticity.org/docs/sdk-repos/c2pa-python/docs/supported-formats/) include PNG, JPEG, GIF, WebP, TIFF, HEIC, AVIF, SVG, MP4, MOV, MP3, WAV, FLAC, and M4A. The credential is a cryptographically signed manifest embedded in the file’s metadata. It identifies Anthropic as the issuer, carries a timestamp, and records the action description “Claude provided this file at the request of a user and may have created or modified the file contents.”

Signing requires no changes to your requests or response handling, and the manifest records nothing about you, your organization, or your request. The file’s visible content is unchanged. The manifest adds a few kilobytes, so the downloaded file’s size and checksum differ from the file as it exists inside the container. Text files, PDFs, and office documents are not signed because they are not supported formats for signing. Files you upload are stored as-is, including any Content Credentials they already carry.
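
If your application compares a downloaded file against a checksum computed inside the container, that comparison is only meaningful for unsigned formats. The following sketch skips it for signed ones. The extension list maps the formats named above and might not be exhaustive, and the function name is hypothetical.

```python
import hashlib
from pathlib import Path
from typing import Optional

# Common file extensions for the formats that receive a manifest
SIGNED_SUFFIXES = {
    ".png", ".jpg", ".jpeg", ".gif", ".webp", ".tif", ".tiff", ".heic",
    ".avif", ".svg", ".mp4", ".mov", ".mp3", ".wav", ".flac", ".m4a",
}


def checksum_matches(
    filename: str, downloaded: bytes, container_sha256: str
) -> Optional[bool]:
    """Hypothetical helper: True or False for unsigned formats, None when not comparable."""
    if Path(filename).suffix.lower() in SIGNED_SUFFIXES:
        # The embedded manifest changes the bytes, so the hashes are expected to differ
        return None
    return hashlib.sha256(downloaded).hexdigest() == container_sha256.lower()
```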

To verify a credential, inspect the file with any C2PA-compatible tool, such as the open-source [c2patool command-line utility](https://github.com/contentauth/c2pa-rs). Re-encoding, format conversion, screenshots, and tools that strip metadata remove the credential, so a missing credential doesn’t mean a file wasn’t produced with Claude. For more on why a credential can be missing, see [How Claude marks AI-generated content](https://support.claude.com/en/articles/16266773-how-claude-marks-ai-generated-content).
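
The following sketch wraps that check for a downloaded file. It assumes `c2patool` is on your `PATH`, prints the manifest when given a file path, and exits with a non-zero status when it can’t read one; confirm this against the version you install. The function name is hypothetical.

```python
import shutil
import subprocess
from typing import Optional


def read_credential(path: str, tool: str = "c2patool") -> Optional[str]:
    """Hypothetical helper: return the tool's report for a file, or None if it fails."""
    if shutil.which(tool) is None:
        raise FileNotFoundError(f"{tool} is not on PATH")
    # Assumption: `c2patool <path>` writes the manifest report to stdout
    completed = subprocess.run([tool, path], capture_output=True, text=True)
    if completed.returncode != 0:
        # Assumption: a missing or unreadable manifest produces a non-zero exit
        return None
    return completed.stdout.strip()
```

Treat `None` as “no credential could be read” rather than as evidence about where the file came from.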

## Tool definition

The code execution tool requires no additional parameters:

```json JSON
{
  "type": "code_execution_20250825",
  "name": "code_execution"
}
```

Both fields take predefined values: `type` selects the tool version, and `name` must be `code_execution`.

When you provide this tool, Claude automatically gains access to two sub-tools:

* `bash_code_execution`: Run shell commands
* `text_editor_code_execution`: View, create, and edit files, including writing code

When Claude runs code, the response also includes a top-level `container` object with the container’s `id` and `expires_at` timestamp. Pass that ID back in the top-level `container` request parameter to keep using the same container. See [Container reuse](https://platform.claude.com/docs/en/agents-and-tools/tool-use/code-execution-tool#container-reuse).

## Response format

The code execution tool returns one of two types of results, depending on whether Claude ran a Bash command or a file operation:

### Bash command response

```json Output
{
  "type": "server_tool_use",
  "id": "srvtoolu_01B3C4D5E6F7G8H9I0J1K2L3",
  "name": "bash_code_execution",
  "input": {
    "command": "ls -la | head -5"
  }
},
{
  "type": "bash_code_execution_tool_result",
  "tool_use_id": "srvtoolu_01B3C4D5E6F7G8H9I0J1K2L3",
  "content": {
    "type": "bash_code_execution_result",
    "stdout": "total 24\ndrwxr-xr-x 2 user user 4096 Jan 1 12:00 .\ndrwxr-xr-x 3 user user 4096 Jan 1 11:00 ..\n-rw-r--r-- 1 user user  220 Jan 1 12:00 data.csv\n-rw-r--r-- 1 user user  180 Jan 1 12:00 config.json",
    "stderr": "",
    "return_code": 0,
    "content": []
  }
}
```

### File operation responses

**View file:**

```json Output
{
  "type": "server_tool_use",
  "id": "srvtoolu_01C4D5E6F7G8H9I0J1K2L3M4",
  "name": "text_editor_code_execution",
  "input": {
    "command": "view",
    "path": "config.json"
  }
},
{
  "type": "text_editor_code_execution_tool_result",
  "tool_use_id": "srvtoolu_01C4D5E6F7G8H9I0J1K2L3M4",
  "content": {
    "type": "text_editor_code_execution_view_result",
    "file_type": "text",
    "content": "{\n  \"setting\": \"value\",\n  \"debug\": true\n}",
    "num_lines": 4,
    "start_line": 1,
    "total_lines": 4
  }
}
```

**Create file:**

```json Output
{
  "type": "server_tool_use",
  "id": "srvtoolu_01D5E6F7G8H9I0J1K2L3M4N5",
  "name": "text_editor_code_execution",
  "input": {
    "command": "create",
    "path": "new_file.txt",
    "file_text": "Hello, World!"
  }
},
{
  "type": "text_editor_code_execution_tool_result",
  "tool_use_id": "srvtoolu_01D5E6F7G8H9I0J1K2L3M4N5",
  "content": {
    "type": "text_editor_code_execution_create_result",
    "is_file_update": false
  }
}
```

**Edit file (str\_replace):**

```json Output
{
  "type": "server_tool_use",
  "id": "srvtoolu_01E6F7G8H9I0J1K2L3M4N5O6",
  "name": "text_editor_code_execution",
  "input": {
    "command": "str_replace",
    "path": "config.json",
    "old_str": "\"debug\": true",
    "new_str": "\"debug\": false"
  }
},
{
  "type": "text_editor_code_execution_tool_result",
  "tool_use_id": "srvtoolu_01E6F7G8H9I0J1K2L3M4N5O6",
  "content": {
    "type": "text_editor_code_execution_str_replace_result",
    "old_start": 3,
    "old_lines": 1,
    "new_start": 3,
    "new_lines": 1,
    "lines": ["-  \"debug\": true", "+  \"debug\": false"]
  }
}
```

### Results

Bash command results (`bash_code_execution_result`) include:

* `stdout`: Text the command wrote to standard output.
* `stderr`: Text the command wrote to standard error, such as error messages when execution fails.
* `return_code`: 0 for success, non-zero for failure.
* `content`: A list with an entry for each file the command left in `$OUTPUT_DIR` (see [How generated files are captured](https://platform.claude.com/docs/en/agents-and-tools/tool-use/code-execution-tool#how-generated-files-are-captured)). Each entry carries the `file_id` you use to [retrieve the file](https://platform.claude.com/docs/en/agents-and-tools/tool-use/code-execution-tool#retrieve-generated-files) with the Files API.

File operation results have their own fields:

* **View** (`text_editor_code_execution_view_result`): `file_type`, `content`, `num_lines`, `start_line`, `total_lines`
* **Create** (`text_editor_code_execution_create_result`): `is_file_update` (whether the file already existed)
* **Edit** (`text_editor_code_execution_str_replace_result`): `old_start`, `old_lines`, `new_start`, `new_lines`, `lines` (diff format)
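
Because each result type has its own fields, parsing code usually branches on the inner `content.type`. The following minimal sketch turns a result block into a one-line log entry. It assumes the block is a parsed JSON dictionary. The function name and summary format are hypothetical.

```python
def summarize_result(block: dict) -> str:
    """Hypothetical helper: one-line summary of a code execution result block."""
    result = block["content"]
    kind = result["type"]

    if kind == "bash_code_execution_result":
        code = result["return_code"]
        status = "ok" if code == 0 else f"exit {code}"
        return f"bash: {status}, {len(result['content'])} file(s)"

    if kind == "text_editor_code_execution_view_result":
        # start_line, num_lines, and total_lines can be null
        if None in (result["start_line"], result["num_lines"], result["total_lines"]):
            return f"view: {result['file_type']} file"
        start = result["start_line"]
        end = start + result["num_lines"] - 1
        return f"view: lines {start}-{end} of {result['total_lines']}"

    if kind == "text_editor_code_execution_create_result":
        return "create: existing file" if result["is_file_update"] else "create: new file"

    if kind == "text_editor_code_execution_str_replace_result":
        # Diff lines start with "+" (added) or "-" (removed); lines can be null
        lines = result["lines"] or []
        added = sum(line.startswith("+") for line in lines)
        removed = sum(line.startswith("-") for line in lines)
        return f"edit: +{added} -{removed}"

    # Errors and unrecognized types fall through instead of raising
    return f"other: {kind}"
```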

### Errors

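When a tool call fails, the result block’s `content` holds an error object with an `error_code` instead of a result. Some codes apply to all tools, and others are specific to one sub-tool: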

**Common errors (all tools):**

```json Output
{
  "type": "bash_code_execution_tool_result",
  "tool_use_id": "srvtoolu_01VfmxgZ46TiHbmXgy928hQR",
  "content": {
    "type": "bash_code_execution_tool_result_error",
    "error_code": "unavailable"
  }
}
```

**Error codes by tool type:**

| Tool | Error code | Description |
| ----- | ----- | ----- |
| All tools | `unavailable` | The tool is temporarily unavailable |
| All tools | `execution_time_exceeded` | The tool call exceeded the maximum execution time |
| All tools | `invalid_tool_input` | Invalid parameters provided to the tool |
| All tools | `too_many_requests` | Rate limit exceeded for tool usage |
| `bash_code_execution` | `output_file_too_large` | Command output exceeded the maximum size |
| `text_editor_code_execution` | `file_not_found` | File doesn’t exist (for view/edit operations) |
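
These errors arrive inside the response content, so your code has to look for them. The following sketch collects them and flags the ones that might succeed on a later attempt. It assumes text editor errors use the same `error_code` field as the Bash example, and the choice of which codes count as transient is an assumption. The names are hypothetical.

```python
# Assumption: these codes describe temporary conditions worth retrying later
TRANSIENT_CODES = {"unavailable", "too_many_requests"}


def tool_errors(response: dict) -> list[dict]:
    """Hypothetical helper: list the failed code execution calls in a response."""
    errors = []
    for block in response.get("content", []):
        # Matches both the Bash and the text editor result blocks
        if not block.get("type", "").endswith("_code_execution_tool_result"):
            continue
        code = block["content"].get("error_code")
        if code is not None:
            errors.append({
                "tool_use_id": block["tool_use_id"],
                "error_code": code,
                "transient": code in TRANSIENT_CODES,
            })
    return errors
```

A command that runs and exits with a non-zero `return_code` is a normal result, so this helper doesn’t report it.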

An expired container can’t be reused: requests that reference it return an error instead of restoring it. Send the request again without the `container` parameter to get a new container.
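
The following sketch shows that fallback. The exact error shape isn’t specified here, so the check is left to a hypothetical `is_expired_error` predicate that you supply. `create` stands for any callable that sends a Messages API request, and the function name is also hypothetical.

```python
from typing import Any, Callable


def create_with_fallback(
    create: Callable[..., Any],
    params: dict,
    is_expired_error: Callable[[Exception], bool],  # Hypothetical predicate you supply
) -> Any:
    """Hypothetical helper: retry once without `container` if it has expired."""
    try:
        return create(**params)
    except Exception as error:
        # Re-raise anything unrelated to an expired container
        if "container" not in params or not is_expired_error(error):
            raise
        fresh = {key: value for key, value in params.items() if key != "container"}
        return create(**fresh)
```

The new container doesn’t have the old container’s files, so a prompt that depends on them needs to provide or recreate them.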

### `pause_turn` stop reason

The response might include a `pause_turn` stop reason, which indicates that the API paused a long-running turn. Pass the response back as-is in a subsequent request to [let Claude continue its turn](https://platform.claude.com/docs/en/agents-and-tools/tool-use/server-tools#the-server-side-loop-and-pause-turn).

Send the response’s container ID back with that request (see [Container reuse](https://platform.claude.com/docs/en/agents-and-tools/tool-use/code-execution-tool#container-reuse)). Without it, the request runs in a new container, and files from earlier in the turn are lost.
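
A minimal continuation loop might look like the following. It assumes `create` is a callable that sends a Messages API request and returns the parsed JSON response. The function name and the `max_continuations` cap are hypothetical.

```python
from typing import Callable


def run_until_done(
    create: Callable[..., dict], params: dict, max_continuations: int = 5
) -> tuple[dict, list]:
    """Hypothetical helper: continue a paused turn in the same container."""
    response = create(**params)
    container_id = params.get("container")
    messages = list(params["messages"])
    earlier_content: list = []

    for _ in range(max_continuations):
        if response["stop_reason"] != "pause_turn":
            break
        # Add the paused response as an assistant message, then continue
        earlier_content = earlier_content + response["content"]
        assistant = {"role": "assistant", "content": response["content"]}
        messages = [*messages, assistant]
        next_params = {**params, "messages": messages}

        # Send the container ID back so files from earlier in the turn survive
        if response.get("container"):
            container_id = response["container"]["id"]
        if container_id:
            next_params["container"] = container_id
        response = create(**next_params)

    # Return the last response and every block produced during the turn
    return response, earlier_content + response["content"]
```

If the cap is reached, the returned response still has `stop_reason` set to `pause_turn`, so check it before treating the turn as finished.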

## Containers

The code execution tool runs in a secure container designed for running code, with a focus on Python.

### Runtime environment

* **Python version:** 3.11
* **Operating system:** Linux-based container
* **Architecture:** x86\_64 (AMD64)

### Resource limits

* **Memory:** The container has 5 GiB of RAM.
* **Disk space:** The container has 5 GiB of workspace storage.
* **CPU:** The container has 1 CPU.
* **Execution time:** A tool call that runs past the maximum execution time returns an `execution_time_exceeded` [error](https://platform.claude.com/docs/en/agents-and-tools/tool-use/code-execution-tool#errors). With [programmatic tool calling](https://platform.claude.com/docs/en/agents-and-tools/tool-use/programmatic-tool-calling), each REPL cell also has a 90-second wall-clock limit.

### Networking and security

* **Internet access:** Completely disabled for security
* **External connections:** No outbound network requests allowed
* **Sandbox isolation:** Full isolation from the host system and other containers
* **File access:** Limited to the workspace directory
* **Workspace scoping:** Scoped to the request’s workspace, like the [Files API](https://platform.claude.com/docs/en/build-with-claude/files)
* **Expiration:** 30 days after creation

### Pre-installed libraries

The sandboxed Python environment includes these commonly used libraries:

* **Data science:** pandas, numpy, scipy, scikit-learn, statsmodels
* **Visualization:** matplotlib, seaborn
* **File processing:** pyarrow, openpyxl, xlsxwriter, xlrd, pillow, python-pptx, python-docx, pypdf, pdfplumber, pypdfium2, pdf2image, pdfkit, tabula-py, reportlab\[pycairo], img2pdf
* **Math and computing:** sympy, mpmath
* **Utilities:** tqdm, python-dateutil, pytz, joblib

The container also includes command-line tools such as unzip, unrar, 7zip, bc, rg (ripgrep), fd, and sqlite.

The container has no internet access, so Claude can’t download or install additional packages at runtime: only the pre-installed libraries are available.
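
If a task depends on a specific library or command, one option is to have Claude run a quick check in the container before starting the work. The following sketch uses only the standard library. The function name and the example dependency list are hypothetical.

```python
import importlib.util
import shutil


def missing_dependencies(modules: list[str], commands: list[str]) -> list[str]:
    """Hypothetical helper: names of modules and commands that aren't available."""
    # find_spec locates a top-level module without importing it
    missing = [name for name in modules if importlib.util.find_spec(name) is None]
    # which searches PATH for an executable
    missing += [name for name in commands if shutil.which(name) is None]
    return missing


# Hypothetical dependency list for a reporting task
print(missing_dependencies(["pandas", "sklearn", "docx"], ["unzip", "rg"]))
```

The check takes import names, which can differ from package names: scikit-learn imports as `sklearn`, and python-docx imports as `docx`.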

## Container reuse

To reuse a container across API requests, pass the container ID from a previous response. Files created in the container stay available between requests. With `code_execution_20260120` or later and [programmatic tool calling](https://platform.claude.com/docs/en/agents-and-tools/tool-use/programmatic-tool-calling), the Python interpreter state persists as well.

Containers expire 30 days after creation. After about 5 minutes of inactivity a container is checkpointed, and sending a request with its ID inside the 30-day window restores it. The `expires_at` timestamp in the response’s `container` object is a shorter rolling value and doesn’t report the 30-day limit. A container that has expired can’t be reused. Send the request again without the `container` parameter to get a new container.
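
Because `expires_at` doesn’t report the 30-day limit, you can track that limit yourself. The following sketch assumes you record the time just before the request that created the container and treat it as the creation time. The class name, function name, and one-hour safety margin are hypothetical.

```python
from dataclasses import dataclass
from datetime import datetime, timedelta
from typing import Optional

CONTAINER_LIFETIME = timedelta(days=30)
SAFETY_MARGIN = timedelta(hours=1)  # Assumption: stop reusing slightly early


@dataclass(frozen=True)
class TrackedContainer:
    """Hypothetical record of a container and its approximate creation time."""

    id: str
    requested_at: datetime  # Recorded just before the request that created it


def container_params(tracked: Optional[TrackedContainer], now: datetime) -> dict:
    """Hypothetical helper: the `container` parameter to send, or nothing."""
    if tracked is None:
        return {}
    if now - tracked.requested_at >= CONTAINER_LIFETIME - SAFETY_MARGIN:
        # Too close to expiry: omit the parameter to get a new container
        return {}
    return {"container": tracked.id}
```

Merge the returned dictionary into your request parameters, and use timezone-aware timestamps for both values.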

### Example

<CodeGroup>
  ```bash cURL
  # First request: Create a file with a random number
  curl https://api.anthropic.com/v1/messages \
    -H "x-api-key: $ANTHROPIC_API_KEY" \
    -H "anthropic-version: 2026-10-21" \
    -H "content-type: application/json" \
    -d '{
      "model": "claude-opus-5-6",
      "max_tokens": 4096,
      "messages": [{
        "role": "user",
        "content": "Write a file with a random number and save it to \"/tmp/number.txt\""
      }],
      "tools": [{
        "type": "code_execution_20250825",
        "name": "code_execution"
      }]
    }'

  # Second request: Reuse the container to read the file
  # CONTAINER_ID is the container.id from the first response
  curl https://api.anthropic.com/v1/messages \
    -H "x-api-key: $ANTHROPIC_API_KEY" \
    -H "anthropic-version: 2026-10-21" \
    -H "content-type: application/json" \
    -d '{
      "container": "'"$CONTAINER_ID"'",
      "model": "claude-opus-5-6",
      "max_tokens": 4096,
      "messages": [{
        "role": "user",
        "content": "Read the number from \"/tmp/number.txt\" and calculate its square"
      }],
      "tools": [{
        "type": "code_execution_20250825",
        "name": "code_execution"
      }]
    }'
  ```

  ```bash CLI
  # First request: Create a file with a random number
  ant messages create \
    --model claude-opus-5-6 \
    --max-tokens 4096 \
    --message '{role: user, content: Write a file with a random number and save it to "/tmp/number.txt"}' \
    --tool '{type: code_execution_20250825, name: code_execution}'

  # Second request: Reuse the container to read the file
  # CONTAINER_ID is the container.id from the first response
  ant messages create \
    --container "$CONTAINER_ID" \
    --model claude-opus-5-6 \
    --max-tokens 4096 \
    --message '{role: user, content: Read the number from "/tmp/number.txt" and calculate its square}' \
    --tool '{type: code_execution_20250825, name: code_execution}'
  ```

  ```python Python
  client = anthropic.Anthropic()

  # First request: create a file with a random number in a new container
  response1 = client.messages.create(
      model="claude-opus-5-6",
      max_tokens=4096,
      messages=[
          {
              "role": "user",
              "content": "Write a file with a random number and save it to '/tmp/number.txt'",
          }
      ],
      tools=[{"type": "code_execution_20250825", "name": "code_execution"}],
  )

  # Second request: pass the container ID back so Claude reuses the same container
  response2 = client.messages.create(
      container=response1.container.id,
      model="claude-opus-5-6",
      max_tokens=4096,
      messages=[
          {
              "role": "user",
              "content": "Read the number from '/tmp/number.txt' and calculate its square",
          }
      ],
      tools=[{"type": "code_execution_20250825", "name": "code_execution"}],
  )

  print(response2.to_json())
  ```

  ```typescript TypeScript
  const client = new Anthropic();

  // First request: Claude creates a file inside a fresh code execution container
  const response1 = await client.messages.create({
    model: "claude-opus-5-6",
    max_tokens: 4096,
    messages: [
      {
        role: "user",
        content: "Write a file with a random number and save it to '/tmp/number.txt'"
      }
    ],
    tools: [{ type: "code_execution_20250825", name: "code_execution" }]
  });

  // The response includes the container once the code execution tool has run
  if (!response1.container) {
    throw new Error("Expected the first response to include a container");
  }

  // Second request: pass the container ID back so it reuses the same container
  const response2 = await client.messages.create({
    container: response1.container.id,
    model: "claude-opus-5-6",
    max_tokens: 4096,
    messages: [
      { role: "user", content: "Read the number from /tmp/number.txt and calculate its square" }
    ],
    tools: [{ type: "code_execution_20250825", name: "code_execution" }]
  });

  console.log(JSON.stringify(response2));
  ```

  ```csharp C#
  AnthropicClient client = new();

  // First request: Claude creates a file inside a fresh code execution container
  var response1 = await client.Messages.Create(new()
  {
      Model = Model.ClaudeOpus5_6,
      MaxTokens = 4096,
      Messages = [new UserMessageParam { Content = "Write a file with a random number and save it to '/tmp/number.txt'" }],
      Tools = [new CodeExecutionTool20250825()]
  });

  // Second request: pass the container ID back so Claude reuses the same container
  var response2 = await client.Messages.Create(new()
  {
      Container = response1.Container!.ID,
      Model = Model.ClaudeOpus5_6,
      MaxTokens = 4096,
      Messages = [new UserMessageParam { Content = "Read the number from '/tmp/number.txt' and calculate its square" }],
      Tools = [new CodeExecutionTool20250825()]
  });

  Console.WriteLine(response2);
  ```

  ```go Go
  client := anthropic.NewClient()
  ctx := context.Background()

  codeExecution := []anthropic.ToolUnionParam{
  	{OfCodeExecutionTool20250825: &anthropic.CodeExecutionTool20250825Param{}},
  }

  // First request: create a file with a random number in a new container
  response1, err := client.Messages.New(ctx, anthropic.MessageNewParams{
  	Model:     anthropic.ModelClaudeOpus5_6,
  	MaxTokens: 4096,
  	Messages: []anthropic.MessageParam{
  		anthropic.NewUserMessage(anthropic.NewTextBlock("Write a file with a random number and save it to '/tmp/number.txt'")),
  	},
  	Tools: codeExecution,
  })
  if err != nil {
  	log.Fatal(err)
  }

  // Reuse the container from the first request so the file is still there.
  response2, err := client.Messages.New(ctx, anthropic.MessageNewParams{
  	Container: anthropic.MessageCreateParamsContainerUnion{
  		OfString: anthropic.String(response1.Container.ID),
  	},
  	Model:     anthropic.ModelClaudeOpus5_6,
  	MaxTokens: 4096,
  	Messages: []anthropic.MessageParam{
  		anthropic.NewUserMessage(anthropic.NewTextBlock("Read the number from '/tmp/number.txt' and calculate its square")),
  	},
  	Tools: codeExecution,
  })
  if err != nil {
  	log.Fatal(err)
  }

  fmt.Println(response2.RawJSON())
  ```

  ```java Java
  AnthropicClient client = AnthropicOkHttpClient.fromEnv();

  // First request: create a file with a random number in a new container
  MessageCreateParams params1 = MessageCreateParams.builder()
      .model(Model.CLAUDE_OPUS_5_6)
      .maxTokens(4096L)
      .addUserMessage("Write a file with a random number and save it to '/tmp/number.txt'")
      .addTool(CodeExecutionTool20250825.builder().build())
      .build();

  Message response1 = client.messages().create(params1);

  // Second request: pass the container ID back so it reuses the same container
  MessageCreateParams params2 = MessageCreateParams.builder()
      .container(response1.container().orElseThrow().id())
      .model(Model.CLAUDE_OPUS_5_6)
      .maxTokens(4096L)
      .addUserMessage("Read the number from '/tmp/number.txt' and calculate its square")
      .addTool(CodeExecutionTool20250825.builder().build())
      .build();

  Message response2 = client.messages().create(params2);
  IO.println(ObjectMappers.jsonMapper().valueToTree(response2));
  ```

  ```php PHP
  $client = new Client();

  // First request: Claude writes the file inside a fresh code execution container
  $response1 = $client->messages->create(
      maxTokens: 4096,
      messages: [
          [
              'role' => 'user',
              'content' => "Write a file with a random number and save it to '/tmp/number.txt'",
          ],
      ],
      model: Model::CLAUDE_OPUS_5_6,
      tools: [new CodeExecutionTool20250825()],
  );

  // Second request: reuse the container so '/tmp/number.txt' is still there
  $response2 = $client->messages->create(
      container: $response1->container->id,
      maxTokens: 4096,
      messages: [
          [
              'role' => 'user',
              'content' => "Read the number from '/tmp/number.txt' and calculate its square",
          ],
      ],
      model: Model::CLAUDE_OPUS_5_6,
      tools: [new CodeExecutionTool20250825()],
  );

  echo json_encode($response2), PHP_EOL;
  ```

  ```ruby Ruby
  client = Anthropic::Client.new

  # First request: Claude creates the file inside a fresh code execution container
  response1 = client.messages.create(
    model: Anthropic::Model::CLAUDE_OPUS_5_6,
    max_tokens: 4096,
    messages: [
      {
        role: "user",
        content: "Write a file with a random number and save it to '/tmp/number.txt'"
      }
    ],
    tools: [Anthropic::CodeExecutionTool20250825.new]
  )

  # Second request: pass the container ID back so Claude reuses the same container
  response2 = client.messages.create(
    container: response1.container.id,
    model: Anthropic::Model::CLAUDE_OPUS_5_6,
    max_tokens: 4096,
    messages: [
      {
        role: "user",
        content: "Read the number from '/tmp/number.txt' and calculate its square"
      }
    ],
    tools: [Anthropic::CodeExecutionTool20250825.new]
  )

  puts response2.to_json
  ```

  ```rust Rust
  #[tokio::main]
  async fn main() -> anyhow::Result<()> {
      let client = Client::from_env()?;

      // First request: create a file with a random number in a new container
      let question =
          MessageParam::user("Write a file with a random number and save it to '/tmp/number.txt'");
      let params = MessageCreateParams::builder()
          .model(Model::ClaudeOpus5_6)
          .max_tokens(4096)
          .messages([question])
          .add_tool(CodeExecutionTool20250825::new())
          .build();
      let response = client.messages().create(params).await?;
      let container = response
          .container
          .context("The response has no container")?;

      // Second request: pass the container ID back so Claude reuses the same container
      let question =
          MessageParam::user("Read the number from '/tmp/number.txt' and calculate its square");
      let params = MessageCreateParams::builder()
          .model(Model::ClaudeOpus5_6)
          .max_tokens(4096)
          .messages([question])
          .container(container.id)
          .add_tool(CodeExecutionTool20250825::new())
          .build();
      let response = client.messages().create(params).await?;
      println!("{}", serde_json::to_string_pretty(&response)?);
      Ok(())
  }
  ```
</CodeGroup>

## Using code execution with other execution tools

When you provide code execution alongside client-provided tools that also run code (such as a [Bash tool](https://platform.claude.com/docs/en/agents-and-tools/tool-use/bash-tool) or a custom REPL), Claude is working with more than one computer. The code execution tool runs in Anthropic’s sandboxed container, whereas your client-provided tools run in a separate environment that you control. Claude can sometimes pick the wrong tool or act as if the environments share state.

To avoid this, add instructions to your system prompt that clarify the distinction:

```text wrap
When multiple code execution environments are available, be aware that:
- Variables, files, and state do NOT persist between different execution environments
- Use the code_execution tool for general-purpose computation in Anthropic's sandboxed environment
- Use client-provided execution tools (e.g., bash) when you need access to the user's local system, files, or data
- If you need to pass results between environments, explicitly include outputs in subsequent tool calls rather than assuming shared state
```
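
The following sketch puts a shortened version of those instructions in the `system` parameter of a request that offers both environments. The `run_local_shell` tool, its schema, and the function name are hypothetical. Stating where a client tool runs in its description reinforces the same distinction.

```python
SYSTEM_PROMPT = (
    "Variables, files, and state do NOT persist between execution environments. "
    "Use the code_execution tool for general-purpose computation in Anthropic's "
    "sandboxed environment. Use run_local_shell when you need the user's local "
    "system, files, or data."
)

# Hypothetical client tool that your application executes
LOCAL_SHELL_TOOL = {
    "name": "run_local_shell",
    "description": "Run a shell command on the user's own machine, not in the sandbox.",
    "input_schema": {
        "type": "object",
        "properties": {"command": {"type": "string"}},
        "required": ["command"],
    },
}


def build_request(prompt: str) -> dict:
    """Hypothetical helper: request parameters with both execution environments."""
    return {
        "model": "claude-opus-5-6",
        "max_tokens": 4096,
        "system": SYSTEM_PROMPT,
        "messages": [{"role": "user", "content": prompt}],
        "tools": [
            {"type": "code_execution_20250825", "name": "code_execution"},
            LOCAL_SHELL_TOOL,
        ],
    }
```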

This is especially important when combining code execution with [web search](https://platform.claude.com/docs/en/agents-and-tools/tool-use/web-search-tool) or [web fetch](https://platform.claude.com/docs/en/agents-and-tools/tool-use/web-fetch-tool), which enable code execution automatically. If your application already provides a client-side shell tool, the automatic code execution creates a second execution environment that Claude needs to distinguish from the first.

When Claude calls one of your client tools alongside code execution, the API returns the code execution call without its result. The result arrives in a later response, after you send back the `tool_result` blocks for your client tools.
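
In that case, answer only the client `tool_use` blocks and treat the unmatched `server_tool_use` blocks as pending. The following sketch assumes the response content is a list of parsed JSON blocks. The helper names and the `run_tool` callable, which executes a client tool and returns its output as a string, are hypothetical.

```python
from typing import Callable


def pending_server_calls(content: list[dict]) -> list[str]:
    """Hypothetical helper: IDs of server tool calls that have no result yet."""
    finished = {
        block["tool_use_id"]
        for block in content
        if block["type"].endswith("_tool_result")
    }
    return [
        block["id"]
        for block in content
        if block["type"] == "server_tool_use" and block["id"] not in finished
    ]


def client_results_message(
    content: list[dict], run_tool: Callable[[str, dict], str]
) -> dict:
    """Hypothetical helper: the user message that answers the client tool calls."""
    results = [
        {
            "type": "tool_result",
            "tool_use_id": block["id"],
            "content": run_tool(block["name"], block["input"]),
        }
        for block in content
        if block["type"] == "tool_use"  # Server calls are skipped: the API runs them
    ]
    return {"role": "user", "content": results}
```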

## Streaming

With [streaming](https://platform.claude.com/docs/en/build-with-claude/streaming) enabled (`"stream": true`), you’ll receive code execution events as they occur. The sub-tool input streams as `input_json_delta` events, and each result block arrives whole in a single `content_block_start` event:

```sse
event: content_block_start
data: {"type": "content_block_start", "index": 1, "content_block": {"type": "server_tool_use", "id": "srvtoolu_xyz789", "name": "bash_code_execution"}}

// Tool input streamed as partial JSON
event: content_block_delta
data: {"type": "content_block_delta", "index": 1, "delta": {"type": "input_json_delta", "partial_json": "{\"command\": \"python analyze.py\"}"}}

// Pause while the command runs

// Execution result delivered as a complete block
event: content_block_start
data: {"type": "content_block_start", "index": 2, "content_block": {"type": "bash_code_execution_tool_result", "tool_use_id": "srvtoolu_xyz789", "content": {"type": "bash_code_execution_result", "stdout": "   A  B  C\n0  1  2  3\n1  4  5  6", "stderr": "", "return_code": 0, "content": []}}}
```
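
A single `partial_json` fragment isn’t guaranteed to be valid JSON, so join the fragments for each `index` before parsing. The following minimal sketch assumes the `data:` payloads are already decoded into dictionaries and parses the input once the stream ends. It ignores text and client tool blocks, and the function name is hypothetical.

```python
import json
from typing import Iterable


def assemble_server_blocks(events: Iterable[dict]) -> list[dict]:
    """Hypothetical helper: rebuild server tool calls and results from stream events."""
    blocks: dict[int, dict] = {}
    fragments: dict[int, list[str]] = {}

    for event in events:
        if event["type"] == "content_block_start":
            block = event["content_block"]
            # Result blocks arrive complete; call blocks still need their input
            if block["type"] == "server_tool_use" or block["type"].endswith("_tool_result"):
                blocks[event["index"]] = dict(block)
        elif event["type"] == "content_block_delta":
            delta = event["delta"]
            if delta["type"] == "input_json_delta" and event["index"] in blocks:
                fragments.setdefault(event["index"], []).append(delta["partial_json"])

    for index, parts in fragments.items():
        text = "".join(parts)
        blocks[index]["input"] = json.loads(text) if text else {}

    return [blocks[index] for index in sorted(blocks)]
```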

## Batch requests

You can include the code execution tool in requests to the [Message Batches API](https://platform.claude.com/docs/en/build-with-claude/batch-processing). Code execution tool calls in a batch are priced the same as those in regular Messages API requests.
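
The following sketch builds batch entries that each include the tool. It assumes the batch format in which every entry pairs a `custom_id` with the usual Messages API parameters under `params`; check the batch processing guide for the current format. The function name, IDs, and prompts are hypothetical.

```python
def build_batch_requests(prompts: dict[str, str]) -> list[dict]:
    """Hypothetical helper: one batch entry per (custom_id, prompt) pair."""
    return [
        {
            "custom_id": custom_id,  # Assumption: used to match results to requests
            "params": {
                "model": "claude-opus-5-6",
                "max_tokens": 4096,
                "messages": [{"role": "user", "content": prompt}],
                "tools": [{"type": "code_execution_20250825", "name": "code_execution"}],
            },
        }
        for custom_id, prompt in prompts.items()
    ]


# Hypothetical IDs and prompts
batch_requests = build_batch_requests({
    "mean-job": "Calculate the mean of [1, 2, 3, 4, 5]",
    "primes-job": "List the prime numbers below 50",
})
```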

## Usage and pricing

**Code execution is free when used with web search or web fetch.** When `web_search_20260209` (or later) or `web_fetch_20260209` (or later) is included in your API request, there are no additional charges for code execution tool calls beyond the standard input and output token costs.

When used without these tools, code execution is billed by execution time, tracked separately from token usage:

* Billed execution time has a 5-minute minimum.
* Each organization receives **1,550 free hours** of usage per month.
* Additional usage beyond 1,550 hours is billed at **$0.05 USD per hour, per container**.
* If files are included in the request, execution time is billed even if the tool is not called, because files are preloaded onto the container.

Code execution usage is tracked in the response:

```json
{
  "usage": {
    "input_tokens": 105,
    "output_tokens": 239,
    "server_tool_use": {
      "code_execution_requests": 1
    }
  }
}
```

## Upgrade to latest tool version

The latest tool version is `code_execution_20260521`. To move between the three current versions, update the `type` string in your request: all three return the response blocks documented in [Response format](https://platform.claude.com/docs/en/agents-and-tools/tool-use/code-execution-tool#response-format). See [Tool versions](https://platform.claude.com/docs/en/agents-and-tools/tool-use/code-execution-tool#tool-versions) for what each version adds and [API support](https://platform.claude.com/docs/en/agents-and-tools/tool-use/code-execution-tool#availability-feature-support) for the models that support them.

The rest of this section covers migrating from the legacy Python-only `code_execution_20250522` to the current tool versions.

### What’s changed

| Component | Legacy | Current |
| ----- | ----- | ----- |
| Beta header | `code-execution-2025-05-22` | None required |
| Tool type | `code_execution_20250522` | `code_execution_20250825` or later |
| Capabilities | Python only | Bash commands, file operations |
| Response types | `code_execution_result` | `bash_code_execution_result`, `text_editor_code_execution_*_result` |

### Backward compatibility

* All existing Python code execution continues to work exactly as before
* No changes required to existing Python-only workflows

### Upgrade steps

To upgrade, update the tool type in your API requests:

```diff
- "type": "code_execution_20250522"
+ "type": "code_execution_20250825"
```

**Review response handling** (if parsing responses programmatically):

* After you upgrade, the API no longer sends the legacy `code_execution_result` blocks for Python execution.
* Instead, the API sends new response types for Bash and file operations (see [Response format](https://platform.claude.com/docs/en/agents-and-tools/tool-use/code-execution-tool#response-format)).
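
During a migration, it can help to update the tool type in one place and accept both result shapes, for example when stored legacy responses are still being parsed. The following sketch assumes legacy results are nested under the block’s `content` field and carry a `stdout` field, like the current Bash results. The function names are hypothetical.

```python
LEGACY_TYPE = "code_execution_20250522"
CURRENT_TYPE = "code_execution_20250825"
RESULT_TYPES = {"code_execution_result", "bash_code_execution_result"}


def upgrade_tools(tools: list[dict]) -> list[dict]:
    """Hypothetical helper: swap the legacy tool type and leave other tools alone."""
    return [
        {**tool, "type": CURRENT_TYPE} if tool.get("type") == LEGACY_TYPE else tool
        for tool in tools
    ]


def collect_stdout(content: list[dict]) -> list[str]:
    """Hypothetical helper: stdout from legacy and current execution results."""
    outputs = []
    for block in content:
        result = block.get("content")
        # Assumption: legacy results nest under `content` and include `stdout`
        if isinstance(result, dict) and result.get("type") in RESULT_TYPES:
            outputs.append(result["stdout"])
    return outputs
```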

## Data retention

Code execution runs in server-side sandbox containers. Container data, including execution artifacts, uploaded files, and outputs, is retained for up to 30 days. This retention applies to all data processed within the container environment. Files that code execution creates in the [Files API](https://platform.claude.com/docs/en/build-with-claude/files) persist until you delete them. You can retrieve them with `GET /v1/files/{file_id}/content` (CLI: `ant files download`; Python, TypeScript, Ruby: `client.files.download()`; C#, Go: `client.Files.Download()`; Java, Rust: `client.files().download()`; PHP: `$client->files->download()`).

## Next steps

<CardGroup cols={2}>
  <Card title="Advisor tool" icon="compass" href="https://platform.claude.com/docs/en/agents-and-tools/tool-use/advisor-tool">
    Pair a faster executor model with a higher-intelligence advisor model that provides strategic guidance mid-generation.
  </Card>

  <Card title="Programmatic tool calling" icon="code" href="https://platform.claude.com/docs/en/agents-and-tools/tool-use/programmatic-tool-calling">
    Call your own tools from code that runs inside the code execution container.
  </Card>

  <Card title="Files API" icon="file" href="https://platform.claude.com/docs/en/build-with-claude/files">
    Upload files for analysis and download the files that code execution creates.
  </Card>

  <Card title="Using Agent Skills with the API" icon="book" href="https://platform.claude.com/docs/en/build-with-claude/skills-guide">
    Learn how to use Agent Skills to extend Claude’s capabilities through the API.
  </Card>
</CardGroup>

## Availability

The code execution tool is available on every model.

### API support

#### Claude API, [Claude Platform on AWS](https://platform.claude.com/docs/en/build-with-claude/claude-platform-on-aws), [Claude Models on Google Cloud (Anthropic managed)](https://platform.claude.com/docs/en/build-with-claude/claude-models-on-google-cloud/anthropic-managed), [Microsoft Foundry (hosted on Anthropic)](https://platform.claude.com/docs/en/build-with-claude/claude-in-microsoft-foundry)

| API | Status | Models |
| ----- | ----- | ----- |
| [Messages API](https://platform.claude.com/docs/en/build-with-claude/working-with-messages) | Available | [All models](https://platform.claude.com/docs/en/models/overview) |

### Data handling

[Data handling overview](https://platform.claude.com/docs/en/manage-claude/api-and-data-retention#feature-eligibility)

| Item | Zero data retention | HIPAA |
| ----- | ----- | ----- |
| Status | Not eligible | Not eligible |
| Details | Container data retained up to 30 days. [Learn more](https://platform.claude.com/docs/en/agents-and-tools/tool-use/code-execution-tool#data-retention) | — |

Applicable endpoints:

* `/v1/messages` with `code_execution` tool