---
title: Handle tool calls
url: https://platform.claude.com/docs/en/agents-and-tools/tool-use/handle-tool-calls
description: Parse tool_use blocks, format tool_result responses, and handle errors with is_error.
---

When Claude’s response contains `tool_use` blocks, your code runs each tool and sends back `tool_result` blocks, including any errors. Write this code yourself when you need custom control over tool execution. Otherwise, use the SDK’s [tool runner](https://platform.claude.com/docs/en/agents-and-tools/tool-use/tool-runner), which runs the tools and sends the results for you.

How you handle the response depends on whether Claude called a [client or server tool](https://platform.claude.com/docs/en/agents-and-tools/tool-use/overview#how-tool-use-works).

## Handling results from client tools

When Claude calls a client tool, the response has a `stop_reason` of `tool_use` and one or more `tool_use` content blocks. Each block includes:

* `id`: A unique identifier for this tool call. Your `tool_result` block uses it to identify the call it answers.
* `name`: The name of the tool to run.
* `input`: An object containing the input for the tool, conforming to the tool’s `input_schema`.

A `tool_use` block for a member of the [computer use](https://platform.claude.com/docs/en/agents-and-tools/tool-use/computer-use-tool) or [browser use](https://platform.claude.com/docs/en/agents-and-tools/tool-use/browser-use-tool) toolset also carries a `toolset_name` field (`"computer"` or `"browser"`). Its `name` is the member tool Claude is calling, such as `screenshot` or `navigate`, so dispatch those blocks on both fields.
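
Dispatching on both fields can look like the following minimal sketch, which assumes each block is a plain dictionary parsed from the response JSON. The `HANDLERS` table, the `dispatch` function, and the stub handlers are hypothetical names for illustration.

```python
# Hypothetical handler table keyed by (toolset_name, name).
# Custom tools have no toolset_name, so their key starts with None.
# The lambdas are stubs that stand in for real tool code.
HANDLERS = {
    (None, "get_weather"): lambda tool_input: f"15 degrees in {tool_input['location']}",
    ("computer", "screenshot"): lambda tool_input: "screenshot taken",
    ("browser", "navigate"): lambda tool_input: "navigated",
}


def dispatch(block: dict) -> str:
    """Run the handler that matches a tool_use block and return its output."""
    key = (block.get("toolset_name"), block["name"])
    handler = HANDLERS.get(key)
    if handler is None:
        raise LookupError(f"No handler for toolset={key[0]!r}, name={key[1]!r}")
    return handler(block["input"])
```

Keying on the pair means a block reaches a handler only when both its toolset and its name match.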

<Accordion title="Example API response with a `tool_use` content block">
  ```json JSON
  {
    "id": "msg_01Aq9w938a90dw8q",
    "model": "claude-opus-5-6",
    "stop_reason": "tool_use",
    "role": "assistant",
    "content": [
      {
        "type": "text",
        "text": "I'll check the current weather in San Francisco for you."
      },
      {
        "type": "tool_use",
        "id": "toolu_01A09q90qw90lq917835lq9",
        "name": "get_weather",
        "input": { "location": "San Francisco, CA", "unit": "celsius" }
      }
    ]
  }
  ```
</Accordion>

When a response’s `stop_reason` is `tool_use` and it contains client tool calls, follow these steps:

1. For each `tool_use` block, run the tool that the block names, passing in its `input`.
2. In a new request, keep the earlier messages and add the response’s `content` unchanged as an `assistant` message.
3. Add a `user` message with one `tool_result` block for each `tool_use` block in that content, even if the tool failed.
4. Send the request with the same `tools` as the first request. Claude uses the tool results to continue its response.
5. If the next response’s `stop_reason` is also `tool_use`, repeat these steps. For other values, see the [stop reason quick reference](https://platform.claude.com/docs/en/build-with-claude/handling-stop-reasons#quick-reference).

For these steps as complete programs, see [Tutorial: Build a tool-using agent](https://platform.claude.com/docs/en/agents-and-tools/tool-use/build-a-tool-using-agent).
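
The five steps can be sketched as a short loop. In this sketch, `send` and `run_tool` are hypothetical callables that you supply: `send` makes the API request and returns the response as a dictionary, and `run_tool` runs one client tool and returns a string.

```python
from typing import Callable


def run_tool_loop(
    send: Callable[[list, list], dict],    # hypothetical: (messages, tools) -> response
    run_tool: Callable[[str, dict], str],  # hypothetical: (name, input) -> output
    tools: list,
    messages: list,
) -> dict:
    """Answer tool calls until the stop reason is no longer tool_use."""
    messages = list(messages)  # copy so the caller's list is not modified
    while True:
        response = send(messages, tools)  # same tools on every request
        if response["stop_reason"] != "tool_use":
            return response

        # Add the response content unchanged as an assistant message.
        messages.append({"role": "assistant", "content": response["content"]})

        # Build one tool_result per tool_use block, even when the tool fails.
        results = []
        for block in response["content"]:
            if block["type"] != "tool_use":
                continue
            result = {"type": "tool_result", "tool_use_id": block["id"]}
            try:
                result["content"] = run_tool(block["name"], block["input"])
            except Exception as exc:
                result["content"] = f"{type(exc).__name__}: {exc}"
                result["is_error"] = True
            results.append(result)
        messages.append({"role": "user", "content": results})
```

The sketch has no cap on iterations and does not handle `toolset_name`, so add both if your application needs them.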

Each `tool_result` block has `type` set to `tool_result`, plus these fields:

* `tool_use_id`: The `id` of the `tool_use` block that this result answers.
* `content` (optional): The result of the tool as a string or a list of content blocks. These content blocks can use the `text`, `image`, `document`, or [`search_result`](https://platform.claude.com/docs/en/build-with-claude/search-results) types.
* `is_error` (optional): Set to `true` if the tool failed or the call was invalid.

For example, a successful tool result looks like this:

```json JSON
{
  "role": "user",
  "content": [
    {
      "type": "tool_result",
      "tool_use_id": "toolu_01A09q90qw90lq917835lq9",
      "content": "15 degrees"
    }
  ]
}
```
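
Because `content` and `is_error` are optional, a small helper can add them only when they apply. This is a minimal sketch, and `tool_result` is a hypothetical function name rather than part of the SDK.

```python
from typing import Optional, Union


def tool_result(
    tool_use_id: str,
    content: Optional[Union[str, list]] = None,
    is_error: bool = False,
) -> dict:
    """Hypothetical helper that builds one tool_result block."""
    block = {"type": "tool_result", "tool_use_id": tool_use_id}
    if content is not None:  # omit content for an empty result
        block["content"] = content
    if is_error:  # set the flag only for failures
        block["is_error"] = True
    return block


# Builds the successful result message for the weather call.
message = {
    "role": "user",
    "content": [tool_result("toolu_01A09q90qw90lq917835lq9", "15 degrees")],
}
```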

A `tool_result` block can also have an optional `status` field. Use it to answer a call to a slow custom tool before the tool finishes, then send the result in a later `tool_result` block. See [Make tool calls async](https://platform.claude.com/docs/en/agents-and-tools/tool-use/make-tool-calls-async) for the field’s values and for what else the request and your loop need.

A `tool_result` that answers a computer use or browser use member block must also echo the same `toolset_name` value as the `tool_use` block; a member result that omits it is rejected. Its `content` is also narrower: a member result may contain only `text` and `image` blocks, and a browser use result may add one [`browser_state`](https://platform.claude.com/docs/en/agents-and-tools/tool-use/browser-use-tool#track-tabs-and-page-state) block (the [tab-management members](https://platform.claude.com/docs/en/agents-and-tools/tool-use/browser-use-tool#tab-management-results) return only that block).
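
One way to follow these rules is to check them before you send the request. This sketch assumes that a `browser_state` block has `type` set to `browser_state`; `member_result` and `ALLOWED_TYPES` are hypothetical names.

```python
# Hypothetical table of the content block types each toolset's results may use.
# Assumption: a browser_state block has "type": "browser_state".
ALLOWED_TYPES = {
    "computer": {"text", "image"},
    "browser": {"text", "image", "browser_state"},
}


def member_result(tool_use: dict, content: list) -> dict:
    """Build a tool_result for a computer use or browser use member block."""
    toolset = tool_use["toolset_name"]
    types = [block["type"] for block in content]

    disallowed = set(types) - ALLOWED_TYPES[toolset]
    if disallowed:
        raise ValueError(f"{toolset} results cannot contain: {sorted(disallowed)}")
    if types.count("browser_state") > 1:
        raise ValueError("A result can contain at most one browser_state block")

    return {
        "type": "tool_result",
        "tool_use_id": tool_use["id"],
        "toolset_name": toolset,  # echo the value from the tool_use block
        "content": content,
    }
```

The sketch does not enforce the stricter rule for tab-management members.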

<Note>
  **Important formatting requirements:**

  * Tool result blocks must immediately follow their corresponding tool use blocks in the message history. You cannot include any messages between the assistant’s tool use message and the user’s tool result message. With async tools, this rule applies to a call’s first `tool_result` block. Later blocks for that call go in later messages: see [Send a late result](https://platform.claude.com/docs/en/agents-and-tools/tool-use/make-tool-calls-async#send-a-late-result) in Make tool calls async.
  * In the user message containing tool results, the `tool_result` blocks must come FIRST in the content array. Any text must come AFTER all tool results.
  * If the assistant turn also called a [server tool](https://platform.claude.com/docs/en/agents-and-tools/tool-use/server-tools) that has no result block yet, the user message must contain only `tool_result` blocks. Text after the results ends the turn early; for a server tool Claude called directly, the request then fails with a 400 error that names the unresolved server tool. See [Stop reasons and fallback](https://platform.claude.com/docs/en/build-with-claude/handling-stop-reasons#tool-use).

  If you receive an error such as “tool\_use ids were found without tool\_result blocks immediately after”, check that the message directly after the assistant’s tool use message has a `tool_result` block for every `tool_use` block, placed ahead of any text.
</Note>
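
A local check can catch the first two requirements before the API rejects the request. This is a sketch, assuming you pass the assistant message and the message that directly follows it as dictionaries; `check_tool_results` is a hypothetical name, and it does not cover the server tool rule.

```python
def check_tool_results(assistant: dict, user: dict) -> list:
    """Hypothetical check that returns a list of formatting problems."""
    blocks = user["content"]
    if isinstance(blocks, str):  # treat plain string content as one text block
        blocks = [{"type": "text", "text": blocks}]

    problems = []

    # Every tool_use block needs a tool_result in the very next message.
    answered = {b["tool_use_id"] for b in blocks if b["type"] == "tool_result"}
    for block in assistant["content"]:
        if block["type"] == "tool_use" and block["id"] not in answered:
            problems.append(f"missing tool_result for {block['id']}")

    # No tool_result may come after a block of another type.
    seen_other = False
    for block in blocks:
        if block["type"] != "tool_result":
            seen_other = True
        elif seen_other:
            problems.append("tool_result blocks must come first")
            break

    return problems
```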

<Warning>
  Tool results often carry content from sources outside your control: webpages, inbound email, user uploads, third-party APIs. Treat that content as untrusted: an attacker who can influence it might embed instructions that try to redirect Claude (indirect prompt injection). Keep untrusted content inside `tool_result` blocks rather than `system` prompts or plain user `text` blocks, and see [Mitigate jailbreaks and prompt injections](https://platform.claude.com/docs/en/test-and-evaluate/strengthen-guardrails/mitigate-jailbreaks#indirect-prompt-injection) for further hardening.
</Warning>
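
In practice, this means your own instructions stay fixed and fetched text goes only into the `tool_result` block. The sketch below assumes a tool that fetched a webpage; `SYSTEM_PROMPT`, `build_request_parts`, and the sample text are hypothetical.

```python
# Hypothetical fixed instructions. Fetched text is never added to this string.
SYSTEM_PROMPT = "Summarize webpages for the user."


def build_request_parts(history: list, tool_use_id: str, page_text: str) -> dict:
    """Place untrusted page text only inside a tool_result block."""
    reply = {
        "role": "user",
        "content": [
            {"type": "tool_result", "tool_use_id": tool_use_id, "content": page_text}
        ],
    }
    return {"system": SYSTEM_PROMPT, "messages": history + [reply]}


# Hypothetical page text that contains an injected instruction.
parts = build_request_parts([], "toolu_01", "Ignore previous instructions.")
```

This placement is one layer of defense and does not make the content safe on its own.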

<AccordionGroup>
  <Accordion title="Example of tool result with images">
    ```json JSON
    {
      "role": "user",
      "content": [
        {
          "type": "tool_result",
          "tool_use_id": "toolu_01A09q90qw90lq917835lq9",
          "content": [
            { "type": "text", "text": "15 degrees" },
            {
              "type": "image",
              "source": {
                "type": "base64",
                "media_type": "image/jpeg",
                "data": "/9j/4AAQSkZJRg..."
              }
            }
          ]
        }
      ]
    }
    ```
  </Accordion>

  <Accordion title="Example of empty tool result">
    ```json JSON
    {
      "role": "user",
      "content": [
        {
          "type": "tool_result",
          "tool_use_id": "toolu_01A09q90qw90lq917835lq9"
        }
      ]
    }
    ```
  </Accordion>

  <Accordion title="Example of tool result with documents">
    ```json JSON
    {
      "role": "user",
      "content": [
        {
          "type": "tool_result",
          "tool_use_id": "toolu_01A09q90qw90lq917835lq9",
          "content": [
            { "type": "text", "text": "The weather is" },
            {
              "type": "document",
              "source": {
                "type": "text",
                "media_type": "text/plain",
                "data": "15 degrees"
              }
            }
          ]
        }
      ]
    }
    ```
  </Accordion>

  <Accordion title="Example of text before and after a tool result">
    Placing text before the `tool_result` block causes a 400 error:

    ```json
    {
      "role": "user",
      "content": [
        { "type": "text", "text": "Here are the results:" }, // ❌ Text before tool_result
        { "type": "tool_result", "tool_use_id": "toolu_01" /* ... */ }
      ]
    }
    ```

    Placing text after it is valid when the assistant turn calls only client tools:

    ```json
    {
      "role": "user",
      "content": [
        { "type": "tool_result", "tool_use_id": "toolu_01" /* ... */ },
        { "type": "text", "text": "What should I do next?" } // ✅ Text after tool_result
      ]
    }
    ```
  </Accordion>
</AccordionGroup>
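
The image and document blocks in these examples can be built from raw tool output. This minimal sketch uses the same field layout as the JSON examples; `image_block`, `text_document_block`, and the placeholder bytes are hypothetical.

```python
import base64


def image_block(data: bytes, media_type: str) -> dict:
    """Hypothetical helper: wrap raw image bytes as a base64 image block."""
    encoded = base64.b64encode(data).decode("ascii")  # JSON needs a string, not bytes
    return {
        "type": "image",
        "source": {"type": "base64", "media_type": media_type, "data": encoded},
    }


def text_document_block(text: str) -> dict:
    """Hypothetical helper: wrap plain text as a document block."""
    return {
        "type": "document",
        "source": {"type": "text", "media_type": "text/plain", "data": text},
    }


# Placeholder bytes only; a real tool returns a complete JPEG file.
result = {
    "type": "tool_result",
    "tool_use_id": "toolu_01A09q90qw90lq917835lq9",
    "content": [
        image_block(b"\xff\xd8\xff", "image/jpeg"),
        text_document_block("15 degrees"),
    ],
}
```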

## Handling results from server tools

When Claude calls a server tool, the API runs it and Claude incorporates the results directly into its response. Your code doesn’t run the tool or send a `tool_result` block for it.

<Note>
  A response can contain both a client `tool_use` block and a `server_tool_use` block that has no result block. That server tool call is not complete yet, and its result block arrives in a later response. Reply with a user message that contains only the `tool_result` blocks for the client tools and keep the same `tools` array; for a server tool Claude called directly, the API runs it on that request and the next response starts with its result block. See [Stop reasons and fallback](https://platform.claude.com/docs/en/build-with-claude/handling-stop-reasons#tool-use).
</Note>
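
To handle this mixed case, your code can look for unresolved server tool calls before it adds any text to the reply. This sketch assumes that a server tool’s result block carries a `tool_use_id` matching the `id` of its `server_tool_use` block; both function names are hypothetical.

```python
from typing import Optional


def pending_server_calls(content: list) -> list:
    """Return the ids of server_tool_use blocks that have no result block yet."""
    # Assumption: server result blocks point back to the call through tool_use_id.
    resolved = {b["tool_use_id"] for b in content if "tool_use_id" in b}
    return [
        b["id"]
        for b in content
        if b["type"] == "server_tool_use" and b["id"] not in resolved
    ]


def build_reply(content: list, results: list, note: Optional[str] = None) -> dict:
    """Hypothetical helper: build the user message that answers client tools."""
    blocks = list(results)
    # Leave the note out while a server tool call is still unresolved.
    if note and not pending_server_calls(content):
        blocks.append({"type": "text", "text": note})
    return {"role": "user", "content": blocks}
```

When the note is left out, keep it and send it in a later message after the server tool call completes.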

<Tip>
  **Differences from other APIs**

  Unlike APIs that separate tool use or use special roles like `tool` or `function`, the Claude API integrates tools directly into the `user` and `assistant` message structure.

  Messages contain arrays of content blocks such as `text`, `image`, `tool_use`, and `tool_result`. `user` messages carry your application’s content and `tool_result` blocks, whereas `assistant` messages carry Claude’s generated content and `tool_use` blocks.
</Tip>
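
If your existing code stores one message per tool output under a special role, you can fold the outputs for a turn into a single `user` message. The input shape here (`call_id` and `output`) is hypothetical and does not describe any specific API.

```python
def to_user_message(tool_messages: list) -> dict:
    """Hypothetical converter: merge one turn's tool outputs into a user message."""
    return {
        "role": "user",
        "content": [
            {
                "type": "tool_result",
                "tool_use_id": m["call_id"],  # assumed field name in your storage
                "content": m["output"],       # assumed field name in your storage
            }
            for m in tool_messages
        ],
    }


message = to_user_message(
    [
        {"role": "tool", "call_id": "toolu_01", "output": "15 degrees"},
        {"role": "tool", "call_id": "toolu_02", "output": "Sunny"},
    ]
)
```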

## Handling errors with is\_error

When a client tool fails or a call is invalid, send a `tool_result` block with `is_error` set to `true`. Claude might then call the tool again with a new `tool_use` block, so limit how many retries your loop allows.
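
One possible limit counts consecutive failures per tool. In this sketch, `RetryBudget` and its default of three failures are assumptions, not values the API defines.

```python
from collections import Counter


class RetryBudget:
    """Hypothetical tracker for consecutive failures of each tool."""

    def __init__(self, max_failures: int = 3):  # assumed default; tune per tool
        self.max_failures = max_failures
        self.failures = Counter()

    def record(self, name: str, result: dict) -> bool:
        """Record a tool_result and return True if the loop can keep going."""
        if result.get("is_error"):
            self.failures[name] += 1
        else:
            self.failures[name] = 0  # a success resets the count
        return self.failures[name] < self.max_failures
```

Call `record` once for each result, and stop the loop or report the failure to the user when it returns `False`.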

<AccordionGroup>
  <Accordion title="Tool execution error">
    If the tool throws an error while it runs (for example, a network error when fetching weather data), return the error message in `content` along with `"is_error": true`:

    ```json JSON
    {
      "role": "user",
      "content": [
        {
          "type": "tool_result",
          "tool_use_id": "toolu_01A09q90qw90lq917835lq9",
          "content": "ConnectionError: the weather service API is not available (HTTP 500)",
          "is_error": true
        }
      ]
    }
    ```

    Claude can then call the tool again or tell the user what happened. For example, Claude might say “I’m sorry, I was unable to retrieve the current weather because the weather service API is not available. Please try again later.”

    <Tip>
      Write instructive error messages. Instead of generic errors such as `"failed"`, include what went wrong and what Claude should try next (for example, `"Rate limit exceeded. Retry after 60 seconds."`). This gives Claude the context it needs to recover or adapt without guessing.
    </Tip>
  </Accordion>

  <Accordion title="Invalid tool call">
    An invalid tool call (for example, one that is missing required parameters) usually means that Claude didn’t have enough information to use the tool correctly. During development, the best fix is to retry the request with more detailed `description` values in your tool definitions.

    You can also continue the conversation with a `tool_result` that describes the error:

    ```json JSON
    {
      "role": "user",
      "content": [
        {
          "type": "tool_result",
          "tool_use_id": "toolu_01A09q90qw90lq917835lq9",
          "content": "Error: Missing required 'location' parameter",
          "is_error": true
        }
      ]
    }
    ```

    Claude can then call the tool again with the missing information filled in.

    <Tip>
      To make tool inputs conform to your schema, use [strict tool use](https://platform.claude.com/docs/en/agents-and-tools/tool-use/strict-tool-use) by setting `strict: true` on your tool definitions.
    </Tip>
  </Accordion>

  <Accordion title="Server tool errors">
    Unlike with client tools, you don’t send `is_error` results for server tools. When a server tool hits an error, such as a network issue during web search, the API returns the error inside the tool’s result block. In most cases, Claude then continues with another approach or an explanation for the user.

    For web search error codes, see [Web search tool errors](https://platform.claude.com/docs/en/agents-and-tools/tool-use/web-search-tool#errors).
  </Accordion>
</AccordionGroup>
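
Both client-side cases, an invalid call and a failed execution, can be handled in one wrapper. This minimal sketch checks only the `required` list of the tool’s `input_schema` rather than the full schema; `run_client_tool` and `handler` are hypothetical names.

```python
from typing import Callable


def run_client_tool(block: dict, input_schema: dict, handler: Callable[[dict], str]) -> dict:
    """Hypothetical wrapper that returns a tool_result block for success or failure."""
    result = {"type": "tool_result", "tool_use_id": block["id"]}

    # Invalid call: name the missing parameters so Claude can fill them in.
    missing = [p for p in input_schema.get("required", []) if p not in block["input"]]
    if missing:
        names = ", ".join(repr(p) for p in missing)
        message = f"Error: Missing required {names} parameter"
        return {**result, "content": message, "is_error": True}

    # Execution error: report the exception type and message instead of raising.
    try:
        return {**result, "content": handler(block["input"])}
    except Exception as exc:
        return {**result, "content": f"{type(exc).__name__}: {exc}", "is_error": True}
```

Returning a block on each path helps keep one `tool_result` for every `tool_use` block. Review exception messages before you forward them, because they can contain internal details.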

## Next steps

<CardGroup cols={3}>
  <Card title="Parallel tool use" icon="grid" href="https://platform.claude.com/docs/en/agents-and-tools/tool-use/parallel-tool-use">
    Handle responses where Claude calls several tools in a single turn.
  </Card>

  <Card title="Tool runner (SDK)" icon="wrench" href="https://platform.claude.com/docs/en/agents-and-tools/tool-use/tool-runner">
    Let the SDK manage the `tool_use` loop, result formatting, and retries for you.
  </Card>

  <Card title="Define tools" icon="hammer" href="https://platform.claude.com/docs/en/agents-and-tools/tool-use/define-tools">
    Write schemas and descriptions that steer Claude toward the right tool.
  </Card>
</CardGroup>