---
title: How tool use works
url: https://platform.claude.com/docs/en/agents-and-tools/tool-use/how-tool-use-works
description: Understand the tool use loop, where tools run, and when to use tools instead of prose.
---

This page explains the concepts behind tool use: where tools run, how the agentic loop works, and when tool use is the right approach. For hands-on guidance, start with the [Build a tool-using agent](https://platform.claude.com/docs/en/agents-and-tools/tool-use/build-a-tool-using-agent) tutorial or the [Define tools](https://platform.claude.com/docs/en/agents-and-tools/tool-use/define-tools) guide.

## The tool-use contract

Tool use is a contract between your application and the model. You specify what operations are available and what shape their inputs and outputs take; Claude determines when and how to call them. The model never runs anything on its own. It emits a structured request, your code (or Anthropic’s servers) runs the operation, and the result flows back into the conversation.

This contract makes the model behave less like a text generator and more like a function you call. Engineers with classical API experience can integrate tool use the same way they would any other typed interface: define the schema, handle the callback, return a result. The difference is that the caller on the other side is a language model choosing which function to call based on the conversation.
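The following minimal sketch maps those three steps onto code. The `get_order_status` tool, the `ORDERS` data, and the `handle_call` helper are hypothetical. The `name`, `description`, and `input_schema` keys are assumed to match the current tool definition format.

```python
import json

# 1. Define the schema. The tool and its fields are hypothetical, and the
# top-level keys are assumed to match the tool definition format.
ORDER_TOOL = {
    "name": "get_order_status",
    "description": "Look up the shipping status of an order by its ID.",
    "input_schema": {
        "type": "object",
        "properties": {"order_id": {"type": "string"}},
        "required": ["order_id"],
    },
}

# Hypothetical application data that the model never receives directly.
ORDERS = {"A-100": "shipped"}


def get_order_status(order_id: str) -> dict:
    return {"order_id": order_id, "status": ORDERS.get(order_id, "unknown")}


HANDLERS = {ORDER_TOOL["name"]: get_order_status}


def handle_call(name: str, arguments: dict) -> str:
    # 2. Handle the callback: route the tool name to a local function.
    output = HANDLERS[name](**arguments)
    # 3. Return a result: serialize it so it can go back as text.
    return json.dumps(output)


print(handle_call("get_order_status", {"order_id": "A-100"}))
```

Only `ORDER_TOOL` and the string that `handle_call` returns cross the boundary to the model.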

## Where tools run

Tools differ mainly in where their code runs. Every tool falls into one of three buckets, and the bucket determines what your application is responsible for.

### User-defined tools (client-executed)

You write the schema, run the code, and return the results. This is the most common case: the vast majority of tool-use traffic is [user-defined tools](https://platform.claude.com/docs/en/agents-and-tools/tool-use/define-tools) calling into application-specific logic.

When Claude calls one of your tools, the API response contains a `tool_use` block with the tool name and a JSON object of arguments. Your application extracts those arguments, runs the operation (a database query, an HTTP call, a file write, whatever the tool does), and sends the output back in a `tool_result` block on the next request. Claude never receives your implementation; it only receives the schema you provided and the result you returned.
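This sketch shows one way to turn a `tool_use` block into a `tool_result` block, using an in-memory database query as the operation. The `check_stock` tool, the table, and the block ID are hypothetical. The `id`, `input`, `tool_use_id`, `content`, and `is_error` fields are assumed from the Messages API block format.

```python
import sqlite3

# Hypothetical inventory table standing in for your application's database.
db = sqlite3.connect(":memory:")
db.execute("CREATE TABLE stock (sku TEXT, quantity INTEGER)")
db.execute("INSERT INTO stock VALUES ('W-1', 7)")


def check_stock(sku: str) -> str:
    row = db.execute("SELECT quantity FROM stock WHERE sku = ?", (sku,)).fetchone()
    if row is None:
        raise ValueError(f"unknown SKU: {sku}")
    return str(row[0])


def to_tool_result(block: dict) -> dict:
    # Assumed field names: tool_use_id links the result to the call's id.
    result = {"type": "tool_result", "tool_use_id": block["id"]}
    try:
        result["content"] = check_stock(**block["input"])
    except ValueError as exc:
        # Report the failure to the model instead of raising it.
        result["content"] = str(exc)
        result["is_error"] = True
    return result


# Hand-written example of a block Claude might return (the ID is made up).
tool_use = {
    "type": "tool_use",
    "id": "toolu_example",
    "name": "check_stock",
    "input": {"sku": "W-1"},
}
print(to_tool_result(tool_use))
```

Returning the error as a result keeps the conversation going and gives the model a chance to correct its arguments.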

### Anthropic-schema tools (client-executed)

For a handful of common operations (managing scratchpad memory, running shell commands, editing files, controlling a desktop or a browser), Anthropic publishes the tool schema and your application handles execution. The tools in this category are [`memory`](https://platform.claude.com/docs/en/agents-and-tools/tool-use/memory-tool), [`bash`](https://platform.claude.com/docs/en/agents-and-tools/tool-use/bash-tool), [`text_editor`](https://platform.claude.com/docs/en/agents-and-tools/tool-use/text-editor-tool), [`computer`](https://platform.claude.com/docs/en/agents-and-tools/tool-use/computer-use-tool), and [`browser`](https://platform.claude.com/docs/en/agents-and-tools/tool-use/browser-use-tool).

The execution model is identical to user-defined tools: the response contains a `tool_use` block, your code runs the operation, and you send back a `tool_result`. The reason to use an Anthropic-schema tool instead of defining your own equivalent is that these schemas are trained-in. Claude has been optimized on thousands of successful trajectories that use these exact tool signatures, so it calls them more reliably and recovers from errors more gracefully than it would with a custom tool that does the same thing. The schema is the interface the model already expects.
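As a rough sketch with `bash`, the declaration names a versioned type instead of supplying a schema, while execution stays in your code. The `bash_20250124` type string and the `command` input field are assumptions to check against the bash tool page, and `run_bash` is a hypothetical helper.

```python
import subprocess

# No input_schema here: Anthropic publishes it. The versioned type string
# is an assumption; check the bash tool page for the current value.
BASH_TOOL = {"type": "bash_20250124", "name": "bash"}


def run_bash(block: dict) -> dict:
    # Assumes the block's input carries a "command" string. This starts a
    # fresh shell per call, so no state carries over between commands.
    completed = subprocess.run(
        ["bash", "-c", block["input"]["command"]],
        capture_output=True,
        text=True,
        timeout=30,
    )
    return {
        "type": "tool_result",
        "tool_use_id": block["id"],
        "content": completed.stdout + completed.stderr,
        # One possible policy: flag any nonzero exit code as an error.
        "is_error": completed.returncode != 0,
    }


# Hand-written example call (the ID is made up).
call = {
    "type": "tool_use",
    "id": "toolu_example",
    "name": "bash",
    "input": {"command": "echo hello"},
}
print(run_bash(call))
```

A production handler would run model-chosen commands in a sandbox and handle timeouts, which this sketch leaves out.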

### Server-executed tools

For [`web_search`](https://platform.claude.com/docs/en/agents-and-tools/tool-use/web-search-tool), [`web_fetch`](https://platform.claude.com/docs/en/agents-and-tools/tool-use/web-fetch-tool), [`code_execution`](https://platform.claude.com/docs/en/agents-and-tools/tool-use/code-execution-tool), and [`tool_search`](https://platform.claude.com/docs/en/agents-and-tools/tool-use/tool-search-tool), Anthropic runs the code. You enable the tool in your request and the server handles everything else. You never construct a `tool_result` block for these tools. When a turn calls only [server tools](https://platform.claude.com/docs/en/agents-and-tools/tool-use/server-tools), the server-side loop runs the operation and feeds the output back to the model before the response reaches you. The exception is a loop that stops early, most often because it pauses.

The response you receive contains `server_tool_use` blocks showing what ran, paired with result blocks showing what came back. In the common case, execution is already complete by the time you see them, so your application’s job is to enable the tool and read the final answer rather than participate in the execution loop. The main exceptions are a paused loop ([`pause_turn`](https://platform.claude.com/docs/en/agents-and-tools/tool-use/how-tool-use-works#the-server-side-loop)) and a turn that also calls a client tool.
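The common case can be sketched with a hand-written response in place of a live API call. The `web_search_20250305` type string, the `web_search_tool_result` block name, and the `query` field are assumptions to check against the web search tool page. The IDs, the text, and the `read_response` helper are hypothetical.

```python
# Enabling a server tool needs no schema and no handler.
# The versioned type string is an assumption.
tools = [{"type": "web_search_20250305", "name": "web_search"}]

# Hand-written, simplified response; block names and IDs are assumptions.
response = {
    "stop_reason": "end_turn",
    "content": [
        {
            "type": "server_tool_use",
            "id": "srvtoolu_example",
            "name": "web_search",
            "input": {"query": "example query"},
        },
        {
            "type": "web_search_tool_result",
            "tool_use_id": "srvtoolu_example",
            "content": [],
        },
        {"type": "text", "text": "Here is what I found."},
    ],
}


def read_response(response: dict) -> tuple:
    blocks = response["content"]
    # Server calls are listed for logging only; there is nothing to execute.
    ran = [b["name"] for b in blocks if b["type"] == "server_tool_use"]
    answer = "".join(b["text"] for b in blocks if b["type"] == "text")
    return ran, answer


print(read_response(response))
```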

## The agentic loop (client tools)

Client-executed tools (both user-defined and Anthropic-schema) require your application to drive a loop. The model can’t run your code, so every tool call is a round trip: the model asks, you execute, you report back, the model continues.

The canonical shape is a `while` loop keyed on `stop_reason`:

1. Send a request with your `tools` array and the user message.
2. Claude responds with `stop_reason: "tool_use"` and one or more `tool_use` blocks.
3. Run each tool. Format the outputs as `tool_result` blocks.
4. Send a new request containing the original messages, the assistant’s response, and a user message with the `tool_result` blocks.
5. Repeat from step 2 while `stop_reason` is `"tool_use"`.

In practice, this reads as: while `stop_reason == "tool_use"`, run the tools and continue the conversation. The loop exits on any other stop reason, such as `"end_turn"`, `"max_tokens"`, `"stop_sequence"`, or `"refusal"`. At that point, Claude has either produced a final answer or stopped for another reason that your application should handle.
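A minimal sketch of that loop follows. The `send` callable is a hypothetical stand-in for your API request (which would also carry the `tools` array), and here it replays scripted responses so the example runs offline. The `add` tool and the IDs are also hypothetical.

```python
def run_agent(send, handlers: dict, user_text: str) -> tuple:
    messages = [{"role": "user", "content": user_text}]
    response = send(messages)  # Step 1: the initial request.
    while response["stop_reason"] == "tool_use":  # Steps 2 and 5.
        # Step 3: run every requested tool and wrap each output.
        results = [
            {
                "type": "tool_result",
                "tool_use_id": block["id"],
                "content": str(handlers[block["name"]](**block["input"])),
            }
            for block in response["content"]
            if block["type"] == "tool_use"
        ]
        # Step 4: extend the history with the reply and the results.
        messages.append({"role": "assistant", "content": response["content"]})
        messages.append({"role": "user", "content": results})
        response = send(messages)
    # Any other stop reason ends the loop; the caller inspects it.
    return response, messages


# Hypothetical scripted replies standing in for the API.
script = iter([
    {
        "stop_reason": "tool_use",
        "content": [
            {"type": "tool_use", "id": "toolu_1", "name": "add", "input": {"a": 2, "b": 3}},
        ],
    },
    {"stop_reason": "end_turn", "content": [{"type": "text", "text": "The sum is 5."}]},
])

final, history = run_agent(
    send=lambda messages: next(script),
    handlers={"add": lambda a, b: a + b},
    user_text="What is 2 + 3?",
)
print(final["stop_reason"])  # end_turn
```

All results from one response go back in a single user message, which also covers the case where Claude requests several tools at once.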

[Async tools](https://platform.claude.com/docs/en/agents-and-tools/tool-use/async-tools) are an optional way to handle a slow user-defined tool: you answer the call with a `tool_result` block before the tool finishes and send its output later. If you use them, adapt this loop as described in [Make tool calls async](https://platform.claude.com/docs/en/agents-and-tools/tool-use/make-tool-calls-async).

For the mechanics of building requests, handling parallel tool calls, and formatting results, see [Handle tool calls](https://platform.claude.com/docs/en/agents-and-tools/tool-use/handle-tool-calls).

## The server-side loop

Server-executed tools run their own loop inside Anthropic’s infrastructure. A single request from your application might trigger several web searches or code executions before a response comes back. The model searches, reads results, determines whether to search again, and iterates until it has what it needs, all without your application participating.

This internal loop has an iteration limit. If the model is still iterating when it hits the cap, the response comes back with `stop_reason: "pause_turn"` instead of `"end_turn"`. A paused turn means the work isn’t complete; re-send the conversation (including the paused response) to let the model continue where it left off. See [Server tools](https://platform.claude.com/docs/en/agents-and-tools/tool-use/server-tools) for the continuation pattern.
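One possible continuation loop is sketched here with scripted responses. The `send` callable and the `max_continuations` cap are hypothetical, and the sketch appends the paused response's content to the conversation as an assistant message.

```python
def finish_turn(send, messages: list, max_continuations: int = 5) -> dict:
    response = send(messages)
    for _ in range(max_continuations):  # Hypothetical client-side cap.
        if response["stop_reason"] != "pause_turn":
            break
        # Re-send the conversation with the paused content and no new user message.
        messages = messages + [{"role": "assistant", "content": response["content"]}]
        response = send(messages)
    # The result can still be paused if the cap was reached.
    return response


# Hypothetical scripted replies standing in for the API.
script = iter([
    {"stop_reason": "pause_turn", "content": [{"type": "text", "text": "Searching."}]},
    {"stop_reason": "end_turn", "content": [{"type": "text", "text": "Done."}]},
])
requests = []


def fake_send(messages: list) -> dict:
    requests.append(messages)  # Record each request for inspection.
    return next(script)


final = finish_turn(fake_send, [{"role": "user", "content": "Research this."}])
print(final["stop_reason"])  # end_turn
```

The cap keeps a long-running task from re-sending indefinitely.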

The loop also hands control back early when Claude calls a server tool and a client tool in the same group of parallel tool calls. The response then comes back with `stop_reason: "tool_use"` and a `server_tool_use` block that has no result block yet; the API runs that server tool after you return the client tool results. See [Stop reasons and fallback](https://platform.claude.com/docs/en/build-with-claude/handling-stop-reasons#tool-use) for the exact contract.
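This sketch separates the calls you must answer from the ones the API still has to run in such a mixed turn. The `get_location` tool, the IDs, and the `split_calls` helper are hypothetical, and it assumes a server result block refers to its call through `tool_use_id`.

```python
# Hand-written mixed turn: one server call and one client call in parallel.
content = [
    {
        "type": "server_tool_use",
        "id": "srvtoolu_1",
        "name": "web_search",
        "input": {"query": "example query"},
    },
    {"type": "tool_use", "id": "toolu_1", "name": "get_location", "input": {}},
]


def split_calls(content: list) -> tuple:
    # Assumption: result blocks point back to their call via tool_use_id.
    answered = {b["tool_use_id"] for b in content if "tool_use_id" in b}
    client = [b for b in content if b["type"] == "tool_use"]
    pending_server = [
        b for b in content
        if b["type"] == "server_tool_use" and b["id"] not in answered
    ]
    return client, pending_server


client_calls, pending_server = split_calls(content)

# Build results for client calls only; the output here is a placeholder.
results = [
    {"type": "tool_result", "tool_use_id": b["id"], "content": "Lisbon"}
    for b in client_calls
]
print([r["tool_use_id"] for r in results])  # ['toolu_1']
```

Filtering on `type == "tool_use"` is enough to leave the pending server call unanswered, as the contract expects.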

## When to use tools (and when not to)

Tool use fits when the task requires something the model can’t do from text alone:

* **Actions with side effects.** Sending an email, writing a file, updating a record. The model can describe these actions, but only a tool can perform them.
* **Fresh or external data.** Current prices, today’s weather, the contents of a database. Anything outside the training data or specific to your system needs a tool to fetch it.
* **Structured, guaranteed-shape outputs.** When you need a JSON object with specific fields rather than prose that happens to contain the information, a tool schema enforces the shape.
* **Calling into existing systems.** Databases, internal APIs, filesystems. Tool use is the bridge between natural-language requests and the systems that fulfill them.

A useful test: if you’re writing a regex to extract a decision from model output, that decision should have been a tool call. Parsing free-form text to recover structured intent means the structure belongs in the schema.
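The following sketch contrasts the two approaches on a hypothetical refund decision. The prose, the `record_decision` tool, and its `decision` field are all made up for illustration.

```python
import re

# Approach 1: recover the decision from hypothetical free-form output.
prose = "I would not approve this refund, so please reject it."
parsed = re.search(r"\b(approve|reject)\b", prose).group(1)
print(parsed)  # approve (the first match, and the wrong decision)

# Approach 2: move the structure into a hypothetical tool schema.
DECISION_TOOL = {
    "name": "record_decision",
    "description": "Record whether the refund is approved or rejected.",
    "input_schema": {
        "type": "object",
        "properties": {"decision": {"type": "string", "enum": ["approve", "reject"]}},
        "required": ["decision"],
    },
}


def read_decision(block: dict) -> str:
    allowed = DECISION_TOOL["input_schema"]["properties"]["decision"]["enum"]
    decision = block["input"]["decision"]
    # Check the value against the schema's enum before acting on it.
    if decision not in allowed:
        raise ValueError(f"unexpected decision: {decision}")
    return decision


# Hand-written call carrying the same intent as the prose.
call = {
    "type": "tool_use",
    "id": "toolu_example",
    "name": "record_decision",
    "input": {"decision": "reject"},
}
print(read_decision(call))  # reject
```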

Tool use doesn’t fit when:

* The model can answer from training alone. Summarization, translation, and general-knowledge questions don’t need a tool round trip.
* The interaction is one-shot Q&A with no side effects. If there’s nothing to run, there’s nothing for a tool to do.
* Tool-calling latency would dominate a trivial response. Every tool call is at least one extra round trip; for lightweight tasks the overhead can exceed the work.
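The latency point can be illustrated with a simple model for client tools: each sequential round of tool calls adds one model request plus the tool’s own run time. The model assumes every request takes the same time, and the timings are hypothetical rather than measured.

```python
def total_latency_ms(rounds: int, model_ms: int, tool_ms: int) -> int:
    # One initial request, plus one more request and one tool run per round.
    # Assumption: every model request takes the same time.
    return (rounds + 1) * model_ms + rounds * tool_ms


# Hypothetical timings: an 800 ms model request and a 5 ms tool.
print(total_latency_ms(rounds=0, model_ms=800, tool_ms=5))  # 800
print(total_latency_ms(rounds=1, model_ms=800, tool_ms=5))  # 1605
```

Under these numbers, a 5 ms operation roughly doubles the response time, and nearly all of the added cost is the extra round trip.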

## Choosing between approaches

| Approach | When to use it | What to expect | Learn more |
| ----- | ----- | ----- | ----- |
| User-defined client tools | Custom business logic, internal APIs, proprietary data | You handle execution and the agentic loop | [Define tools](https://platform.claude.com/docs/en/agents-and-tools/tool-use/define-tools) |
| Anthropic-schema client tools | Standard dev operations (bash, file editing, desktop and browser control) | You handle execution; Claude calls the tool reliably because the schema is trained-in | [Tool reference](https://platform.claude.com/docs/en/agents-and-tools/tool-use/tool-reference) |
| Server-executed tools | Web search, code sandbox, web fetch | Anthropic handles execution; you read the results instead of producing them | [Server tools](https://platform.claude.com/docs/en/agents-and-tools/tool-use/server-tools) |

## Next steps

<CardGroup>
  <Card href="https://platform.claude.com/docs/en/agents-and-tools/tool-use/build-a-tool-using-agent" title="Tutorial: Build a tool-using agent">
    Build an agent step by step from a single tool call to production.
  </Card>

  <Card href="https://platform.claude.com/docs/en/agents-and-tools/tool-use/define-tools" title="Define tools">
    Schema specification, descriptions, and `tool_choice`.
  </Card>

  <Card href="https://platform.claude.com/docs/en/agents-and-tools/tool-use/tool-reference" title="Tool reference">
    Directory of Anthropic-provided tools.
  </Card>
</CardGroup>