---
title: Parallel tool use
url: https://platform.claude.com/docs/en/agents-and-tools/tool-use/parallel-tool-use
description: Enable, format, and disable parallel tool calls, with message-history guidance and troubleshooting.
featureMetadata:
  supportedModels:
    - claude-fable-5-2
    - claude-mythos-5-2
    - claude-fable-5-1
    - claude-mythos-5-1
    - claude-fable-5
    - claude-mythos-5
    - claude-mythos-preview
    - claude-opus-5-6
    - claude-opus-5-5
    - claude-opus-5
    - claude-sonnet-5-6
    - claude-sonnet-5-5
    - claude-sonnet-5
    - claude-haiku-5-5
    - claude-haiku-4-5-20251001
    - claude-opus-4-8
    - claude-opus-4-7
    - claude-opus-4-6
    - claude-sonnet-4-6
    - claude-opus-4-5-20251101
  supportedPlatforms:
    Claude API: stable
    Amazon Bedrock: stable
    Amazon Bedrock (bedrock-runtime): stable
    Claude Platform on AWS: stable
    Claude Models on Google Cloud (Anthropic managed): stable
    Claude Models on Google Cloud (Google managed): stable
    Microsoft Foundry: stable
---

By default, Claude may call multiple tools in a single response. This page covers how to run those calls, how to format the message history so parallelism keeps working, and how to disable parallel tool use when you need to. For the single-call flow, see [Handle tool calls](https://platform.claude.com/docs/en/agents-and-tools/tool-use/handle-tool-calls).

## Execution semantics

When Claude calls tools, the response has a `stop_reason` of `tool_use` and can contain several `tool_use` blocks in a single assistant turn. How you run those calls is your decision. The API doesn’t prescribe an execution order: you can run the calls concurrently (`Promise.all`, `asyncio.gather`), sequentially in the order they appear, or in any combination that suits your tools.
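The following is a minimal sketch of the concurrent option using `asyncio.gather`. It assumes the `tool_use` blocks are plain dictionaries, and the two tool functions, the `TOOLS` registry, and the helper names are hypothetical stand-ins for your own code.

```python
import asyncio


# Hypothetical stub tools; replace them with your own implementations
async def get_weather(location: str) -> str:
    await asyncio.sleep(0.1)  # Simulate network latency
    return f"weather for {location}"


async def get_time(timezone: str) -> str:
    await asyncio.sleep(0.1)  # Simulate network latency
    return f"time in {timezone}"


# Hypothetical registry that maps tool names to implementations
TOOLS = {"get_weather": get_weather, "get_time": get_time}


async def run_call(call: dict) -> dict:
    """Run one tool_use block and always return a tool_result for it."""
    result = {"type": "tool_result", "tool_use_id": call["id"]}
    try:
        result["content"] = await TOOLS[call["name"]](**call["input"])
    except Exception as exc:
        # Report the failure to Claude instead of dropping the result
        result["is_error"] = True
        result["content"] = f"{type(exc).__name__}: {exc}"
    return result


async def run_concurrently(tool_uses: list[dict]) -> list[dict]:
    # gather runs the calls concurrently and returns results in input order
    return await asyncio.gather(*(run_call(call) for call in tool_uses))


tool_uses = [
    {"type": "tool_use", "id": "toolu_01", "name": "get_weather", "input": {"location": "Paris"}},
    {"type": "tool_use", "id": "toolu_02", "name": "get_time", "input": {"timezone": "Europe/Paris"}},
]
results = asyncio.run(run_concurrently(tool_uses))
print([r["content"] for r in results])  # ['weather for Paris', 'time in Europe/Paris']
```

Catching exceptions inside `run_call` means one failing tool doesn’t prevent the other results from being collected.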

Choose the strategy based on what your tools do. Independent, read-only operations are usually safe to run in parallel for lower latency. Tools with side effects, shared state, or ordering requirements are usually safer to run sequentially, because one call can change what a later call sees.
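One way to combine both strategies is to run each stretch of consecutive read-only calls concurrently and run every other call one at a time, in order. This is a sketch under that assumption; the `read_file` and `write_file` tools, the `READ_ONLY` set, and the in-memory `files` store are hypothetical.

```python
import asyncio
from itertools import groupby

# Hypothetical: the tools you consider free of side effects
READ_ONLY = {"read_file"}

# Hypothetical shared state that the tools read and modify
files = {"a.txt": "old", "b.txt": "hello"}


async def execute(call: dict) -> str:
    """Hypothetical stub that implements read_file and write_file."""
    await asyncio.sleep(0)  # Yield to the event loop, as real I/O would
    args = call["input"]
    if call["name"] == "write_file":
        files[args["path"]] = args["text"]
        return "ok"
    return files[args["path"]]


async def run_mixed(tool_uses: list[dict]) -> list[dict]:
    outputs = []
    # groupby splits the calls into consecutive read-only and side-effecting runs
    for read_only, group in groupby(tool_uses, key=lambda c: c["name"] in READ_ONLY):
        calls = list(group)
        if read_only:
            outputs.extend(await asyncio.gather(*(execute(c) for c in calls)))
        else:
            for call in calls:
                outputs.append(await execute(call))
    return [
        {"type": "tool_result", "tool_use_id": call["id"], "content": output}
        for call, output in zip(tool_uses, outputs)
    ]


tool_uses = [
    {"id": "toolu_01", "name": "read_file", "input": {"path": "a.txt"}},
    {"id": "toolu_02", "name": "read_file", "input": {"path": "b.txt"}},
    {"id": "toolu_03", "name": "write_file", "input": {"path": "a.txt", "text": "new"}},
    {"id": "toolu_04", "name": "read_file", "input": {"path": "a.txt"}},
]
results = asyncio.run(run_mixed(tool_uses))
print([r["content"] for r in results])  # ['old', 'hello', 'ok', 'new']
```

Because a write finishes before the next group starts, the read that follows it sees the updated value, while the two reads before it can still overlap.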

Whichever strategy you use, return one `tool_result` for each `tool_use` block, all together in the next user message. Match each result to its call with `tool_use_id`, and put every `tool_result` block before any text content in that message. See [Handle tool calls](https://platform.claude.com/docs/en/agents-and-tools/tool-use/handle-tool-calls) for the full formatting rules. If you choose not to run a particular call (for example, because you ran the batch sequentially and an earlier call failed), still return a `tool_result` for it with `is_error: true` and a brief explanation.

```json
{
  "type": "tool_result",
  "tool_use_id": "toolu_02",
  "is_error": true,
  "content": "Not executed: the preceding write_file call failed."
}
```
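These formatting rules can be sketched as a small helper that builds the next user message. It assumes plain-dictionary content blocks; `build_results_message`, its parameters, and the sample calls are hypothetical.

```python
# Hypothetical helper: outputs maps tool_use_id to (text, is_error) for calls that ran
def build_results_message(assistant_content, outputs, skip_reason, note=None):
    content = []
    for block in assistant_content:
        if block["type"] != "tool_use":
            continue
        # Calls that never ran still get a result, marked as an error
        text, is_error = outputs.get(block["id"], (skip_reason, True))
        result = {"type": "tool_result", "tool_use_id": block["id"], "content": text}
        if is_error:
            result["is_error"] = True
        content.append(result)
    if note:
        # Any text goes after every tool_result block
        content.append({"type": "text", "text": note})
    return {"role": "user", "content": content}


# Hypothetical assistant turn with two calls; only the first one ran, and it failed
assistant_content = [
    {"type": "text", "text": "I'll write the file, then read it back."},
    {"type": "tool_use", "id": "toolu_01", "name": "write_file", "input": {}},
    {"type": "tool_use", "id": "toolu_02", "name": "read_file", "input": {}},
]
message = build_results_message(
    assistant_content,
    outputs={"toolu_01": ("Permission denied", True)},
    skip_reason="Not executed: the preceding write_file call failed.",
    note="Try a different path.",
)
print([b["type"] for b in message["content"]])  # ['tool_result', 'tool_result', 'text']
```

Iterating over the `tool_use` blocks, rather than over the outputs, guarantees that no call is left without a result.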

The [computer use tool](https://platform.claude.com/docs/en/agents-and-tools/tool-use/computer-use-tool#batch-actions) and the [browser use tool](https://platform.claude.com/docs/en/agents-and-tools/tool-use/browser-use-tool#batch-actions) are stricter. When Claude returns several of their member tool calls in one turn (a batch action), run them sequentially in the order they appear and stop at the first failure; each tool defines the exact text to return for the calls you skip.
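A minimal sketch of that stop-at-first-failure loop for the browser use tool follows. The `run_batch` and `perform` functions and the step names are hypothetical, and the skip text is a placeholder; use the exact text and result format from the tool’s own page.

```python
# Placeholder only: substitute the exact text that the tool's documentation defines
SKIPPED_TEXT = "<skip text defined by the tool>"


def run_batch(tool_uses, perform, skipped_text):
    """Run calls in order and skip everything after the first failure."""
    results = []
    failed = False
    for call in tool_uses:
        result = {
            "type": "tool_result",
            "tool_use_id": call["id"],
            "toolset_name": "browser",
        }
        if failed:
            # Skipped calls are reported with is_error set
            result.update(is_error=True, content=skipped_text)
        else:
            try:
                result["content"] = perform(call)
            except Exception as exc:
                failed = True
                result.update(is_error=True, content=str(exc))
        results.append(result)
    return results


executed = []


def perform(call):
    """Hypothetical action runner that fails on step_b."""
    executed.append(call["name"])
    if call["name"] == "step_b":
        raise RuntimeError("step_b failed")
    return "ok"


batch = [
    {"id": "toolu_01", "name": "step_a"},
    {"id": "toolu_02", "name": "step_b"},
    {"id": "toolu_03", "name": "step_c"},
]
results = run_batch(batch, perform, SKIPPED_TEXT)
print(executed)  # ['step_a', 'step_b']
```

`step_c` never runs, but it still receives a `tool_result`, so the user message answers all three calls.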

[Async tools](https://platform.claude.com/docs/en/agents-and-tools/tool-use/async-tools) are an optional feature for slow custom tools. With async tools, a call’s `tool_result` block in the next user message can have `status: "running"`, and you send the tool’s output in later messages.
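The sketch below shows one way to start a slow tool in the background while answering a fast one right away. The `ASYNC_TOOLS` set, `run_tool`, and the tool names are hypothetical; the async tools page defines the required fields and the format of the later messages.

```python
import asyncio

# Hypothetical: the slow tools whose calls you answer with status "running"
ASYNC_TOOLS = {"build_report"}


async def run_tool(call: dict) -> str:
    """Hypothetical stub; build_report is the slow tool."""
    await asyncio.sleep(0.2 if call["name"] == "build_report" else 0)
    return f"{call['name']} finished"


async def start_calls(tool_uses: list[dict]):
    results, background = [], {}
    for call in tool_uses:
        result = {"type": "tool_result", "tool_use_id": call["id"]}
        if call["name"] in ASYNC_TOOLS:
            # Keep the task so its output can be sent in a later message
            background[call["id"]] = asyncio.create_task(run_tool(call))
            # The first result says that the call started and is still running
            result["content"] = f"Started {call['name']}. It is still running."
            result["status"] = "running"
        else:
            result["content"] = await run_tool(call)
        results.append(result)
    return results, background


async def main():
    tool_uses = [
        {"id": "toolu_01", "name": "build_report"},
        {"id": "toolu_02", "name": "get_time"},
    ]
    results, background = await start_calls(tool_uses)
    # Send `results` in the next user message here, then collect the slow output
    later = {call_id: await task for call_id, task in background.items()}
    return results, later


results, later = asyncio.run(main())
print(later)  # {'toolu_01': 'build_report finished'}
```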

## Test parallel tool calls

<Note>
  **Use the Tool Runner for most applications:** the SDK [Tool Runner](https://platform.claude.com/docs/en/agents-and-tools/tool-use/tool-runner) handles responses with multiple tool calls and formats the results for you, so you don’t have to write this handling yourself. Use the manual pattern on this page when you need direct control over how the calls run, such as custom batching, ordering, or error handling.
</Note>

The following script sends a request that should trigger parallel tool calls, checks whether the response contains more than one `tool_use` block, and returns simulated tool results in the format that keeps parallelism working. Run it with `ANTHROPIC_API_KEY` set in your environment:

<CodeGroup exclude="shell">
  <CodeGroupItem language="cURL">
    This end-to-end test needs more logic than a single shell command. Use the [Anthropic SDK](https://platform.claude.com/docs/en/cli-sdks-libraries/overview) to run it. The request it sends is a standard tool use request with two tools defined.
  </CodeGroupItem>

  <CodeGroupItem language="CLI">
    This end-to-end test needs more logic than a single shell command. Use the [Anthropic SDK](https://platform.claude.com/docs/en/cli-sdks-libraries/overview) to run it.
  </CodeGroupItem>

  ```python Python
  from anthropic import Anthropic

  client = Anthropic()

  # Define tools
  tools = [
      {
          "name": "get_weather",
          "description": "Get the current weather in a given location",
          "input_schema": {
              "type": "object",
              "properties": {
                  "location": {
                      "type": "string",
                      "description": "The city and state, e.g. San Francisco, CA",
                  }
              },
              "required": ["location"],
          },
      },
      {
          "name": "get_time",
          "description": "Get the current time in a given timezone",
          "input_schema": {
              "type": "object",
              "properties": {
                  "timezone": {
                      "type": "string",
                      "description": "The timezone, e.g. America/New_York",
                  }
              },
              "required": ["timezone"],
          },
      },
  ]

  # Test conversation with parallel tool calls
  messages = [
      {
          "role": "user",
          "content": "What's the weather in SF and NYC, and what time is it there?",
      }
  ]

  # Make initial request
  print("Requesting parallel tool calls...")
  response = client.messages.create(
      model="claude-opus-5-6", max_tokens=1024, messages=messages, tools=tools
  )

  # Check for parallel tool calls
  tool_uses = [block for block in response.content if block.type == "tool_use"]
  print(f"\n✓ Claude made {len(tool_uses)} tool calls")

  if len(tool_uses) > 1:
      print("✓ Parallel tool calls detected!")
      for tool in tool_uses:
          print(f"  - {tool.name}: {tool.input}")
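  else:
      print("✗ No parallel tool calls detected")

  # With no tool calls there are no results to send, so stop here
  if not tool_uses:
      raise SystemExit(1)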

  # Simulate tool execution and format results correctly
  tool_results = []
  for tool_use in tool_uses:
      if tool_use.name == "get_weather":
          if "San Francisco" in str(tool_use.input):
              result = "San Francisco: 68°F, partly cloudy"
          else:
              result = "New York: 45°F, clear skies"
      else:  # get_time
          if "Los_Angeles" in str(tool_use.input):
              result = "2:30 PM PST"
          else:
              result = "5:30 PM EST"

      tool_results.append(
          {"type": "tool_result", "tool_use_id": tool_use.id, "content": result}
      )

  # Continue conversation with tool results
  messages.extend(
      [
          {"role": "assistant", "content": response.content},
          {"role": "user", "content": tool_results},  # All results in one message!
      ]
  )

  # Get final response
  print("\nGetting final response...")
  final_response = client.messages.create(
      model="claude-opus-5-6", max_tokens=1024, messages=messages, tools=tools
  )

  # Fall back to an empty string if the response has no text block
  final_text = next(
      (block.text for block in final_response.content if block.type == "text"), ""
  )
  print(f"\nClaude's response:\n{final_text}")

  # Verify formatting
  print("\n--- Verification ---")
  print(f"✓ Tool results sent in single user message: {len(tool_results)} results")
  print("✓ No text before tool results in content array")
  print("✓ Conversation formatted correctly for future parallel tool use")
  ```

  ```typescript TypeScript
  import Anthropic from "@anthropic-ai/sdk";

  const client = new Anthropic();

  // Define tools
  const tools: Anthropic.Tool[] = [
    {
      name: "get_weather",
      description: "Get the current weather in a given location",
      input_schema: {
        type: "object" as const,
        properties: {
          location: {
            type: "string",
            description: "The city and state, e.g. San Francisco, CA"
          }
        },
        required: ["location"]
      }
    },
    {
      name: "get_time",
      description: "Get the current time in a given timezone",
      input_schema: {
        type: "object" as const,
        properties: {
          timezone: {
            type: "string",
            description: "The timezone, e.g. America/New_York"
          }
        },
        required: ["timezone"]
      }
    }
  ];

  // Make initial request
  console.log("Requesting parallel tool calls...");
  const response = await client.messages.create({
    model: "claude-opus-5-6",
    max_tokens: 1024,
    messages: [
      {
        role: "user",
        content: "What's the weather in SF and NYC, and what time is it there?"
      }
    ],
    tools: tools
  });

  // Check for parallel tool calls
  const toolUses = response.content.filter((block) => block.type === "tool_use");
  console.log(`\n✓ Claude made ${toolUses.length} tool calls`);

  if (toolUses.length > 1) {
    console.log("✓ Parallel tool calls detected!");
    for (const tool of toolUses) {
      if (tool.type === "tool_use") {
        console.log(`  - ${tool.name}: ${JSON.stringify(tool.input)}`);
      }
    }
  } else {
    console.log("✗ No parallel tool calls detected");
  }

  // Simulate tool execution and format results correctly
  const toolResults: Anthropic.ToolResultBlockParam[] = toolUses
    .filter((block) => block.type === "tool_use")
    .map((toolUse) => {
      const input = toolUse.input as Record<string, string>;
      let result: string;
      if (toolUse.name === "get_weather") {
        result = input.location?.includes("San Francisco")
          ? "San Francisco: 68F, partly cloudy"
          : "New York: 45F, clear skies";
      } else {
        result = input.timezone?.includes("Los_Angeles") ? "2:30 PM PST" : "5:30 PM EST";
      }

      return {
        type: "tool_result" as const,
        tool_use_id: toolUse.id,
        content: result
      };
    });

  // Get final response with correct formatting
  console.log("\nGetting final response...");
  const finalResponse = await client.messages.create({
    model: "claude-opus-5-6",
    max_tokens: 1024,
    messages: [
      {
        role: "user",
        content: "What's the weather in SF and NYC, and what time is it there?"
      },
      { role: "assistant", content: response.content },
      { role: "user", content: toolResults }
    ],
    tools: tools
  });

  for (const block of finalResponse.content) {
    if (block.type === "text") {
      console.log(`\nClaude's response:\n${block.text}`);
    }
  }

  // Verify formatting
  console.log("\n--- Verification ---");
  console.log(`✓ Tool results sent in single user message: ${toolResults.length} results`);
  console.log("✓ No text before tool results in content array");
  console.log("✓ Conversation formatted correctly for future parallel tool use");
  ```

  ```csharp C#
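  using System;
  using System.Collections.Generic;
  using System.Linq;
  using System.Text.Json;
  using Anthropic;
  using Anthropic.Models.Messages;

  AnthropicClient client = new();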

  var tools = new List<ToolUnion>
  {
      new ToolUnion(new Tool()
      {
          Name = "get_weather",
          Description = "Get the current weather in a given location",
          InputSchema = new InputSchema()
          {
              Properties = new Dictionary<string, JsonElement>
              {
                  ["location"] = JsonSerializer.SerializeToElement(new { type = "string", description = "The city and state, e.g. San Francisco, CA" }),
              },
              Required = ["location"],
          },
      }),
      new ToolUnion(new Tool()
      {
          Name = "get_time",
          Description = "Get the current time in a given timezone",
          InputSchema = new InputSchema()
          {
              Properties = new Dictionary<string, JsonElement>
              {
                  ["timezone"] = JsonSerializer.SerializeToElement(new { type = "string", description = "The timezone, e.g. America/New_York" }),
              },
              Required = ["timezone"],
          },
      }),
  };

  Console.WriteLine("Requesting parallel tool calls...");
  var parameters = new MessageCreateParams
  {
      Model = Model.ClaudeOpus5_6,
      MaxTokens = 1024,
      Messages = [new UserMessageParam { Content = "What's the weather in SF and NYC, and what time is it there?" }],
      Tools = tools
  };

  var response = await client.Messages.Create(parameters);

  var toolUses = new List<ToolUseBlock>();
  foreach (var block in response.Content)
  {
      if (block.TryPickToolUse(out var toolUse))
      {
          toolUses.Add(toolUse);
      }
  }
  Console.WriteLine($"\n✓ Claude made {toolUses.Count} tool calls");

  if (toolUses.Count > 1)
  {
      Console.WriteLine("✓ Parallel tool calls detected!");
      foreach (var tool in toolUses)
      {
          Console.WriteLine($"  - {tool.Name}: {JsonSerializer.Serialize(tool.Input)}");
      }
  }
  else
  {
      Console.WriteLine("✗ No parallel tool calls detected");
  }

  var toolResults = new List<ContentBlockParam>();
  foreach (var toolUse in toolUses)
  {
      string result;
      if (toolUse.Name == "get_weather")
      {
          result = JsonSerializer.Serialize(toolUse.Input).Contains("San Francisco")
              ? "San Francisco: 68°F, partly cloudy"
              : "New York: 45°F, clear skies";
      }
      else
      {
          result = JsonSerializer.Serialize(toolUse.Input).Contains("Los_Angeles")
              ? "2:30 PM PST"
              : "5:30 PM EST";
      }

      toolResults.Add(new ContentBlockParam(new ToolResultBlockParam()
      {
          ToolUseID = toolUse.ID,
          Content = result,
      }));
  }

  Console.WriteLine("\nGetting final response...");
  var finalParameters = new MessageCreateParams
  {
      Model = Model.ClaudeOpus5_6,
      MaxTokens = 1024,
      Messages = [
          new UserMessageParam { Content = "What's the weather in SF and NYC, and what time is it there?" },
          new AssistantMessageParam { Content = response.Content.Select(block => new ContentBlockParam(block.Json)).ToList() },
          new UserMessageParam { Content = toolResults }
      ],
      Tools = tools
  };

  var finalResponse = await client.Messages.Create(finalParameters);
  var text = finalResponse.Content.Select(block => block.Value).OfType<TextBlock>().FirstOrDefault();
  Console.WriteLine($"\nClaude's response:\n{text?.Text}");

  Console.WriteLine("\n--- Verification ---");
  Console.WriteLine($"✓ Tool results sent in single user message: {toolResults.Count} results");
  Console.WriteLine("✓ No text before tool results in content array");
  Console.WriteLine("✓ Conversation formatted correctly for future parallel tool use");
  ```

  ```go Go
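  // Place this code inside func main() in package main. It imports "context",
  // "encoding/json", "fmt", "log", "strings", and
  // "github.com/anthropics/anthropic-sdk-go/v2".
  client := anthropic.NewClient()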

  tools := []anthropic.ToolUnionParam{
  	{OfTool: &anthropic.ToolParam{
  		Name:        "get_weather",
  		Description: anthropic.String("Get the current weather in a given location"),
  		InputSchema: anthropic.ToolInputSchemaParam{
  			Properties: map[string]any{
  				"location": map[string]any{
  					"type":        "string",
  					"description": "The city and state, e.g. San Francisco, CA",
  				},
  			},
  			Required: []string{"location"},
  		},
  	}},
  	{OfTool: &anthropic.ToolParam{
  		Name:        "get_time",
  		Description: anthropic.String("Get the current time in a given timezone"),
  		InputSchema: anthropic.ToolInputSchemaParam{
  			Properties: map[string]any{
  				"timezone": map[string]any{
  					"type":        "string",
  					"description": "The timezone, e.g. America/New_York",
  				},
  			},
  			Required: []string{"timezone"},
  		},
  	}},
  }

  fmt.Println("Requesting parallel tool calls...")
  response, err := client.Messages.New(context.TODO(), anthropic.MessageNewParams{
  	Model:     anthropic.ModelClaudeOpus5_6,
  	MaxTokens: 1024,
  	Messages: []anthropic.MessageParam{
  		anthropic.NewUserMessage(anthropic.NewTextBlock("What's the weather in SF and NYC, and what time is it there?")),
  	},
  	Tools: tools,
  })
  if err != nil {
  	log.Fatal(err)
  }

  // Find tool use blocks using type switch
  type toolUseInfo struct {
  	ID    string
  	Name  string
  	Input json.RawMessage
  }
  var toolUses []toolUseInfo
  for _, block := range response.Content {
  	switch variant := block.AsAny().(type) {
  	case anthropic.ToolUseBlock:
  		toolUses = append(toolUses, toolUseInfo{
  			ID:    variant.ID,
  			Name:  variant.Name,
  			Input: variant.Input,
  		})
  	}
  }

  fmt.Printf("\n✓ Claude made %d tool calls\n", len(toolUses))

  if len(toolUses) > 1 {
  	fmt.Println("✓ Parallel tool calls detected!")
  	for _, tool := range toolUses {
  		fmt.Printf("  - %s: %s\n", tool.Name, string(tool.Input))
  	}
  } else {
  	fmt.Println("✗ No parallel tool calls detected")
  }

  // Build tool results
  var toolResults []anthropic.ContentBlockParamUnion
  for _, toolUse := range toolUses {
  	var result string
  	inputStr := string(toolUse.Input)

  	if toolUse.Name == "get_weather" {
  		if strings.Contains(inputStr, "San Francisco") {
  			result = "San Francisco: 68°F, partly cloudy"
  		} else {
  			result = "New York: 45°F, clear skies"
  		}
  	} else {
  		if strings.Contains(inputStr, "Los_Angeles") {
  			result = "2:30 PM PST"
  		} else {
  			result = "5:30 PM EST"
  		}
  	}

  	toolResults = append(toolResults, anthropic.NewToolResultBlock(toolUse.ID, result, false))
  }

  fmt.Println("\nGetting final response...")
  finalResponse, err := client.Messages.New(context.TODO(), anthropic.MessageNewParams{
  	Model:     anthropic.ModelClaudeOpus5_6,
  	MaxTokens: 1024,
  	Messages: []anthropic.MessageParam{
  		anthropic.NewUserMessage(anthropic.NewTextBlock("What's the weather in SF and NYC, and what time is it there?")),
  		response.ToParam(),
  		anthropic.NewUserMessage(toolResults...),
  	},
  	Tools: tools,
  })
  if err != nil {
  	log.Fatal(err)
  }

  var finalText string
  for _, block := range finalResponse.Content {
  	if textBlock, ok := block.AsAny().(anthropic.TextBlock); ok {
  		finalText = textBlock.Text
  		break
  	}
  }

  fmt.Printf("\nClaude's response:\n%s\n", finalText)

  fmt.Println("\n--- Verification ---")
  fmt.Printf("✓ Tool results sent in single user message: %d results\n", len(toolResults))
  fmt.Println("✓ No text before tool results in content array")
  fmt.Println("✓ Conversation formatted correctly for future parallel tool use")
  ```

  ```java Java
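  // Place this code inside a main method (IO.println requires Java 25 or later). It imports
  // com.anthropic.client.AnthropicClient, com.anthropic.client.okhttp.AnthropicOkHttpClient,
  // com.anthropic.core.JsonValue, com.anthropic.models.messages.*,
  // com.anthropic.models.messages.Tool.InputSchema, and java.util.*.
  AnthropicClient client = AnthropicOkHttpClient.fromEnv();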

  Tool weatherTool = Tool.builder()
      .name("get_weather")
      .description("Get the current weather in a given location")
      .inputSchema(InputSchema.builder()
          .properties(JsonValue.from(Map.of(
              "location", Map.of(
                  "type", "string",
                  "description", "The city and state, e.g. San Francisco, CA"
              )
          )))
          .putAdditionalProperty("required", JsonValue.from(List.of("location")))
          .build())
      .build();

  Tool timeTool = Tool.builder()
      .name("get_time")
      .description("Get the current time in a given timezone")
      .inputSchema(InputSchema.builder()
          .properties(JsonValue.from(Map.of(
              "timezone", Map.of(
                  "type", "string",
                  "description", "The timezone, e.g. America/New_York"
              )
          )))
          .putAdditionalProperty("required", JsonValue.from(List.of("timezone")))
          .build())
      .build();

  MessageCreateParams params = MessageCreateParams.builder()
      .model(Model.CLAUDE_OPUS_5_6)
      .maxTokens(1024L)
      .addTool(weatherTool)
      .addTool(timeTool)
      .addUserMessage("What's the weather in SF and NYC, and what time is it there?")
      .build();

  IO.println("Requesting parallel tool calls...");
  Message response = client.messages().create(params);

  List<ToolUseBlock> toolUses = new ArrayList<>();
  for (ContentBlock block : response.content()) {
      if (block.toolUse().isPresent()) {
          toolUses.add(block.toolUse().get());
      }
  }

  IO.println("\n✓ Claude made " + toolUses.size() + " tool calls");

  if (toolUses.size() > 1) {
      IO.println("✓ Parallel tool calls detected!");
      for (ToolUseBlock tool : toolUses) {
          IO.println("  - " + tool.name() + ": " + tool._input());
      }
  } else {
      IO.println("✗ No parallel tool calls detected");
  }

  List<ContentBlockParam> toolResults = new ArrayList<>();
  for (ToolUseBlock toolUse : toolUses) {
      String result;
      if (toolUse.name().equals("get_weather")) {
          String location = toolUse._input().toString();
          result = location.contains("San Francisco")
              ? "San Francisco: 68°F, partly cloudy"
              : "New York: 45°F, clear skies";
      } else {
          String timezone = toolUse._input().toString();
          result = timezone.contains("Los_Angeles")
              ? "2:30 PM PST"
              : "5:30 PM EST";
      }
      toolResults.add(ContentBlockParam.ofToolResult(
          ToolResultBlockParam.builder()
              .toolUseId(toolUse.id())
              .content(result)
              .build()
      ));
  }

  IO.println("\nGetting final response...");
  MessageCreateParams finalParams = MessageCreateParams.builder()
      .model(Model.CLAUDE_OPUS_5_6)
      .maxTokens(1024L)
      .addTool(weatherTool)
      .addTool(timeTool)
      .addUserMessage("What's the weather in SF and NYC, and what time is it there?")
      .addMessage(response)
      .addUserMessageOfContentBlockParams(toolResults)
      .build();

  Message finalResponse = client.messages().create(finalParams);
  finalResponse.content().stream()
      .flatMap(block -> block.text().stream())
      .forEach(textBlock -> IO.println("\nClaude's response:\n" + textBlock.text()));

  IO.println("\n--- Verification ---");
  IO.println("✓ Tool results sent in single user message: " + toolResults.size() + " results");
  IO.println("✓ No text before tool results in content array");
  IO.println("✓ Conversation formatted correctly for future parallel tool use");
  ```

  ```php PHP
  <?php

  require_once __DIR__ . '/vendor/autoload.php';

  use Anthropic\Client;

  $client = new Client();

  $tools = [
      [
          'name' => 'get_weather',
          'description' => 'Get the current weather in a given location',
          'input_schema' => [
              'type' => 'object',
              'properties' => [
                  'location' => [
                      'type' => 'string',
                      'description' => 'The city and state, e.g. San Francisco, CA'
                  ]
              ],
              'required' => ['location']
          ]
      ],
      [
          'name' => 'get_time',
          'description' => 'Get the current time in a given timezone',
          'input_schema' => [
              'type' => 'object',
              'properties' => [
                  'timezone' => [
                      'type' => 'string',
                      'description' => 'The timezone, e.g. America/New_York'
                  ]
              ],
              'required' => ['timezone']
          ]
      ]
  ];

  echo "Requesting parallel tool calls...\n";
  $response = $client->messages->create(
      maxTokens: 1024,
      messages: [
          ['role' => 'user', 'content' => "What's the weather in SF and NYC, and what time is it there?"]
      ],
      model: 'claude-opus-5-6',
      tools: $tools,
  );

  $toolUses = array_filter($response->content, fn($block) => $block->type === 'tool_use');
  echo "\n✓ Claude made " . count($toolUses) . " tool calls\n";

  if (count($toolUses) > 1) {
      echo "✓ Parallel tool calls detected!\n";
      foreach ($toolUses as $tool) {
          echo "  - {$tool->name}: " . json_encode($tool->input) . "\n";
      }
  } else {
      echo "✗ No parallel tool calls detected\n";
  }

  $toolResults = [];
  foreach ($toolUses as $toolUse) {
      if ($toolUse->name === 'get_weather') {
          $result = str_contains(json_encode($toolUse->input), 'San Francisco')
              ? 'San Francisco: 68°F, partly cloudy'
              : 'New York: 45°F, clear skies';
      } else {
          $result = str_contains(json_encode($toolUse->input), 'Los_Angeles')
              ? '2:30 PM PST'
              : '5:30 PM EST';
      }

      $toolResults[] = [
          'type' => 'tool_result',
          'tool_use_id' => $toolUse->id,
          'content' => $result
      ];
  }

  echo "\nGetting final response...\n";
  $finalResponse = $client->messages->create(
      maxTokens: 1024,
      messages: [
          ['role' => 'user', 'content' => "What's the weather in SF and NYC, and what time is it there?"],
          ['role' => 'assistant', 'content' => $response->content],
          ['role' => 'user', 'content' => $toolResults]
      ],
      model: 'claude-opus-5-6',
      tools: $tools,
  );

  $textBlock = array_find($finalResponse->content, static fn ($block): bool => $block->type === 'text');
  echo "\nClaude's response:\n{$textBlock->text}\n";

  echo "\n--- Verification ---\n";
  echo '✓ Tool results sent in single user message: ' . count($toolResults) . " results\n";
  echo "✓ No text before tool results in content array\n";
  echo "✓ Conversation formatted correctly for future parallel tool use\n";
  ```

  ```ruby Ruby
  require "anthropic"

  client = Anthropic::Client.new

  tools = [
    {
      name: "get_weather",
      description: "Get the current weather in a given location",
      input_schema: {
        type: "object",
        properties: {
          location: {
            type: "string",
            description: "The city and state, e.g. San Francisco, CA"
          }
        },
        required: ["location"]
      }
    },
    {
      name: "get_time",
      description: "Get the current time in a given timezone",
      input_schema: {
        type: "object",
        properties: {
          timezone: {
            type: "string",
            description: "The timezone, e.g. America/New_York"
          }
        },
        required: ["timezone"]
      }
    }
  ]

  puts "Requesting parallel tool calls..."
  response = client.messages.create(
    model: Anthropic::Model::CLAUDE_OPUS_5_6,
    max_tokens: 1024,
    messages: [
      { role: "user", content: "What's the weather in SF and NYC, and what time is it there?" }
    ],
    tools: tools
  )

  tool_uses = response.content.select { |block| block.type == :tool_use }
  puts "\n✓ Claude made #{tool_uses.length} tool calls"

  if tool_uses.length > 1
    puts "✓ Parallel tool calls detected!"
    tool_uses.each do |tool|
      puts "  - #{tool.name}: #{tool.input}"
    end
  else
    puts "✗ No parallel tool calls detected"
  end

  tool_results = tool_uses.map do |tool_use|
    result = if tool_use.name == "get_weather"
      location = tool_use.input[:location].to_s
      location.include?("San Francisco") ? "San Francisco: 68°F, partly cloudy" : "New York: 45°F, clear skies"
    else
      timezone = tool_use.input[:timezone].to_s
      timezone.include?("Los_Angeles") ? "2:30 PM PST" : "5:30 PM EST"
    end

    {
      type: "tool_result",
      tool_use_id: tool_use.id,
      content: result
    }
  end

  puts "\nGetting final response..."
  final_response = client.messages.create(
    model: Anthropic::Model::CLAUDE_OPUS_5_6,
    max_tokens: 1024,
    messages: [
      { role: "user", content: "What's the weather in SF and NYC, and what time is it there?" },
      { role: "assistant", content: response.content },
      { role: "user", content: tool_results }
    ],
    tools: tools
  )

  final_text = final_response.content.find { |block| block.type == :text }
  puts "\nClaude's response:\n#{final_text.text}"

  puts "\n--- Verification ---"
  puts "✓ Tool results sent in single user message: #{tool_results.length} results"
  puts "✓ No text before tool results in content array"
  puts "✓ Conversation formatted correctly for future parallel tool use"
  ```

  ```rust Rust
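  // cargo add anthropic schemars serde tokio --features anthropic/schemars,serde/derive,tokio/macros,tokio/rt-multi-thread
  // Also import Client, MessageCreateParams, MessageParam, Model, and Tool from the anthropic crate.
  use schemars::JsonSchema;
  use serde::Deserialize;
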
  #[derive(Deserialize, JsonSchema)]
  struct GetWeather {
      /// The city and state, e.g. San Francisco, CA
      location: String,
  }

  #[derive(Deserialize, JsonSchema)]
  struct GetTime {
      /// The timezone, e.g. America/New_York
      timezone: String,
  }

  #[tokio::main]
  async fn main() -> anthropic::Result<()> {
      let client = Client::from_env()?;

      // Define tools
      let get_weather = Tool::for_type::<GetWeather>("get_weather")
          .description("Get the current weather in a given location");

      let get_time = Tool::for_type::<GetTime>("get_time")
          .description("Get the current time in a given timezone");

      // Test conversation with parallel tool calls
      let question =
          MessageParam::user("What's the weather in SF and NYC, and what time is it there?");
      let params = MessageCreateParams::builder()
          .model(Model::ClaudeOpus5_6)
          .max_tokens(1024)
          .messages([question])
          .tools([get_weather, get_time])
          .build();

      // Make initial request
      println!("Requesting parallel tool calls...");
      let response = client.messages().create(&params).await?;

      // Check for parallel tool calls
      let call_count = response.tool_uses().count();
      println!("\n✓ Claude made {call_count} tool calls");

      if call_count > 1 {
          println!("✓ Parallel tool calls detected!");
          for call in response.tool_uses() {
              println!("  - {}: {}", call.name, call.input);
          }
      } else {
          println!("✗ No parallel tool calls detected");
      }

      // Simulate tool execution and format results correctly
      let tool_results = response
          .tool_uses()
          .map(|call| -> anthropic::Result<_> {
              let result = if call.name == "get_weather" {
                  let GetWeather { location } = call.parse_input()?;
                  if location.contains("San Francisco") {
                      "San Francisco: 68°F, partly cloudy"
                  } else {
                      "New York: 45°F, clear skies"
                  }
              } else {
                  let GetTime { timezone } = call.parse_input()?;
                  if timezone.contains("Los_Angeles") {
                      "2:30 PM PST"
                  } else {
                      "5:30 PM EST"
                  }
              };
              Ok(call.result(result))
          })
          .collect::<anthropic::Result<Vec<_>>>()?;

      // Continue conversation with tool results
      let params = params
          .add_message(response)
          .add_message(MessageParam::user(tool_results)); // All results in one message!

      // Get final response
      println!("\nGetting final response...");
      let final_response = client.messages().create(params).await?;
      println!("\nClaude's response:\n{}", final_response.text());

      // Verify formatting
      println!("\n--- Verification ---");
      println!("✓ Tool results sent in single user message: {call_count} results");
      println!("✓ No text before tool results in content array");
      println!("✓ Conversation formatted correctly for future parallel tool use");
      Ok(())
  }
  ```
</CodeGroup>

The summary lines at the end print unconditionally rather than inspecting the request. They restate the two formatting rules that keep parallelism working: all tool results go in a single user message, and no text content appears before the tool results in that message.
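To enforce both rules before you send a request, you could run a check like this sketch. It assumes both messages use plain-dictionary content blocks (convert SDK objects first), and `find_problems` is a hypothetical helper, not part of the SDK.

```python
from collections import Counter


# Hypothetical helper: returns a list of formatting problems (empty if none)
def find_problems(assistant_message: dict, user_message: dict) -> list[str]:
    problems = []
    call_ids = [b["id"] for b in assistant_message["content"] if b["type"] == "tool_use"]
    blocks = user_message["content"]
    result_ids = [b["tool_use_id"] for b in blocks if b["type"] == "tool_result"]

    # Rule 1: this one message holds exactly one result per call
    if Counter(call_ids) != Counter(result_ids):
        problems.append("results do not match tool calls one-to-one")

    # Rule 2: no tool_result appears after the first text block
    types = [b["type"] for b in blocks]
    if "text" in types and "tool_result" in types[types.index("text"):]:
        problems.append("text appears before a tool_result")
    return problems


assistant = {
    "role": "assistant",
    "content": [
        {"type": "tool_use", "id": "toolu_01", "name": "get_weather", "input": {}},
        {"type": "tool_use", "id": "toolu_02", "name": "get_time", "input": {}},
    ],
}
first = {"type": "tool_result", "tool_use_id": "toolu_01", "content": "a"}
second = {"type": "tool_result", "tool_use_id": "toolu_02", "content": "b"}
text = {"type": "text", "text": "Here are the results."}

print(find_problems(assistant, {"role": "user", "content": [first, second, text]}))  # []
print(find_problems(assistant, {"role": "user", "content": [text, first, second]}))
# ['text appears before a tool_result']
```

Comparing counts rather than sets also catches a call that was answered twice.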

## Maximizing parallel tool use

Claude 4 and later models make parallel tool calls by default when a request benefits from multiple tools. For all models, you can increase the likelihood of parallel tool calls with targeted prompting:

<AccordionGroup>
  <Accordion title="System prompts for parallel tool use">
    For Claude 4 and later models, add this to your system prompt:

    ```text wrap
    For maximum efficiency, whenever you need to perform multiple independent operations, invoke all relevant tools simultaneously rather than sequentially.
    ```

    For even stronger parallel tool use (recommended if the default isn’t sufficient), use:

    ```text wrap
    <use_parallel_tool_calls>
    For maximum efficiency, whenever you perform multiple independent operations, invoke all relevant tools simultaneously rather than sequentially. Prioritize calling tools in parallel whenever possible. For example, when reading 3 files, run 3 tool calls in parallel to read all 3 files into context at the same time. When running multiple read-only commands like `ls` or `list_dir`, always run all of the commands in parallel. Err on the side of maximizing parallel tool calls rather than running too many tools sequentially.
    </use_parallel_tool_calls>
    ```
  </Accordion>

  <Accordion title="User message prompting">
    You can also encourage parallel tool use within specific user messages:

    ```text wrap
    Instead of:
    "What's the weather in Paris? Also check London."

    Use:
    "Check the weather in Paris and London simultaneously."

    Or be explicit:
    "Please use parallel tool calls to get the weather for Paris, London, and Tokyo at the same time."
    ```
  </Accordion>
</AccordionGroup>
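
The system prompt text goes in the request’s top-level `system` parameter. This minimal sketch appends the shorter instruction to an existing system prompt. The `build_request` helper and the base prompt are hypothetical.

```python
PARALLEL_INSTRUCTION = (
    "For maximum efficiency, whenever you need to perform multiple independent "
    "operations, invoke all relevant tools simultaneously rather than sequentially."
)

GET_WEATHER = {
    "name": "get_weather",
    "description": "Get the current weather in a given location",
    "input_schema": {
        "type": "object",
        "properties": {"location": {"type": "string"}},
        "required": ["location"],
    },
}


def build_request(base_system_prompt, question):
    """Hypothetical helper: build request parameters that encourage parallel calls."""
    return {
        "model": "claude-opus-5-6",
        "max_tokens": 1024,
        # Keep your own instructions, then append the parallel-call instruction
        "system": f"{base_system_prompt}\n\n{PARALLEL_INSTRUCTION}",
        "tools": [GET_WEATHER],
        "messages": [{"role": "user", "content": question}],
    }


request = build_request(
    "You are a travel assistant.",  # Assumed example prompt
    "Check the weather in Paris and London simultaneously.",
)
print(request["system"])
```

With the Python SDK, you can send the result with `client.messages.create(**request)`.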

<Note>
  **Claude Fable 5.1 in long agent loops**

  Claude Fable 5.1 may issue fewer parallel tool calls than earlier models, most noticeably in long agent loops where the next reads are only implied (custom coding agents, bash and text editor harnesses, computer use). Standard function calling is unaffected. For the batching instruction to add and where to put it, see [Batch independent tool calls in agent loops](https://platform.claude.com/docs/en/build-with-claude/prompt-engineering/prompting-claude-fable-5-1#batch-independent-tool-calls-in-agent-loops).
</Note>

## Disable parallel tool use

Parallel tool use is on by default. To turn it off, set `disable_parallel_tool_use: true` inside the [`tool_choice`](https://platform.claude.com/docs/en/agents-and-tools/tool-use/define-tools#forcing-tool-use) object, not at the top level of the request. The effect of the flag depends on the `tool_choice` type.
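
If you build requests as dictionaries, a small wrapper can keep the flag in the right place. This sketch assumes the `tool_choice` type is `auto`, `any`, or `tool`. The `without_parallel_tool_use` helper is hypothetical.

```python
def without_parallel_tool_use(request):
    """Hypothetical helper: return a copy of the request with parallel tool use off."""
    # Copy any existing tool_choice, or fall back to the default type, auto
    tool_choice = dict(request.get("tool_choice", {"type": "auto"}))
    # The flag is nested inside tool_choice, not set on the request itself
    tool_choice["disable_parallel_tool_use"] = True
    return {**request, "tool_choice": tool_choice}


request = {"model": "claude-opus-5-6", "max_tokens": 1024}
print(without_parallel_tool_use(request)["tool_choice"])
# {'type': 'auto', 'disable_parallel_tool_use': True}
```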

### At most one tool call

When the `tool_choice` type is `auto` (the default), setting `disable_parallel_tool_use: true` means Claude calls at most one tool in each response. Claude can still answer in plain text without calling any tool. The `tool_choice` setting is the only change from a standard tool use request:

<CodeGroup>
  ```bash cURL
  curl https://api.anthropic.com/v1/messages \
    -H "content-type: application/json" \
    -H "x-api-key: $ANTHROPIC_API_KEY" \
    -H "anthropic-version: 2026-10-21" \
    -d '{
      "model": "claude-opus-5-6",
      "max_tokens": 1024,
      "tools": [{
        "name": "get_weather",
        "description": "Get the current weather in a given location",
        "input_schema": {
          "type": "object",
          "properties": {
            "location": {
              "type": "string",
              "description": "The city and state, e.g. San Francisco, CA"
            }
          },
          "required": ["location"]
        }
      }],
      "tool_choice": {"type": "auto", "disable_parallel_tool_use": true},
      "messages": [
        {"role": "user", "content": "What is the weather in San Francisco and New York?"}
      ]
    }'
  ```

  ```bash CLI
  ant messages create <<'YAML'
  model: claude-opus-5-6
  max_tokens: 1024
  tools:
    - name: get_weather
      description: Get the current weather in a given location
      input_schema:
        type: object
        properties:
          location:
            type: string
            description: The city and state, e.g. San Francisco, CA
        required: [location]
  tool_choice:
    type: auto
    disable_parallel_tool_use: true
  messages:
    - role: user
      content: What is the weather in San Francisco and New York?
  YAML
  ```

  ```python Python
  from anthropic import Anthropic

  client = Anthropic()

  response = client.messages.create(
      model="claude-opus-5-6",
      max_tokens=1024,
      tools=[
          {
              "name": "get_weather",
              "description": "Get the current weather in a given location",
              "input_schema": {
                  "type": "object",
                  "properties": {
                      "location": {
                          "type": "string",
                          "description": "The city and state, e.g. San Francisco, CA",
                      }
                  },
                  "required": ["location"],
              },
          }
      ],
      tool_choice={"type": "auto", "disable_parallel_tool_use": True},
      messages=[
          {
              "role": "user",
              "content": "What is the weather in San Francisco and New York?",
          }
      ],
  )
  print(response.content)
  ```

  ```typescript TypeScript
  import Anthropic from "@anthropic-ai/sdk";

  const client = new Anthropic();

  const response = await client.messages.create({
    model: "claude-opus-5-6",
    max_tokens: 1024,
    tools: [
      {
        name: "get_weather",
        description: "Get the current weather in a given location",
        input_schema: {
          type: "object",
          properties: {
            location: {
              type: "string",
              description: "The city and state, e.g. San Francisco, CA"
            }
          },
          required: ["location"]
        }
      }
    ],
    tool_choice: { type: "auto", disable_parallel_tool_use: true },
    messages: [{ role: "user", content: "What is the weather in San Francisco and New York?" }]
  });
  console.log(response.content);
  ```

  ```csharp C#
  AnthropicClient client = new();

  var parameters = new MessageCreateParams
  {
      Model = Model.ClaudeOpus5_6,
      MaxTokens = 1024,
      Tools = [
          new ToolUnion(new Tool()
          {
              Name = "get_weather",
              Description = "Get the current weather in a given location",
              InputSchema = new InputSchema()
              {
                  Properties = new Dictionary<string, JsonElement>
                  {
                      ["location"] = JsonSerializer.SerializeToElement(new { type = "string", description = "The city and state, e.g. San Francisco, CA" }),
                  },
                  Required = ["location"],
              },
          }),
      ],
      ToolChoice = new ToolChoiceAuto { DisableParallelToolUse = true },
      Messages = [new UserMessageParam { Content = "What is the weather in San Francisco and New York?" }]
  };

  var response = await client.Messages.Create(parameters);
  Console.WriteLine(response);
  ```

  ```go Go
  client := anthropic.NewClient()

  response, err := client.Messages.New(context.TODO(), anthropic.MessageNewParams{
  	Model:     anthropic.ModelClaudeOpus5_6,
  	MaxTokens: 1024,
  	Tools: []anthropic.ToolUnionParam{
  		{OfTool: &anthropic.ToolParam{
  			Name:        "get_weather",
  			Description: anthropic.String("Get the current weather in a given location"),
  			InputSchema: anthropic.ToolInputSchemaParam{
  				Properties: map[string]any{
  					"location": map[string]any{
  						"type":        "string",
  						"description": "The city and state, e.g. San Francisco, CA",
  					},
  				},
  				Required: []string{"location"},
  			},
  		}},
  	},
  	ToolChoice: anthropic.ToolChoiceUnionParam{
  		OfAuto: &anthropic.ToolChoiceAutoParam{
  			DisableParallelToolUse: anthropic.Bool(true),
  		},
  	},
  	Messages: []anthropic.MessageParam{
  		anthropic.NewUserMessage(anthropic.NewTextBlock("What is the weather in San Francisco and New York?")),
  	},
  })
  if err != nil {
  	log.Fatal(err)
  }
  fmt.Println(response.Content)
  ```

  ```java Java
  AnthropicClient client = AnthropicOkHttpClient.fromEnv();

  InputSchema schema = InputSchema.builder()
      .properties(
          JsonValue.from(
              Map.of(
                  "location", Map.of(
                      "type", "string",
                      "description", "The city and state, e.g. San Francisco, CA"
                  )
              )
          )
      )
      .putAdditionalProperty("required", JsonValue.from(List.of("location")))
      .build();

  MessageCreateParams params = MessageCreateParams.builder()
      .model(Model.CLAUDE_OPUS_5_6)
      .maxTokens(1024L)
      .addTool(
          Tool.builder()
              .name("get_weather")
              .description("Get the current weather in a given location")
              .inputSchema(schema)
              .build()
      )
      .toolChoice(ToolChoiceAuto.builder()
          .disableParallelToolUse(true)
          .build())
      .addUserMessage("What is the weather in San Francisco and New York?")
      .build();

  Message response = client.messages().create(params);
  IO.println(response.content());
  ```

  ```php PHP
  $client = new Client();

  $response = $client->messages->create(
      maxTokens: 1024,
      messages: [
          ['role' => 'user', 'content' => 'What is the weather in San Francisco and New York?']
      ],
      model: Model::CLAUDE_OPUS_5_6,
      toolChoice: ['type' => 'auto', 'disableParallelToolUse' => true],
      tools: [
          [
              'name' => 'get_weather',
              'description' => 'Get the current weather in a given location',
              'input_schema' => [
                  'type' => 'object',
                  'properties' => [
                      'location' => [
                          'type' => 'string',
                          'description' => 'The city and state, e.g. San Francisco, CA'
                      ]
                  ],
                  'required' => ['location']
              ]
          ]
      ],
  );

  echo $response;
  ```

  ```ruby Ruby
  require "anthropic"

  client = Anthropic::Client.new

  response = client.messages.create(
    model: Anthropic::Model::CLAUDE_OPUS_5_6,
    max_tokens: 1024,
    tools: [
      {
        name: "get_weather",
        description: "Get the current weather in a given location",
        input_schema: {
          type: "object",
          properties: {
            location: {
              type: "string",
              description: "The city and state, e.g. San Francisco, CA"
            }
          },
          required: ["location"]
        }
      }
    ],
    tool_choice: { type: "auto", disable_parallel_tool_use: true },
    messages: [
      { role: "user", content: "What is the weather in San Francisco and New York?" }
    ]
  )
  puts response.content
  ```

  ```rust Rust
  // cargo add anthropic schemars --features anthropic/schemars
  #[derive(JsonSchema)]
  struct GetWeather {
      /// The city and state, e.g. San Francisco, CA
      location: String,
  }

  #[tokio::main]
  async fn main() -> anthropic::Result<()> {
      let client = Client::from_env()?;

      let get_weather = Tool::for_type::<GetWeather>("get_weather")
          .description("Get the current weather in a given location");

      let question = MessageParam::user("What is the weather in San Francisco and New York?");
      let params = MessageCreateParams::builder()
          .model(Model::ClaudeOpus5_6)
          .max_tokens(1024)
          .messages([question])
          .add_tool(get_weather)
          .tool_choice(ToolChoiceAuto::new().disable_parallel_tool_use(true))
          .build();
      let response = client.messages().create(params).await?;
      println!("{:#?}", response.content);
      Ok(())
  }
  ```
</CodeGroup>
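
With this setting, your code has two cases to handle: one tool call or none. This minimal sketch assumes content blocks are plain dictionaries. The `single_tool_call` helper, the ID, and the sample responses are hypothetical.

```python
def single_tool_call(content):
    """Hypothetical helper: return the one tool_use block, or None for a text-only reply."""
    calls = [block for block in content if block["type"] == "tool_use"]
    if len(calls) > 1:
        # Not expected when disable_parallel_tool_use is set inside tool_choice
        raise ValueError(f"expected at most one tool call, got {len(calls)}")
    return calls[0] if calls else None


# Assumed sample responses with a placeholder ID
with_call = [
    {"type": "text", "text": "I'll start with San Francisco."},
    {"type": "tool_use", "id": "toolu_1", "name": "get_weather", "input": {"location": "San Francisco, CA"}},
]
text_only = [{"type": "text", "text": "Which city do you mean?"}]

print(single_tool_call(with_call)["name"])  # get_weather
print(single_tool_call(text_only))  # None
```

A question about two cities likely takes two tool round trips with this setting, so keep looping until `stop_reason` is no longer `tool_use`.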

### Exactly one tool call

When the `tool_choice` type is `any` or `tool`, setting `disable_parallel_tool_use` (`disableParallelToolUse` in Java and PHP, `DisableParallelToolUse` in C# and Go) to `true` means Claude calls exactly one tool. [Models without forced tool use](https://platform.claude.com/docs/en/agents-and-tools/tool-use/define-tools#forcing-tool-use) return a 400 error for these types. On those models, use `auto` to allow [at most one tool call](https://platform.claude.com/docs/en/agents-and-tools/tool-use/parallel-tool-use#at-most-one-tool-call) instead.

The following example uses `any` on Claude Opus 5, which supports forced tool use:

<CodeGroup>
  ```bash cURL
  curl https://api.anthropic.com/v1/messages \
    -H "content-type: application/json" \
    -H "x-api-key: $ANTHROPIC_API_KEY" \
    -H "anthropic-version: 2026-10-21" \
    -d '{
      "model": "claude-opus-5",
      "max_tokens": 1024,
      "tools": [{
        "name": "get_weather",
        "description": "Get the current weather in a given location",
        "input_schema": {
          "type": "object",
          "properties": {
            "location": {
              "type": "string",
              "description": "The city and state, e.g. San Francisco, CA"
            }
          },
          "required": ["location"]
        }
      }],
      "tool_choice": {"type": "any", "disable_parallel_tool_use": true},
      "messages": [
        {"role": "user", "content": "What is the weather in San Francisco and New York?"}
      ]
    }'
  ```

  ```bash CLI
  ant messages create <<'YAML'
  model: claude-opus-5
  max_tokens: 1024
  tools:
    - name: get_weather
      description: Get the current weather in a given location
      input_schema:
        type: object
        properties:
          location:
            type: string
            description: The city and state, e.g. San Francisco, CA
        required: [location]
  tool_choice:
    type: any
    disable_parallel_tool_use: true
  messages:
    - role: user
      content: What is the weather in San Francisco and New York?
  YAML
  ```

  ```python Python
  from anthropic import Anthropic

  client = Anthropic()

  response = client.messages.create(
      model="claude-opus-5",
      max_tokens=1024,
      tools=[
          {
              "name": "get_weather",
              "description": "Get the current weather in a given location",
              "input_schema": {
                  "type": "object",
                  "properties": {
                      "location": {
                          "type": "string",
                          "description": "The city and state, e.g. San Francisco, CA",
                      }
                  },
                  "required": ["location"],
              },
          }
      ],
      tool_choice={"type": "any", "disable_parallel_tool_use": True},
      messages=[
          {
              "role": "user",
              "content": "What is the weather in San Francisco and New York?",
          }
      ],
  )
  print(response.content)
  ```

  ```typescript TypeScript
  import Anthropic from "@anthropic-ai/sdk";

  const client = new Anthropic();

  const response = await client.messages.create({
    model: "claude-opus-5",
    max_tokens: 1024,
    tools: [
      {
        name: "get_weather",
        description: "Get the current weather in a given location",
        input_schema: {
          type: "object",
          properties: {
            location: {
              type: "string",
              description: "The city and state, e.g. San Francisco, CA"
            }
          },
          required: ["location"]
        }
      }
    ],
    tool_choice: { type: "any", disable_parallel_tool_use: true },
    messages: [{ role: "user", content: "What is the weather in San Francisco and New York?" }]
  });
  console.log(response.content);
  ```

  ```csharp C#
  AnthropicClient client = new();

  var parameters = new MessageCreateParams
  {
      Model = Model.ClaudeOpus5,
      MaxTokens = 1024,
      Tools = [
          new ToolUnion(new Tool()
          {
              Name = "get_weather",
              Description = "Get the current weather in a given location",
              InputSchema = new InputSchema()
              {
                  Properties = new Dictionary<string, JsonElement>
                  {
                      ["location"] = JsonSerializer.SerializeToElement(new { type = "string", description = "The city and state, e.g. San Francisco, CA" }),
                  },
                  Required = ["location"],
              },
          }),
      ],
      ToolChoice = new ToolChoiceAny { DisableParallelToolUse = true },
      Messages = [new UserMessageParam { Content = "What is the weather in San Francisco and New York?" }]
  };

  var response = await client.Messages.Create(parameters);
  Console.WriteLine(response);
  ```

  ```go Go
  client := anthropic.NewClient()

  response, err := client.Messages.New(context.TODO(), anthropic.MessageNewParams{
  	Model:     anthropic.ModelClaudeOpus5,
  	MaxTokens: 1024,
  	Tools: []anthropic.ToolUnionParam{
  		{OfTool: &anthropic.ToolParam{
  			Name:        "get_weather",
  			Description: anthropic.String("Get the current weather in a given location"),
  			InputSchema: anthropic.ToolInputSchemaParam{
  				Properties: map[string]any{
  					"location": map[string]any{
  						"type":        "string",
  						"description": "The city and state, e.g. San Francisco, CA",
  					},
  				},
  				Required: []string{"location"},
  			},
  		}},
  	},
  	ToolChoice: anthropic.ToolChoiceUnionParam{
  		OfAny: &anthropic.ToolChoiceAnyParam{
  			DisableParallelToolUse: anthropic.Bool(true),
  		},
  	},
  	Messages: []anthropic.MessageParam{
  		anthropic.NewUserMessage(anthropic.NewTextBlock("What is the weather in San Francisco and New York?")),
  	},
  })
  if err != nil {
  	log.Fatal(err)
  }
  fmt.Println(response.Content)
  ```

  ```java Java
  AnthropicClient client = AnthropicOkHttpClient.fromEnv();

  InputSchema schema = InputSchema.builder()
      .properties(
          JsonValue.from(
              Map.of(
                  "location", Map.of(
                      "type", "string",
                      "description", "The city and state, e.g. San Francisco, CA"
                  )
              )
          )
      )
      .putAdditionalProperty("required", JsonValue.from(List.of("location")))
      .build();

  MessageCreateParams params = MessageCreateParams.builder()
      .model(Model.CLAUDE_OPUS_5)
      .maxTokens(1024L)
      .addTool(
          Tool.builder()
              .name("get_weather")
              .description("Get the current weather in a given location")
              .inputSchema(schema)
              .build()
      )
      .toolChoice(ToolChoiceAny.builder()
          .disableParallelToolUse(true)
          .build())
      .addUserMessage("What is the weather in San Francisco and New York?")
      .build();

  Message response = client.messages().create(params);
  IO.println(response.content());
  ```

  ```php PHP
  $client = new Client();

  $response = $client->messages->create(
      maxTokens: 1024,
      messages: [
          ['role' => 'user', 'content' => 'What is the weather in San Francisco and New York?']
      ],
      model: Model::CLAUDE_OPUS_5,
      toolChoice: ['type' => 'any', 'disableParallelToolUse' => true],
      tools: [
          [
              'name' => 'get_weather',
              'description' => 'Get the current weather in a given location',
              'input_schema' => [
                  'type' => 'object',
                  'properties' => [
                      'location' => [
                          'type' => 'string',
                          'description' => 'The city and state, e.g. San Francisco, CA'
                      ]
                  ],
                  'required' => ['location']
              ]
          ]
      ],
  );

  echo $response;
  ```

  ```ruby Ruby
  require "anthropic"

  client = Anthropic::Client.new

  response = client.messages.create(
    model: Anthropic::Model::CLAUDE_OPUS_5,
    max_tokens: 1024,
    tools: [
      {
        name: "get_weather",
        description: "Get the current weather in a given location",
        input_schema: {
          type: "object",
          properties: {
            location: {
              type: "string",
              description: "The city and state, e.g. San Francisco, CA"
            }
          },
          required: ["location"]
        }
      }
    ],
    tool_choice: { type: "any", disable_parallel_tool_use: true },
    messages: [
      { role: "user", content: "What is the weather in San Francisco and New York?" }
    ]
  )
  puts response.content
  ```

  ```rust Rust
  // cargo add anthropic schemars --features anthropic/schemars
  #[derive(JsonSchema)]
  struct GetWeather {
      /// The city and state, e.g. San Francisco, CA
      location: String,
  }

  #[tokio::main]
  async fn main() -> anthropic::Result<()> {
      let client = Client::from_env()?;

      let get_weather = Tool::for_type::<GetWeather>("get_weather")
          .description("Get the current weather in a given location");

      let question = MessageParam::user("What is the weather in San Francisco and New York?");
      let params = MessageCreateParams::builder()
          .model(Model::ClaudeOpus5)
          .max_tokens(1024)
          .messages([question])
          .add_tool(get_weather)
          .tool_choice(ToolChoiceAny::new().disable_parallel_tool_use(true))
          .build();
      let response = client.messages().create(params).await?;
      println!("{:#?}", response.content);
      Ok(())
  }
  ```
</CodeGroup>
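
If the same code runs against several models, you can choose the `tool_choice` type based on whether the model supports forced tool use. This is a minimal sketch: the `single_call_tool_choice` helper is hypothetical, and it assumes you track `supports_forced_tool_use` for each model yourself.

```python
def single_call_tool_choice(supports_forced_tool_use, tool_name=None):
    """Hypothetical helper: build a tool_choice that allows no more than one call."""
    if not supports_forced_tool_use:
        # any and tool return a 400 error on these models, so allow at most one call
        choice = {"type": "auto"}
    elif tool_name is None:
        # Exactly one call, and Claude picks the tool
        choice = {"type": "any"}
    else:
        # Exactly one call to the named tool
        choice = {"type": "tool", "name": tool_name}
    choice["disable_parallel_tool_use"] = True
    return choice


print(single_call_tool_choice(True)["type"])  # any
print(single_call_tool_choice(True, "get_weather")["type"])  # tool
print(single_call_tool_choice(False, "get_weather")["type"])  # auto
```

The `auto` fallback doesn’t guarantee a tool call, so the caller still needs to handle a text-only response.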

## Troubleshooting

If Claude isn’t making parallel tool calls when expected, check these common issues:

**1. Incorrect tool result formatting**

The most common issue is incorrectly formatted tool results in the conversation history. A history that looks like one call at a time “teaches” Claude to avoid parallel calls in later turns.

When a response contains several tool calls:

* **Wrong:** a separate user message for each tool result
* **Correct:** all tool results together in a single user message

With [async tools](https://platform.claude.com/docs/en/agents-and-tools/tool-use/async-tools), this rule applies to each call’s first `tool_result` block. The later blocks of a running call go in later messages.

```json
// Schematic only: tool_use_N and tool_result_N stand in for full content blocks

// Wrong: separate user messages reduce parallel tool use
[
  {"role": "assistant", "content": [tool_use_1, tool_use_2]},
  {"role": "user", "content": [tool_result_1]},
  {"role": "user", "content": [tool_result_2]}  // Separate message
]

// Correct: one user message with all results maintains parallel tool use
[
  {"role": "assistant", "content": [tool_use_1, tool_use_2]},
  {"role": "user", "content": [tool_result_1, tool_result_2]}  // Single message
]
```

See [Handle tool calls](https://platform.claude.com/docs/en/agents-and-tools/tool-use/handle-tool-calls) for other formatting rules.
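
One way to get the correct shape is to collect every result first and append a single user message afterward. This minimal sketch runs independent calls concurrently with `asyncio.gather`. It assumes dictionary content blocks, and the `get_weather` stub, the `append_turn` helper, and the IDs are hypothetical.

```python
import asyncio


async def get_weather(location):
    """Hypothetical stub standing in for a real weather lookup."""
    await asyncio.sleep(0)
    return f"{location}: 68°F"


TOOLS = {"get_weather": get_weather}


async def run_call(call):
    output = await TOOLS[call["name"]](**call["input"])
    return {"type": "tool_result", "tool_use_id": call["id"], "content": output}


async def append_turn(messages, assistant_content):
    """Hypothetical helper: run all calls, then append one user message with the results."""
    calls = [block for block in assistant_content if block["type"] == "tool_use"]
    # gather returns results in the same order as the calls
    results = await asyncio.gather(*(run_call(call) for call in calls))
    messages.append({"role": "assistant", "content": assistant_content})
    messages.append({"role": "user", "content": list(results)})


messages = [{"role": "user", "content": "What is the weather in Paris and London?"}]
assistant_content = [  # Placeholder IDs; real IDs come from the API response
    {"type": "tool_use", "id": "toolu_1", "name": "get_weather", "input": {"location": "Paris"}},
    {"type": "tool_use", "id": "toolu_2", "name": "get_weather", "input": {"location": "London"}},
]
asyncio.run(append_turn(messages, assistant_content))
print([message["role"] for message in messages])  # ['user', 'assistant', 'user']
```

Appending outside the per-call code prevents the common mistake of adding one user message for each result.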

**2. Weak prompting**

Default prompting might not be sufficient. Use the stronger system prompt from [Maximizing parallel tool use](https://platform.claude.com/docs/en/agents-and-tools/tool-use/parallel-tool-use#maximizing-parallel-tool-use).

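**3. Measuring parallel tool use**

To verify that parallel tool calls are working, compute the average number of `tool_use` blocks across the responses that call at least one tool: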

<CodeGroup exclude="shell">
  <CodeGroupItem language="cURL">
    Measuring parallel tool use means analyzing responses you have already collected, which takes more logic than a single shell command. Use the [Anthropic SDK](https://platform.claude.com/docs/en/cli-sdks-libraries/overview) instead.
  </CodeGroupItem>

  <CodeGroupItem language="CLI">
    Measuring parallel tool use means analyzing responses you have already collected, which takes more logic than a single shell command. Use the [Anthropic SDK](https://platform.claude.com/docs/en/cli-sdks-libraries/overview) instead.
  </CodeGroupItem>

  ```python Python
  messages = []  # Message objects returned by client.messages.create across your run

  tool_call_messages = [
      msg for msg in messages if any(block.type == "tool_use" for block in msg.content)
  ]
  total_tool_calls = sum(
      len([block for block in msg.content if block.type == "tool_use"])
      for msg in tool_call_messages
  )
  avg_tools_per_message = (
      total_tool_calls / len(tool_call_messages) if tool_call_messages else 0.0
  )
  print(f"Average tools per message: {avg_tools_per_message}")
  # Should be > 1.0 if parallel calls are working
  ```

  ```typescript TypeScript
  import Anthropic from "@anthropic-ai/sdk";

  const messages: Anthropic.Message[] = []; // Message objects returned by client.messages.create across your run

  const toolCallMessages = messages.filter((message) =>
    message.content.some((block) => block.type === "tool_use")
  );
  const totalToolCalls = toolCallMessages.reduce(
    (sum, message) => sum + message.content.filter((block) => block.type === "tool_use").length,
    0
  );
  const avgToolsPerMessage =
    toolCallMessages.length > 0 ? totalToolCalls / toolCallMessages.length : 0;
  console.log(`Average tools per message: ${avgToolsPerMessage}`);
  // Should be > 1.0 if parallel calls are working
  ```

  ```csharp C#
  List<Message> messages = []; // Message objects returned by client.Messages.Create across your run

  var toolCallMessages = messages
      .Where(message => message.Content.Any(block => block.TryPickToolUse(out _)))
      .ToList();
  var totalToolCalls = toolCallMessages
      .Sum(message => message.Content.Count(block => block.TryPickToolUse(out _)));
  var avgToolsPerMessage = toolCallMessages.Count > 0 ? (double)totalToolCalls / toolCallMessages.Count : 0.0;
  Console.WriteLine($"Average tools per message: {avgToolsPerMessage}");
  // Should be > 1.0 if parallel calls are working
  ```

  ```go Go
  var messages []anthropic.Message // Message values returned by client.Messages.New across your run

  toolCallMessageCount := 0
  totalToolCalls := 0
  for _, message := range messages {
  	callsInMessage := 0
  	for _, block := range message.Content {
  		if block.Type == "tool_use" {
  			callsInMessage++
  		}
  	}
  	if callsInMessage > 0 {
  		toolCallMessageCount++
  		totalToolCalls += callsInMessage
  	}
  }

  avgToolsPerMessage := 0.0
  if toolCallMessageCount > 0 {
  	avgToolsPerMessage = float64(totalToolCalls) / float64(toolCallMessageCount)
  }
  fmt.Println("Average tools per message:", avgToolsPerMessage)
  // Should be > 1.0 if parallel calls are working
  ```

  ```java Java
  List<Message> messages = List.of(); // Message objects returned by client.messages().create() across your run

  List<Message> toolCallMessages = messages.stream()
      .filter(message -> message.content().stream().anyMatch(ContentBlock::isToolUse))
      .toList();
  long totalToolCalls = toolCallMessages.stream()
      .mapToLong(message -> message.content().stream().filter(ContentBlock::isToolUse).count())
      .sum();
  double avgToolsPerMessage = toolCallMessages.isEmpty() ? 0.0 : (double) totalToolCalls / toolCallMessages.size();
  IO.println("Average tools per message: " + avgToolsPerMessage);
  // Should be > 1.0 if parallel calls are working
  ```

  ```php PHP
  // $messages: Message objects returned by $client->messages->create() across your run
  $messages = [];

  $toolCallMessages = array_values(array_filter(
      $messages,
      fn ($message) => count(array_filter($message->content, fn ($block) => $block->type === 'tool_use')) > 0
  ));
  $totalToolCalls = array_sum(array_map(
      fn ($message) => count(array_filter($message->content, fn ($block) => $block->type === 'tool_use')),
      $toolCallMessages
  ));
  $avgToolsPerMessage = count($toolCallMessages) > 0 ? $totalToolCalls / count($toolCallMessages) : 0.0;
  echo "Average tools per message: {$avgToolsPerMessage}\n";
  // Should be > 1.0 if parallel calls are working
  ```

  ```ruby Ruby
  messages = [] # Message objects returned by client.messages.create across your run

  tool_call_messages = messages.select { |message| message.content.any? { |block| block.type == :tool_use } }
  total_tool_calls = tool_call_messages.sum { |message| message.content.count { |block| block.type == :tool_use } }
  avg_tools_per_message = tool_call_messages.empty? ? 0.0 : total_tool_calls.to_f / tool_call_messages.size
  puts "Average tools per message: #{avg_tools_per_message}"
  # Should be > 1.0 if parallel calls are working
  ```

  ```rust Rust
  // Messages returned by client.messages().create() across your run
  let messages: Vec<Message> = Vec::new();

  let calls_per_message: Vec<_> = messages
      .iter()
      .map(|message| message.tool_uses().count())
      .filter(|&count| count > 0)
      .collect();
  let total_tool_calls: usize = calls_per_message.iter().sum();
  let average = total_tool_calls as f64 / calls_per_message.len().max(1) as f64;
  println!("Average tools per message: {average}");
  // Should be > 1.0 if parallel calls are working
  ```
</CodeGroup>

**4. Calls in a batch appear to depend on each other**

Execution order is your choice. If your tools have ordering dependencies, you can run the batch sequentially and stop on the first failure. This strategy is required for the [computer use](https://platform.claude.com/docs/en/agents-and-tools/tool-use/computer-use-tool#batch-actions) and [browser use](https://platform.claude.com/docs/en/agents-and-tools/tool-use/browser-use-tool#batch-actions) tools. Return a `tool_result` with `is_error: true` for any call you didn’t run.

If you run the batch in parallel and a call fails because its prerequisite hadn’t completed, return `is_error: true` with the error message the tool produced. Claude will reissue the call on the next turn.

To make dependent calls less likely to appear in the same batch, add this to your system prompt: “Only batch tool calls that are independent of each other.”
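
The sequential strategy can be sketched as follows, assuming dictionary content blocks. The in-memory file tools, the `run_sequentially` helper, the IDs, and the wording of the skipped-call message are hypothetical. For computer use and browser use, follow the batch rules on those tools’ pages.

```python
files = {}  # Hypothetical in-memory file store


def write_file(path, text):
    files[path] = text
    return f"Wrote {path}"


def read_file(path):
    if path not in files:
        raise FileNotFoundError(f"No such file: {path}")
    return files[path]


TOOLS = {"write_file": write_file, "read_file": read_file}


def run_sequentially(calls):
    """Hypothetical helper: run calls in order and skip everything after a failure."""
    results = []
    failed = False
    for call in calls:
        if failed:
            # Skipped calls still need a tool_result; this wording is an assumption
            content, is_error = "Not run: an earlier call in this batch failed.", True
        else:
            try:
                content, is_error = TOOLS[call["name"]](**call["input"]), False
            except Exception as exc:
                content, is_error = str(exc), True
                failed = True
        results.append(
            {
                "type": "tool_result",
                "tool_use_id": call["id"],
                "content": content,
                "is_error": is_error,
            }
        )
    return results


calls = [  # Placeholder IDs; real IDs come from the API response
    {"id": "toolu_1", "name": "write_file", "input": {"path": "a.txt", "text": "hello"}},
    {"id": "toolu_2", "name": "read_file", "input": {"path": "b.txt"}},
    {"id": "toolu_3", "name": "write_file", "input": {"path": "c.txt", "text": "world"}},
]
results = run_sequentially(calls)
print([result["is_error"] for result in results])  # [False, True, True]
```

Every call gets a result, including the skipped one, so the whole list still goes back in a single user message.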

## Next steps

<CardGroup cols={3}>
  <Card title="Tool runner (SDK)" icon="wrench" href="https://platform.claude.com/docs/en/agents-and-tools/tool-use/tool-runner">
    Use the SDK’s tool runner abstraction to handle the agentic loop, error wrapping, and type safety automatically.
  </Card>

  <Card title="Handle tool calls" icon="arrows-left-right" href="https://platform.claude.com/docs/en/agents-and-tools/tool-use/handle-tool-calls">
    Parse `tool_use` blocks, format `tool_result` responses, and handle errors with `is_error`.
  </Card>

  <Card title="Define tools" icon="hammer" href="https://platform.claude.com/docs/en/agents-and-tools/tool-use/define-tools">
    Specify tool schemas, write effective descriptions, and control when Claude calls your tools.
  </Card>
</CardGroup>

## Availability

Parallel tool use is available or in beta, depending on the API.

### API support

* **[Messages API](https://platform.claude.com/docs/en/build-with-claude/working-with-messages)**: On by default. To turn it off, set `disable_parallel_tool_use: true` inside `tool_choice`.
* **[Managed Agents](https://platform.claude.com/docs/en/managed-agents/overview)**: Always on.

#### Claude API, [Claude Platform on AWS](https://platform.claude.com/docs/en/build-with-claude/claude-platform-on-aws), [Claude Models on Google Cloud (Anthropic managed)](https://platform.claude.com/docs/en/build-with-claude/claude-models-on-google-cloud/anthropic-managed)

| API | Status | Models |
| ----- | ----- | ----- |
| [Messages API](https://platform.claude.com/docs/en/build-with-claude/working-with-messages) | Available | [All models](https://platform.claude.com/docs/en/models/overview) |
| [Managed Agents](https://platform.claude.com/docs/en/managed-agents/overview) | Beta | All models |

#### [Amazon Bedrock](https://platform.claude.com/docs/en/build-with-claude/claude-in-amazon-bedrock), [Amazon Bedrock (bedrock-runtime)](https://platform.claude.com/docs/en/build-with-claude/claude-on-amazon-bedrock-legacy), [Claude Models on Google Cloud (Google managed)](https://platform.claude.com/docs/en/build-with-claude/claude-models-on-google-cloud/google-managed), [Microsoft Foundry](https://platform.claude.com/docs/en/build-with-claude/claude-in-microsoft-foundry)

| API | Status | Models |
| ----- | ----- | ----- |
| [Messages API](https://platform.claude.com/docs/en/build-with-claude/working-with-messages) | Available | All models |