---
title: Server tools
url: https://platform.claude.com/docs/en/agents-and-tools/tool-use/server-tools
description: "Work with tools that Anthropic runs: server_tool_use blocks, pause_turn continuation, mixed server and client tool turns, and domain filtering."
---

Server-executed tools share these mechanics: the `server_tool_use` block, `pause_turn` continuation, turns that mix server and client tools, Zero Data Retention (ZDR) eligibility, and domain filtering. For individual tools, see the [Tool reference](https://platform.claude.com/docs/en/agents-and-tools/tool-use/tool-reference).

## The server\_tool\_use block

The `server_tool_use` block appears in Claude’s response when a server-executed tool runs. Its `id` field uses the `srvtoolu_` prefix to distinguish it from client tool calls:

```json
{
  "type": "server_tool_use",
  "id": "srvtoolu_01A2B3C4D5E6F7G8H9",
  "name": "web_search",
  "input": { "query": "latest quantum computing breakthroughs" }
}
```

The API runs the tool internally. You see the call and its result in the response, but you don’t handle execution. Unlike a client `tool_use` block, a `server_tool_use` block doesn’t need a `tool_result` from you. The tool’s result block (for example, `web_search_tool_result` for web search) follows the `server_tool_use` block in the same assistant turn, paired by `tool_use_id`.

If Claude calls one of your client tools at the same time, the `server_tool_use` block appears without its result, and the response ends with `stop_reason: "tool_use"`. The API runs the server tool when you return the client `tool_result` blocks in your next request.
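The following minimal sketch separates the two kinds of call so that only client calls get a `tool_result`. It assumes the content blocks are plain dictionaries parsed from the JSON response. The `split_tool_calls` helper, the `get_weather` tool, and the sample content are hypothetical.

```python
def split_tool_calls(content):
    """Hypothetical helper: return (server_calls, client_calls) from response content."""
    # The API executes these; you never send a tool_result for them.
    server_calls = [block for block in content if block["type"] == "server_tool_use"]
    # Your code executes these; each one needs a tool_result.
    client_calls = [block for block in content if block["type"] == "tool_use"]
    return server_calls, client_calls


# Hypothetical content: one finished server call and one client call.
content = [
    {
        "type": "server_tool_use",
        "id": "srvtoolu_01A2B3C4D5E6F7G8H9",
        "name": "web_search",
        "input": {"query": "latest quantum computing breakthroughs"},
    },
    {
        "type": "web_search_tool_result",
        "tool_use_id": "srvtoolu_01A2B3C4D5E6F7G8H9",
        "content": [],  # placeholder: search results omitted
    },
    {"type": "tool_use", "id": "toolu_example", "name": "get_weather", "input": {}},
]

server_calls, client_calls = split_tool_calls(content)
print([block["name"] for block in server_calls])  # ['web_search']
print([block["name"] for block in client_calls])  # ['get_weather']
```

The sketch branches on the block `type` rather than the `srvtoolu_` prefix, because `type` is what determines who runs the tool.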

## The server-side loop and pause\_turn

When you use server tools such as web search, the API executes tool calls in a server-side agentic loop. On a long-running turn, the API might pause that loop and return a `pause_turn` stop reason.

The following example checks for the `pause_turn` stop reason and sends one continuation request:

<CodeGroup>
  ```bash cURL
  # Initial request. If "stop_reason" in the response is "pause_turn", continue
  # the turn by re-sending the request with the assistant content appended to messages.
  curl https://api.anthropic.com/v1/messages \
    -H "x-api-key: $ANTHROPIC_API_KEY" \
    -H "anthropic-version: 2026-10-21" \
    -H "content-type: application/json" \
    -d '{
      "model": "claude-opus-5-6",
      "max_tokens": 4096,
      "messages": [
        {
          "role": "user",
          "content": "Search for comprehensive information about quantum computing breakthroughs in 2025"
        }
      ],
      "tools": [{"type": "web_search_20250305", "name": "web_search", "max_uses": 10}]
    }'
  ```

  ```bash CLI
  # Initial request. If "stop_reason" in the output is "pause_turn", re-run with
  # the assistant content appended to messages.
  ant messages create <<'YAML'
  model: claude-opus-5-6
  max_tokens: 4096
  tools:
    - {type: web_search_20250305, name: web_search, max_uses: 10}
  messages:
    - {role: user, content: "Search for comprehensive information about quantum computing breakthroughs in 2025"}
  YAML
  ```

  ```python Python
  import anthropic

  client = anthropic.Anthropic()

  # Initial request with web search
  response = client.messages.create(
      model="claude-opus-5-6",
      max_tokens=4096,
      messages=[
          {
              "role": "user",
              "content": "Search for comprehensive information about quantum computing breakthroughs in 2025",
          }
      ],
      tools=[{"type": "web_search_20250305", "name": "web_search", "max_uses": 10}],
  )

  # Check if the response has a pause_turn stop reason
  if response.stop_reason == "pause_turn":
      # Continue the conversation with the paused content
      messages = [
          {
              "role": "user",
              "content": "Search for comprehensive information about quantum computing breakthroughs in 2025",
          },
          {"role": "assistant", "content": response.content},
      ]

      # Send the continuation request
      continuation = client.messages.create(
          model="claude-opus-5-6",
          max_tokens=4096,
          messages=messages,
          tools=[{"type": "web_search_20250305", "name": "web_search", "max_uses": 10}],
      )

      print(continuation)
  else:
      print(response)
  ```

  ```typescript TypeScript
  import Anthropic from "@anthropic-ai/sdk";

  const client = new Anthropic();

  // Initial request with web search
  const response = await client.messages.create({
    model: "claude-opus-5-6",
    max_tokens: 4096,
    messages: [
      {
        role: "user",
        content:
          "Search for comprehensive information about quantum computing breakthroughs in 2025"
      }
    ],
    tools: [
      {
        type: "web_search_20250305",
        name: "web_search",
        max_uses: 10
      }
    ]
  });

  // Check if the response has a pause_turn stop reason
  if (response.stop_reason === "pause_turn") {
    // Continue the conversation with the paused content
    const messages: Anthropic.MessageParam[] = [
      {
        role: "user",
        content:
          "Search for comprehensive information about quantum computing breakthroughs in 2025"
      },
      { role: "assistant", content: response.content }
    ];

    // Send the continuation request
    const continuation = await client.messages.create({
      model: "claude-opus-5-6",
      max_tokens: 4096,
      messages,
      tools: [
        {
          type: "web_search_20250305",
          name: "web_search",
          max_uses: 10
        }
      ]
    });

    console.log(continuation);
  } else {
    console.log(response);
  }
  ```

  ```csharp C#
  using Anthropic;
  using Anthropic.Models.Messages;

  AnthropicClient client = new();

  var parameters = new MessageCreateParams
  {
      Model = Model.ClaudeOpus5_6,
      MaxTokens = 4096,
      Messages = [
          new UserMessageParam
          {
              Content = "Search for comprehensive information about quantum computing breakthroughs in 2025"
          }
      ],
      Tools = [new ToolUnion(new WebSearchTool20250305 { MaxUses = 10 })]
  };

  var response = await client.Messages.Create(parameters);

  if (response.StopReason?.Value() == StopReason.PauseTurn)
  {
      // Continue the conversation with the paused content
      var continuationParams = new MessageCreateParams
      {
          Model = Model.ClaudeOpus5_6,
          MaxTokens = 4096,
          Messages = [
              new UserMessageParam
              {
                  Content = "Search for comprehensive information about quantum computing breakthroughs in 2025"
              },
              new AssistantMessageParam
              {
                  Content = response.Content.Select(block => new ContentBlockParam(block.Json)).ToList()
              }
          ],
          Tools = [new ToolUnion(new WebSearchTool20250305 { MaxUses = 10 })]
      };

      var continuation = await client.Messages.Create(continuationParams);
      Console.WriteLine(continuation);
  }
  else
  {
      Console.WriteLine(response);
  }
  ```

  ```go Go
  package main

  import (
  	"context"
  	"fmt"
  	"log"

  	"github.com/anthropics/anthropic-sdk-go/v2"
  )

  func main() {
  	client := anthropic.NewClient()

  	webSearchTool := []anthropic.ToolUnionParam{
  		{OfWebSearchTool20250305: &anthropic.WebSearchTool20250305Param{
  			MaxUses: anthropic.Int(10),
  		}},
  	}

  	// Initial request with web search
  	response, err := client.Messages.New(context.TODO(), anthropic.MessageNewParams{
  		Model:     anthropic.ModelClaudeOpus5_6,
  		MaxTokens: 4096,
  		Messages: []anthropic.MessageParam{
  			anthropic.NewUserMessage(anthropic.NewTextBlock("Search for comprehensive information about quantum computing breakthroughs in 2025")),
  		},
  		Tools: webSearchTool,
  	})
  	if err != nil {
  		log.Fatal(err)
  	}

  	if response.StopReason == anthropic.StopReasonPauseTurn {
  		// Pass the paused response back as-is so Claude can continue the turn
  		continuation, err := client.Messages.New(context.TODO(), anthropic.MessageNewParams{
  			Model:     anthropic.ModelClaudeOpus5_6,
  			MaxTokens: 4096,
  			Messages: []anthropic.MessageParam{
  				anthropic.NewUserMessage(anthropic.NewTextBlock("Search for comprehensive information about quantum computing breakthroughs in 2025")),
  				response.ToParam(),
  			},
  			Tools: webSearchTool,
  		})
  		if err != nil {
  			log.Fatal(err)
  		}
  		fmt.Println(continuation)
  	} else {
  		fmt.Println(response)
  	}
  }
  ```

  ```java Java
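  import com.anthropic.client.AnthropicClient;
  import com.anthropic.client.okhttp.AnthropicOkHttpClient;
  import com.anthropic.models.messages.Message;
  import com.anthropic.models.messages.MessageCreateParams;
  import com.anthropic.models.messages.Model;
  import com.anthropic.models.messages.StopReason;
  import com.anthropic.models.messages.WebSearchTool20250305;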

  void main() {
      AnthropicClient client = AnthropicOkHttpClient.fromEnv();

      MessageCreateParams params = MessageCreateParams.builder()
          .model(Model.CLAUDE_OPUS_5_6)
          .maxTokens(4096L)
          .addUserMessage("Search for comprehensive information about quantum computing breakthroughs in 2025")
          .addTool(WebSearchTool20250305.builder()
              .maxUses(10L)
              .build())
          .build();

      Message response = client.messages().create(params);

      if (response.stopReason().map(StopReason.PAUSE_TURN::equals).orElse(false)) {
          MessageCreateParams continuationParams = MessageCreateParams.builder()
              .model(Model.CLAUDE_OPUS_5_6)
              .maxTokens(4096L)
              .addUserMessage("Search for comprehensive information about quantum computing breakthroughs in 2025")
              .addMessage(response)
              .addTool(WebSearchTool20250305.builder()
                  .maxUses(10L)
                  .build())
              .build();

          Message continuation = client.messages().create(continuationParams);
          IO.println(continuation);
      } else {
          IO.println(response);
      }
  }
  ```

  ```php PHP
  <?php

  require_once __DIR__ . '/vendor/autoload.php';

  use Anthropic\Client;

  $client = new Client();

  $response = $client->messages->create(
      maxTokens: 4096,
      messages: [
          [
              'role' => 'user',
              'content' => 'Search for comprehensive information about quantum computing breakthroughs in 2025'
          ]
      ],
      model: 'claude-opus-5-6',
      tools: [
          [
              'type' => 'web_search_20250305',
              'name' => 'web_search',
              'max_uses' => 10
          ]
      ],
  );

  if ($response->stopReason === 'pause_turn') {
      $messages = [
          [
              'role' => 'user',
              'content' => 'Search for comprehensive information about quantum computing breakthroughs in 2025'
          ],
          [
              'role' => 'assistant',
              'content' => $response->content
          ]
      ];

      $continuation = $client->messages->create(
          maxTokens: 4096,
          messages: $messages,
          model: 'claude-opus-5-6',
          tools: [
              [
                  'type' => 'web_search_20250305',
                  'name' => 'web_search',
                  'max_uses' => 10
              ]
          ],
      );

      echo $continuation;
  } else {
      echo $response;
  }
  ```

  ```ruby Ruby
  require "anthropic"

  client = Anthropic::Client.new

  response = client.messages.create(
    model: Anthropic::Model::CLAUDE_OPUS_5_6,
    max_tokens: 4096,
    messages: [
      {
        role: "user",
        content:
          "Search for comprehensive information about quantum computing breakthroughs in 2025"
      }
    ],
    tools: [
      {
        type: "web_search_20250305",
        name: "web_search",
        max_uses: 10
      }
    ]
  )

  if response.stop_reason == :pause_turn
    messages = [
      {
        role: "user",
        content: "Search for comprehensive information about quantum computing breakthroughs in 2025"
      },
      {
        role: "assistant",
        content: response.content
      }
    ]

    continuation = client.messages.create(
      model: Anthropic::Model::CLAUDE_OPUS_5_6,
      max_tokens: 4096,
      messages: messages,
      tools: [
        {
          type: "web_search_20250305",
          name: "web_search",
          max_uses: 10
        }
      ]
    )

    puts continuation
  else
    puts response
  end
  ```

  ```rust Rust
  let client = Client::from_env()?;

  // Initial request with web search
  let question = MessageParam::user(
      "Search for comprehensive information about quantum computing breakthroughs in 2025",
  );
  let params = MessageCreateParams::builder()
      .model(Model::ClaudeOpus5_6)
      .max_tokens(4096)
      .messages([question])
      .add_tool(WebSearchTool20250305::new().max_uses(10))
      .build();
  let response = client.messages().create(&params).await?;

  // Check if the response has a pause_turn stop reason
  if response.stop_reason == Some(StopReason::PauseTurn) {
      // Continue the conversation with the paused content
      let params = params.add_message(response);

      // Send the continuation request
      let continuation = client.messages().create(params).await?;
      println!("{continuation:#?}");
  } else {
      println!("{response:#?}");
  }
  ```
</CodeGroup>

When handling `pause_turn`:

* **Continue the conversation:** Pass the paused response back as-is in a subsequent request to let Claude continue its turn.
* **Preserve tool state:** Include the same tools in the continuation request. A paused turn can end with a `server_tool_use` block whose tool has not run yet, and the API returns a validation error if that tool is missing from the continuation.
* **Keep the container:** If the response includes a `container`, as it does with the [code execution tool](https://platform.claude.com/docs/en/agents-and-tools/tool-use/code-execution-tool), send its ID back in the continuation request. Without it, the request runs in a new container, and files from earlier in the turn are lost.
* **Repeat as needed:** A continued turn can pause again. Check `stop_reason` on each response and continue until you get a different stop reason, capping the number of continuations as you would any retry loop. Keep every paused response in `messages`, in order. A continuation holds only new content, so a request that leaves out an earlier paused response loses that work and can return a 400 error.
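These four rules can be combined into one capped loop. The following is a minimal sketch, assuming that `create` is any function that sends a Messages API request and returns the response as a dictionary, and that the container ID goes back in a request field named `container`. The `run_paused_turn` helper, the cap of five continuations, and the scripted responses are hypothetical.

```python
def run_paused_turn(create, request, max_continuations=5):
    """Hypothetical helper: continue a turn until it stops for another reason."""
    request = dict(request)  # shallow copy; tools and other fields are resent unchanged
    responses = [create(**request)]

    while responses[-1]["stop_reason"] == "pause_turn":
        # The first response is not a continuation, so subtract it from the count.
        if len(responses) - 1 >= max_continuations:
            raise RuntimeError("turn still paused after the continuation limit")

        paused = responses[-1]
        # Append every paused response in order; earlier ones stay in messages.
        request["messages"] = [
            *request["messages"],
            {"role": "assistant", "content": paused["content"]},
        ]
        # Assumption: the container ID is sent back in a "container" request field.
        if paused.get("container"):
            request["container"] = paused["container"]["id"]

        responses.append(create(**request))

    return responses


# Hypothetical stand-in for the API: two pauses, then a finished turn.
scripted = iter([
    {"stop_reason": "pause_turn", "content": ["part 1"], "container": {"id": "c1"}},
    {"stop_reason": "pause_turn", "content": ["part 2"]},
    {"stop_reason": "end_turn", "content": ["part 3"]},
])
sent = []


def fake_create(**request):
    sent.append(request)
    return next(scripted)


responses = run_paused_turn(fake_create, {
    "tools": [{"type": "web_search_20250305", "name": "web_search", "max_uses": 10}],
    "messages": [{"role": "user", "content": "Search for quantum computing news"}],
})
print([len(request["messages"]) for request in sent])  # [1, 2, 3]
```

The helper returns every response, not only the last one, because each continuation holds only new content.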

If the request enables Resumable Messages (beta), continue a `pause_turn` response with its resumption token. A continuation request that enables Resumable Messages but omits the token can return a 400 error. For the steps, see the [Server tools](https://platform.claude.com/docs/en/build-with-claude/resumption-special-cases#server-tools) section of Resumable Messages with other features.

For the other `stop_reason` values and general handling patterns, see [Stop reasons and fallback](https://platform.claude.com/docs/en/build-with-claude/handling-stop-reasons).

## Mixing server tools and client tools in one turn

Claude can call a server tool and a client tool in the same group of parallel tool calls, for example, `web_fetch` together with a user-defined tool. A client tool is any tool that your code runs and that produces a `tool_use` block, whether it is user-defined or an Anthropic-schema client tool such as the [Bash tool](https://platform.claude.com/docs/en/agents-and-tools/tool-use/bash-tool). When Claude mixes the two in one group, the API does not run the server tool yet. It returns immediately so that you can run the client tool first:

* `stop_reason` is `"tool_use"`, not `"pause_turn"`.
* `content` contains the `server_tool_use` block and the client `tool_use` block, but no result block for the server tool: that call is not complete.
* There is no other marker. Detect the state by looking for a `server_tool_use` block whose `id` has no matching result block in the response. An `mcp_tool_use` block from the [MCP connector](https://platform.claude.com/docs/en/agents-and-tools/mcp-connector) behaves the same way. Server tool calls that already have their result block in the same response are complete and need nothing from you.

<Note>
  With [programmatic tool calling](https://platform.claude.com/docs/en/agents-and-tools/tool-use/programmatic-tool-calling), the same response shape means something different. The client `tool_use` block comes from code running in the `code_execution` tool rather than from Claude directly, and its `caller` field names the `code_execution` block that called it. That code has already started and is paused, waiting for your `tool_result` blocks. Sending them resumes the execution instead of starting a deferred tool. The `code_execution` block’s own result block arrives once the code completes, which can take more than one round of tool results.

  The follow-up user message is the same in both cases. With programmatic tool calling, also pass back the `id` from the response’s `container` field, as that page shows.
</Note>

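For example, the following mixed response contains a `web_fetch` call with no result block and a `run_command` call that is waiting on you:

```json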
{
  "stop_reason": "tool_use",
  "content": [
    {
      "type": "text",
      "text": "I'll fetch the article and check your system at the same time."
    },
    {
      "type": "server_tool_use",
      "id": "srvtoolu_01HxbWnMRmbWyMfUtJKC45rA",
      "name": "web_fetch",
      "input": { "url": "https://example.com/article" }
    },
    {
      "type": "tool_use",
      "id": "toolu_01PjgRJLbXrXEMZwDNYLnBqk",
      "name": "run_command",
      "input": { "command": "uname -a" }
    }
  ]
}
```
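Because there is no dedicated marker, you detect this state by comparing IDs. The following minimal sketch finds server and MCP calls with no result in the response and labels each one as deferred or paused. It assumes dictionary content blocks and, for programmatic tool calling, that `caller` carries the calling block’s ID in a `tool_id` key. The `pending_server_calls` helper and its labels are hypothetical.

```python
def pending_server_calls(content):
    """Hypothetical helper: map each unfinished server call ID to its state."""
    # In a response, a block with tool_use_id is a result for an earlier call.
    answered = {block["tool_use_id"] for block in content if "tool_use_id" in block}
    # Assumption: caller holds the code_execution block's ID under "tool_id".
    callers = {
        (block.get("caller") or {}).get("tool_id")
        for block in content
        if block["type"] == "tool_use"
    }
    return {
        # "paused": code is running and waiting; "deferred": the tool has not started.
        block["id"]: "paused" if block["id"] in callers else "deferred"
        for block in content
        if block["type"] in ("server_tool_use", "mcp_tool_use")
        and block["id"] not in answered
    }


content = [
    {"type": "text", "text": "I'll fetch the article and check your system."},
    {
        "type": "server_tool_use",
        "id": "srvtoolu_01HxbWnMRmbWyMfUtJKC45rA",
        "name": "web_fetch",
        "input": {"url": "https://example.com/article"},
    },
    {
        "type": "tool_use",
        "id": "toolu_01PjgRJLbXrXEMZwDNYLnBqk",
        "name": "run_command",
        "input": {"command": "uname -a"},
    },
]

print(pending_server_calls(content))
# {'srvtoolu_01HxbWnMRmbWyMfUtJKC45rA': 'deferred'}
```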

To continue the turn, run the client tools and send a user message that contains only `tool_result` blocks, one for each `tool_use` block in that response. Keep the same `tools` array: a follow-up request that no longer defines the waiting server tool fails with a 400 error whose message ends with ``but no `web_fetch` tool was provided``.

```json
{
  "role": "user",
  "content": [
    {
      "type": "tool_result",
      "tool_use_id": "toolu_01PjgRJLbXrXEMZwDNYLnBqk",
      "content": "Linux demo-host 6.8.0-52-generic x86_64 GNU/Linux"
    }
  ]
}
```
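One way to build this message is to walk the response content and emit one result per client call, skipping everything else. This is a minimal sketch that assumes dictionary content blocks. The `build_tool_results` helper and the `handlers` table are hypothetical, and the `run_command` handler returns a fixed string instead of running a command.

```python
def build_tool_results(content, handlers):
    """Hypothetical helper: run each client tool and build the follow-up message."""
    results = [
        {
            "type": "tool_result",
            "tool_use_id": block["id"],
            # Look up the handler by tool name and pass it the tool input.
            "content": handlers[block["name"]](**block["input"]),
        }
        for block in content
        # server_tool_use and text blocks get no tool_result.
        if block["type"] == "tool_use"
    ]
    return {"role": "user", "content": results}


# Hypothetical handler: returns a fixed string rather than running the command.
handlers = {
    "run_command": lambda command: "Linux demo-host 6.8.0-52-generic x86_64 GNU/Linux"
}

content = [
    {
        "type": "server_tool_use",
        "id": "srvtoolu_01HxbWnMRmbWyMfUtJKC45rA",
        "name": "web_fetch",
        "input": {"url": "https://example.com/article"},
    },
    {
        "type": "tool_use",
        "id": "toolu_01PjgRJLbXrXEMZwDNYLnBqk",
        "name": "run_command",
        "input": {"command": "uname -a"},
    },
]

follow_up = build_tool_results(content, handlers)
print([block["tool_use_id"] for block in follow_up["content"]])
# ['toolu_01PjgRJLbXrXEMZwDNYLnBqk']
```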

The API attaches your results to the still-open assistant turn, runs the deferred server tool (for paused code execution, resumes it), and then lets Claude continue. For a server tool Claude called directly, the next response starts with the result block that answers the previous response’s `server_tool_use` `id`, followed by the newly generated content and a fresh `stop_reason`:

```json
{
  "stop_reason": "end_turn",
  "content": [
    {
      "type": "web_fetch_tool_result",
      "tool_use_id": "srvtoolu_01HxbWnMRmbWyMfUtJKC45rA",
      "content": {
        "type": "web_fetch_result",
        "url": "https://example.com/article",
        "content": {
          "type": "document",
          "source": {
            "type": "text",
            "media_type": "text/plain",
            "data": "Full text content of the article..."
          }
        }
      }
    },
    {
      "type": "text",
      "text": "The article argues that... and your machine is running Linux..."
    }
  ]
}
```

A `server_tool_use` block and its result block pair up by `tool_use_id`, not by position: in this flow they arrive in two different responses, and the `server_tool_use` block is not repeated in the second one. On later requests, keep the whole exchange in your `messages` array in order: the first response as an `assistant` message, the `tool_result` user message, and then the next response as another `assistant` message, the same way you accumulate any other tool-use exchange.
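If you need each server call next to its result, for example for logging, scan the whole history rather than a single response. The following minimal sketch assumes dictionary messages. The `pair_server_results` helper is hypothetical, and the IDs and block contents are shortened placeholders.

```python
def pair_server_results(messages):
    """Hypothetical helper: map each server call ID to its result block, or None."""
    call_ids, results = [], {}
    for message in messages:
        # Server calls and their results appear in assistant messages with block content.
        if message["role"] != "assistant" or isinstance(message["content"], str):
            continue
        for block in message["content"]:
            if block["type"] == "server_tool_use":
                call_ids.append(block["id"])
            elif "tool_use_id" in block:
                results[block["tool_use_id"]] = block
    # Match on ID, so position and message boundaries do not matter.
    return {call_id: results.get(call_id) for call_id in call_ids}


# Placeholder history: the call and its result are in different assistant messages.
messages = [
    {"role": "user", "content": "Summarize the article and run uname -a."},
    {"role": "assistant", "content": [
        {"type": "server_tool_use", "id": "srvtoolu_a", "name": "web_fetch"},
        {"type": "tool_use", "id": "toolu_b", "name": "run_command"},
    ]},
    {"role": "user", "content": [
        {"type": "tool_result", "tool_use_id": "toolu_b", "content": "Linux"},
    ]},
    {"role": "assistant", "content": [
        {"type": "web_fetch_tool_result", "tool_use_id": "srvtoolu_a"},
        {"type": "text", "text": "The article argues that..."},
    ]},
]

pairs = pair_server_results(messages)
print(pairs["srvtoolu_a"]["type"])  # web_fetch_tool_result
```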

<Warning>
  The follow-up user message must contain nothing except `tool_result` blocks. A block added after the results, such as text, tells the API that the assistant turn is over. For a server tool Claude called directly, that leaves the turn with an unresolved server tool call, and the request fails with a 400 `invalid_request_error`:

  ```text wrap
  `web_fetch` tool use with id `srvtoolu_01HxbWnMRmbWyMfUtJKC45rA` was found without a corresponding `web_fetch_tool_result` block
  ```

  A follow-up that puts content before the results, answers only some of the client `tool_use` IDs, or contains no `tool_result` blocks at all fails earlier, with the client tool error described in [Handle tool calls](https://platform.claude.com/docs/en/agents-and-tools/tool-use/handle-tool-calls):

  ```text wrap
  `tool_use` ids were found without `tool_result` blocks immediately after: toolu_01PjgRJLbXrXEMZwDNYLnBqk. Each `tool_use` block must have a corresponding `tool_result` block in the next message.
  ```

  To give Claude more input, send it as a separate user message after the turn completes.
</Warning>
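You can catch these mistakes before sending the request with a local check. The following is a minimal sketch of the rules in the warning, not the API’s own validation. It assumes dictionary content blocks, and the `follow_up_problems` helper and its messages are hypothetical.

```python
def follow_up_problems(assistant_content, user_content):
    """Hypothetical helper: list rule violations in a follow-up user message."""
    # Treat plain string content as a single text block.
    if isinstance(user_content, str):
        user_content = [{"type": "text", "text": user_content}]

    problems = []
    # Rule 1: nothing except tool_result blocks, before or after the results.
    extra = [b["type"] for b in user_content if b["type"] != "tool_result"]
    if extra:
        problems.append(f"unexpected blocks: {extra}")

    # Rule 2: every client tool_use ID needs a matching tool_result.
    answered = {b["tool_use_id"] for b in user_content if b["type"] == "tool_result"}
    missing = [
        b["id"]
        for b in assistant_content
        if b["type"] == "tool_use" and b["id"] not in answered
    ]
    if missing:
        problems.append(f"missing tool_result for: {missing}")
    return problems


# Placeholder IDs for illustration.
assistant_content = [
    {"type": "server_tool_use", "id": "srvtoolu_a", "name": "web_fetch"},
    {"type": "tool_use", "id": "toolu_b", "name": "run_command"},
]
result = {"type": "tool_result", "tool_use_id": "toolu_b", "content": "Linux"}
text = {"type": "text", "text": "Also keep it short."}

print(follow_up_problems(assistant_content, [result]))        # []
print(follow_up_problems(assistant_content, [result, text]))  # ["unexpected blocks: ['text']"]
```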

**How this differs from `pause_turn`:** A [`pause_turn` response](https://platform.claude.com/docs/en/agents-and-tools/tool-use/server-tools#the-server-side-loop-and-pause-turn) can also end with a `server_tool_use` block that has not run. The difference is whether a client `tool_use` block is waiting on you:

* **`stop_reason` is `pause_turn`:** No client `tool_use` block is waiting. Continue by re-sending the assistant content as-is.
* **`stop_reason` is `tool_use`:** Claude stopped to call your tools. Continue by sending the response back with a new user message that holds the client `tool_result` blocks.

In both cases, the API runs the pending server tool at the start of the next request.
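The two cases can share one branch on `stop_reason` that decides what to append to `messages`. This is a minimal sketch that assumes dictionary responses. The `next_messages` helper, the `run_tool` callback, and the sample responses are hypothetical.

```python
def next_messages(messages, response, run_tool):
    """Hypothetical helper: return messages for the next request, or None if done."""
    history = [*messages, {"role": "assistant", "content": response["content"]}]

    if response["stop_reason"] == "pause_turn":
        # No client call is waiting: resend the assistant content as-is.
        return history

    if response["stop_reason"] == "tool_use":
        # Client calls are waiting: add a user message of tool_result blocks only.
        results = [
            {"type": "tool_result", "tool_use_id": b["id"], "content": run_tool(b)}
            for b in response["content"]
            if b["type"] == "tool_use"
        ]
        return [*history, {"role": "user", "content": results}]

    return None  # any other stop reason needs different handling


# Placeholder blocks and a fixed tool output for illustration.
messages = [{"role": "user", "content": "Fetch the article and run uname -a."}]
server_call = {"type": "server_tool_use", "id": "srvtoolu_a", "name": "web_fetch"}
client_call = {"type": "tool_use", "id": "toolu_b", "name": "run_command"}

paused = next_messages(
    messages,
    {"stop_reason": "pause_turn", "content": [server_call]},
    lambda block: "Linux",
)
mixed = next_messages(
    messages,
    {"stop_reason": "tool_use", "content": [server_call, client_call]},
    lambda block: "Linux",
)
print([m["role"] for m in paused])  # ['user', 'assistant']
print([m["role"] for m in mixed])   # ['user', 'assistant', 'user']
```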

The following example enables web fetch together with a user-defined `run_command` tool and handles the mixed response:

<CodeGroup>
  ```bash cURL
  # If "stop_reason" is "tool_use" and a server_tool_use block has no matching
  # result block, that call is not finished. Run the client tools, then POST
  # again with the assistant content, one more user message containing only their
  # tool_result blocks, and the same tools array.
  curl https://api.anthropic.com/v1/messages \
    -H "x-api-key: $ANTHROPIC_API_KEY" \
    -H "anthropic-version: 2026-10-21" \
    -H "content-type: application/json" \
    -d '{
      "model": "claude-opus-5-6",
      "max_tokens": 4096,
      "messages": [
        {
          "role": "user",
          "content": "Summarize https://example.com/article and run uname -a to tell me what system this is on."
        }
      ],
      "tools": [
        {"type": "web_fetch_20250910", "name": "web_fetch", "max_uses": 5},
        {
          "name": "run_command",
          "description": "Run a shell command on this computer and return its output.",
          "input_schema": {
            "type": "object",
            "properties": {"command": {"type": "string", "description": "The command to run"}},
            "required": ["command"]
          }
        }
      ]
    }'
  ```

  ```bash CLI
  # If "stop_reason" is "tool_use" and a server_tool_use block has no matching
  # result block, run the client tools and re-run with the assistant content and
  # a user message of only their tool_result blocks appended.
  ant messages create <<'YAML'
  model: claude-opus-5-6
  max_tokens: 4096
  messages:
    - role: user
      content: "Summarize https://example.com/article and run uname -a to tell me what system this is on."
  tools:
    - {type: web_fetch_20250910, name: web_fetch, max_uses: 5}
    - name: run_command
      description: Run a shell command on this computer and return its output.
      input_schema:
        type: object
        properties:
          command: {type: string, description: The command to run}
        required: [command]
  YAML
  ```

  ```python Python
  import anthropic

  client = anthropic.Anthropic()

  tools = [
      {"type": "web_fetch_20250910", "name": "web_fetch", "max_uses": 5},
      {
          "name": "run_command",
          "description": "Run a shell command on this computer and return its output.",
          "input_schema": {
              "type": "object",
              "properties": {
                  "command": {"type": "string", "description": "The command to run"}
              },
              "required": ["command"],
          },
      },
  ]
  messages = [
      {
          "role": "user",
          "content": "Summarize https://example.com/article and run uname -a to tell me what system this is on.",
      }
  ]

  response = client.messages.create(
      model="claude-opus-5-6", max_tokens=4096, tools=tools, messages=messages
  )

  tool_results = [
      {
          "type": "tool_result",
          "tool_use_id": block.id,
          # Run your tool here. This example returns a fixed string.
          "content": "Linux demo-host 6.8.0-52-generic x86_64 GNU/Linux",
      }
      for block in response.content
      if block.type == "tool_use"
  ]

  if response.stop_reason == "tool_use" and tool_results:
      # A server_tool_use block with no result block in this response is not finished; its result arrives in a later response.
      # Send back only the client tool_result blocks, with the same tools.
      continuation = client.messages.create(
          model="claude-opus-5-6",
          max_tokens=4096,
          tools=tools,
          messages=[
              *messages,
              {"role": "assistant", "content": response.content},
              {"role": "user", "content": tool_results},
          ],
      )
      # If a web_fetch was deferred, it runs on this request and its
      # web_fetch_tool_result is the first block of continuation.content.
      print(continuation)
  else:
      print(response)
  ```

  ```typescript TypeScript
  import Anthropic from "@anthropic-ai/sdk";

  const client = new Anthropic();

  const webFetchTool = {
    type: "web_fetch_20250910",
    name: "web_fetch",
    max_uses: 5
  } as const;
  const runCommandTool: Anthropic.Tool = {
    name: "run_command",
    description: "Run a shell command on this computer and return its output.",
    input_schema: {
      type: "object" as const,
      properties: {
        command: { type: "string", description: "The command to run" }
      },
      required: ["command"]
    }
  };
  const messages: Anthropic.MessageParam[] = [
    {
      role: "user",
      content:
        "Summarize https://example.com/article and run uname -a to tell me what system this is on."
    }
  ];

  const response = await client.messages.create({
    model: "claude-opus-5-6",
    max_tokens: 4096,
    tools: [webFetchTool, runCommandTool],
    messages
  });

  const toolResults: Anthropic.ToolResultBlockParam[] = [];
  for (const block of response.content) {
    if (block.type === "tool_use") {
      toolResults.push({
        type: "tool_result",
        tool_use_id: block.id,
        // Run your tool here. This example returns a fixed string.
        content: "Linux demo-host 6.8.0-52-generic x86_64 GNU/Linux"
      });
    }
  }

  if (response.stop_reason === "tool_use" && toolResults.length > 0) {
    // A server_tool_use block with no result block in this response is not finished; its result arrives in a later response.
    // Send back only the client tool_result blocks, with the same tools.
    const continuation = await client.messages.create({
      model: "claude-opus-5-6",
      max_tokens: 4096,
      tools: [webFetchTool, runCommandTool],
      messages: [
        ...messages,
        { role: "assistant", content: response.content },
        { role: "user", content: toolResults }
      ]
    });
    // If a web_fetch was deferred, it runs on this request and its
    // web_fetch_tool_result is the first block of continuation.content.
    console.log(continuation);
  } else {
    console.log(response);
  }
  ```

  ```csharp C#
  using System.Text.Json;
  using Anthropic;
  using Anthropic.Models.Messages;

  AnthropicClient client = new();

  List<ToolUnion> tools =
  [
      new ToolUnion(new WebFetchTool20250910() { MaxUses = 5 }),
      new ToolUnion(new Tool()
      {
          Name = "run_command",
          Description = "Run a shell command on this computer and return its output.",
          InputSchema = new InputSchema()
          {
              Properties = new Dictionary<string, JsonElement>
              {
                  ["command"] = JsonSerializer.SerializeToElement(
                      new { type = "string", description = "The command to run" }
                  ),
              },
              Required = ["command"],
          },
      }),
  ];
  MessageParam userMessage = new UserMessageParam
  {
      Content = "Summarize https://example.com/article and run uname -a to tell me what system this is on."
  };

  var response = await client.Messages.Create(new MessageCreateParams
  {
      Model = Model.ClaudeOpus5_6,
      MaxTokens = 4096,
      Tools = tools,
      Messages = [userMessage]
  });

  var toolResults = new List<ContentBlockParam>();
  foreach (var block in response.Content)
  {
      if (block.TryPickToolUse(out var toolUse))
      {
          toolResults.Add(new ContentBlockParam(new ToolResultBlockParam()
          {
              ToolUseID = toolUse.ID,
              // Run your tool here. This example returns a fixed string.
              Content = "Linux demo-host 6.8.0-52-generic x86_64 GNU/Linux",
          }));
      }
  }

  if (response.StopReason?.Value() == StopReason.ToolUse && toolResults.Count > 0)
  {
      // A server_tool_use block with no result block in this response is not finished; its result arrives in a later response.
      // Send back only the client tool_result blocks, with the same tools.
      var continuation = await client.Messages.Create(new MessageCreateParams
      {
          Model = Model.ClaudeOpus5_6,
          MaxTokens = 4096,
          Tools = tools,
          Messages =
          [
              userMessage,
              new AssistantMessageParam
              {
                  Content = response.Content.Select(block => new ContentBlockParam(block.Json)).ToList()
              },
              new UserMessageParam { Content = toolResults }
          ]
      });
      // If a web_fetch was deferred, it runs on this request and its
      // web_fetch_tool_result is the first block of continuation.Content.
      Console.WriteLine(continuation);
  }
  else
  {
      Console.WriteLine(response);
  }
  ```

  ```go Go
  package main

  import (
  	"context"
  	"fmt"
  	"log"

  	"github.com/anthropics/anthropic-sdk-go/v2"
  )

  func main() {
  	client := anthropic.NewClient()

  	tools := []anthropic.ToolUnionParam{
  		{OfWebFetchTool20250910: &anthropic.WebFetchTool20250910Param{
  			MaxUses: anthropic.Int(5),
  		}},
  		{OfTool: &anthropic.ToolParam{
  			Name:        "run_command",
  			Description: anthropic.String("Run a shell command on this computer and return its output."),
  			InputSchema: anthropic.ToolInputSchemaParam{
  				Properties: map[string]any{
  					"command": map[string]any{
  						"type":        "string",
  						"description": "The command to run",
  					},
  				},
  				Required: []string{"command"},
  			},
  		}},
  	}
  	userMessage := anthropic.NewUserMessage(anthropic.NewTextBlock("Summarize https://example.com/article and run uname -a to tell me what system this is on."))

  	response, err := client.Messages.New(context.TODO(), anthropic.MessageNewParams{
  		Model:     anthropic.ModelClaudeOpus5_6,
  		MaxTokens: 4096,
  		Tools:     tools,
  		Messages:  []anthropic.MessageParam{userMessage},
  	})
  	if err != nil {
  		log.Fatal(err)
  	}

  	var toolResults []anthropic.ContentBlockParamUnion
  	for _, block := range response.Content {
  		if toolUse, ok := block.AsAny().(anthropic.ToolUseBlock); ok {
  			// Run your tool here. This example returns a fixed string.
  			output := "Linux demo-host 6.8.0-52-generic x86_64 GNU/Linux"
  			toolResults = append(toolResults, anthropic.NewToolResultBlock(toolUse.ID, output, false))
  		}
  	}

  	if response.StopReason == anthropic.StopReasonToolUse && len(toolResults) > 0 {
  		// A server_tool_use block with no result block in this response is not finished; its result arrives in a later response.
  		// Send back only the client tool_result blocks, with the same tools.
  		continuation, err := client.Messages.New(context.TODO(), anthropic.MessageNewParams{
  			Model:     anthropic.ModelClaudeOpus5_6,
  			MaxTokens: 4096,
  			Tools:     tools,
  			Messages: []anthropic.MessageParam{
  				userMessage,
  				response.ToParam(),
  				anthropic.NewUserMessage(toolResults...),
  			},
  		})
  		if err != nil {
  			log.Fatal(err)
  		}
  		// If a web_fetch was deferred, it runs on this request and its
  		// web_fetch_tool_result is the first block of continuation.Content.
  		fmt.Println(continuation)
  	} else {
  		fmt.Println(response)
  	}
  }
  ```

  ```java Java
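  import com.anthropic.client.AnthropicClient;
  import com.anthropic.client.okhttp.AnthropicOkHttpClient;
  import com.anthropic.core.JsonValue;
  import com.anthropic.models.messages.ContentBlock;
  import com.anthropic.models.messages.ContentBlockParam;
  import com.anthropic.models.messages.Message;
  import com.anthropic.models.messages.MessageCreateParams;
  import com.anthropic.models.messages.Model;
  import com.anthropic.models.messages.StopReason;
  import com.anthropic.models.messages.Tool;
  import com.anthropic.models.messages.ToolResultBlockParam;
  import com.anthropic.models.messages.WebFetchTool20250910;

  void main() {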
      AnthropicClient client = AnthropicOkHttpClient.fromEnv();

      Tool runCommandTool = Tool.builder()
          .name("run_command")
          .description("Run a shell command on this computer and return its output.")
          .inputSchema(Tool.InputSchema.builder()
              .properties(JsonValue.from(Map.of(
                  "command", Map.of("type", "string", "description", "The command to run")
              )))
              .putAdditionalProperty("required", JsonValue.from(List.of("command")))
              .build())
          .build();
      String prompt = "Summarize https://example.com/article and run uname -a to tell me what system this is on.";

      Message response = client.messages().create(MessageCreateParams.builder()
          .model(Model.CLAUDE_OPUS_5_6)
          .maxTokens(4096L)
          .addTool(WebFetchTool20250910.builder()
              .maxUses(5L)
              .build())
          .addTool(runCommandTool)
          .addUserMessage(prompt)
          .build());

      List<ContentBlockParam> toolResults = new ArrayList<>();
      for (ContentBlock block : response.content()) {
          block.toolUse().ifPresent(toolUse -> toolResults.add(ContentBlockParam.ofToolResult(
              ToolResultBlockParam.builder()
                  .toolUseId(toolUse.id())
                  // Run your tool here. This example returns a fixed string.
                  .content("Linux demo-host 6.8.0-52-generic x86_64 GNU/Linux")
                  .build()
          )));
      }

      boolean isToolUse = response.stopReason()
          .map(StopReason.TOOL_USE::equals)
          .orElse(false);
      if (isToolUse && !toolResults.isEmpty()) {
          // A server_tool_use block with no result block in this response is not finished; its result arrives in a later response.
          // Send back only the client tool_result blocks, with the same tools.
          Message continuation = client.messages().create(MessageCreateParams.builder()
              .model(Model.CLAUDE_OPUS_5_6)
              .maxTokens(4096L)
              .addTool(WebFetchTool20250910.builder()
                  .maxUses(5L)
                  .build())
              .addTool(runCommandTool)
              .addUserMessage(prompt)
              .addMessage(response)
              .addUserMessageOfContentBlockParams(toolResults)
              .build());
          // If a web_fetch was deferred, it runs on this request and its
          // web_fetch_tool_result is the first block of continuation.content().
          IO.println(continuation);
      } else {
          IO.println(response);
      }
  }
  ```

  ```php PHP
  $client = new Client();

  $tools = [
      ['type' => 'web_fetch_20250910', 'name' => 'web_fetch', 'max_uses' => 5],
      [
          'name' => 'run_command',
          'description' => 'Run a shell command on this computer and return its output.',
          'input_schema' => [
              'type' => 'object',
              'properties' => [
                  'command' => ['type' => 'string', 'description' => 'The command to run']
              ],
              'required' => ['command']
          ]
      ]
  ];
  $userMessage = ['role' => 'user', 'content' => 'Summarize https://example.com/article and run uname -a to tell me what system this is on.'];

  $response = $client->messages->create(
      maxTokens: 4096,
      messages: [$userMessage],
      model: 'claude-opus-5-6',
      tools: $tools,
  );

  $toolResults = [];
  foreach ($response->content as $block) {
      if ($block->type === 'tool_use') {
          $toolResults[] = [
              'type' => 'tool_result',
              'tool_use_id' => $block->id,
              // Run your tool here. This example returns a fixed string.
              'content' => 'Linux demo-host 6.8.0-52-generic x86_64 GNU/Linux'
          ];
      }
  }

  if ($response->stopReason === 'tool_use' && count($toolResults) > 0) {
      // A server_tool_use block with no result block in this response is not finished; its result arrives in a later response.
      // Send back only the client tool_result blocks, with the same tools.
      $continuation = $client->messages->create(
          maxTokens: 4096,
          messages: [
              $userMessage,
              ['role' => 'assistant', 'content' => $response->content],
              ['role' => 'user', 'content' => $toolResults],
          ],
          model: 'claude-opus-5-6',
          tools: $tools,
      );
      // If a web_fetch was deferred, it runs on this request and its
      // web_fetch_tool_result is the first block of $continuation->content.
      echo $continuation;
  } else {
      echo $response;
  }
  ```

  ```ruby Ruby
  client = Anthropic::Client.new

  tools = [
    { type: "web_fetch_20250910", name: "web_fetch", max_uses: 5 },
    {
      name: "run_command",
      description: "Run a shell command on this computer and return its output.",
      input_schema: {
        type: "object",
        properties: {
          command: { type: "string", description: "The command to run" }
        },
        required: ["command"]
      }
    }
  ]
  user_message = {
    role: "user",
    content: "Summarize https://example.com/article and run uname -a to tell me what system this is on."
  }

  response = client.messages.create(
    model: Anthropic::Model::CLAUDE_OPUS_5_6,
    max_tokens: 4096,
    tools: tools,
    messages: [user_message]
  )

  tool_results = []
  response.content.each do |block|
    next unless block.type == :tool_use

    tool_results << {
      type: "tool_result",
      tool_use_id: block.id,
      # Run your tool here. This example returns a fixed string.
      content: "Linux demo-host 6.8.0-52-generic x86_64 GNU/Linux"
    }
  end

  if response.stop_reason == :tool_use && !tool_results.empty?
    # A server_tool_use block with no result block in this response is not finished; its result arrives in a later response.
    # Send back only the client tool_result blocks, with the same tools.
    continuation = client.messages.create(
      model: Anthropic::Model::CLAUDE_OPUS_5_6,
      max_tokens: 4096,
      tools: tools,
      messages: [
        user_message,
        { role: "assistant", content: response.content },
        { role: "user", content: tool_results }
      ]
    )
    # If a web_fetch was deferred, it runs on this request and its
    # web_fetch_tool_result is the first block of continuation.content.
    puts continuation
  else
    puts response
  end
  ```

  ```rust Rust
  // cargo add anthropic schemars --features anthropic/schemars
  // cargo add tokio --features macros,rt-multi-thread
  #[derive(JsonSchema)]
  struct RunCommand {
      /// The command to run
      command: String,
  }

  #[tokio::main]
  async fn main() -> anthropic::Result<()> {
      let client = Client::from_env()?;

      let run_command = Tool::for_type::<RunCommand>("run_command")
          .description("Run a shell command on this computer and return its output.");

      let prompt = "Summarize https://example.com/article and run uname -a to tell me what system \
          this is on.";
      let question = MessageParam::user(prompt);
      let params = MessageCreateParams::builder()
          .model(Model::ClaudeOpus5_6)
          .max_tokens(4096)
          .messages([question])
          .add_tool(WebFetchTool20250910::new().max_uses(5))
          .add_tool(run_command)
          .build();
      let response = client.messages().create(&params).await?;

      let tool_results: Vec<_> = response
          .tool_uses()
          // Run your tool here. This example returns a fixed string.
          .map(|call| call.result("Linux demo-host 6.8.0-52-generic x86_64 GNU/Linux"))
          .collect();

      if response.stop_reason == Some(StopReason::ToolUse) && !tool_results.is_empty() {
          // A server_tool_use block with no result block in this response is not finished;
          // its result arrives in a later response.
          // Send back only the client tool_result blocks, with the same tools.
          let params = params
              .add_message(response)
              .add_message(MessageParam::user(tool_results));
          let continuation = client.messages().create(params).await?;
          // If a web_fetch was deferred, it runs on this request and its
          // web_fetch_tool_result is the first block of continuation.content.
          println!("{continuation:#?}");
      } else {
          println!("{response:#?}");
      }
      Ok(())
  }
  ```
</CodeGroup>

This code is also correct when Claude does not mix the two kinds of call. A turn with only client `tool_use` blocks takes the same continuation path. A turn with only server tool calls needs no client `tool_result` blocks from you, because its result blocks are normally already present. If that turn comes back suspended, for example as a [`pause_turn` response](https://platform.claude.com/docs/en/agents-and-tools/tool-use/server-tools#the-server-side-loop-and-pause-turn), re-send it as-is instead.
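These branches can be sketched as one function that builds the `messages` for the follow-up request. This is a minimal sketch, assuming the response is already parsed into a plain dictionary. The `next_messages` helper and the `run_tool` callback are hypothetical names, not part of any SDK.

```python
from typing import Any, Callable, Optional

Block = dict[str, Any]


# Hypothetical helper: works on parsed JSON, not on SDK objects.
def next_messages(
    messages: list[Block],
    response: Block,
    run_tool: Callable[[Block], str],  # hypothetical callback that runs a client tool
) -> Optional[list[Block]]:
    """Return messages for the follow-up request, or None if no tool continuation is needed."""
    assistant = {"role": "assistant", "content": response["content"]}

    if response["stop_reason"] == "pause_turn":
        # Suspended server-side loop: send the paused content back unchanged.
        return [*messages, assistant]

    if response["stop_reason"] == "tool_use":
        # Answer client tool_use blocks only; server_tool_use blocks get no tool_result.
        results = [
            {"type": "tool_result", "tool_use_id": block["id"], "content": run_tool(block)}
            for block in response["content"]
            if block["type"] == "tool_use"
        ]
        if results:
            return [*messages, assistant, {"role": "user", "content": results}]

    return None
```

Send the returned list with the same `tools` as the original request, and repeat until the function returns `None`.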

## ZDR and allowed\_callers

The basic versions of web search (`web_search_20250305`) and web fetch (`web_fetch_20250910`) are eligible for [Zero Data Retention (ZDR)](https://platform.claude.com/docs/en/manage-claude/api-and-data-retention).

The `_20260209` and later versions with dynamic filtering are **not** ZDR-eligible by default because dynamic filtering relies on code execution internally.

To use a `_20260209` or later server tool with ZDR, disable dynamic filtering by setting `"allowed_callers": ["direct"]` on the tool:

```json
{
  "type": "web_search_20260209",
  "name": "web_search",
  "allowed_callers": ["direct"]
}
```

This setting restricts the tool to direct calls and bypasses the internal code execution step.

`allowed_callers` controls how a tool can be called: directly by Claude (`"direct"`), from inside a code execution container (for example, `"code_execution_20260120"`), or both. The `_20260209` versions of the web tools default to the code execution caller only; earlier versions default to `["direct"]`. On [models that don’t support programmatic tool calling](https://platform.claude.com/docs/en/agents-and-tools/tool-use/programmatic-tool-calling#feature-availability), the `_20260209` versions require `allowed_callers: ["direct"]`. Without it, the API returns a validation error that tells you to set it.
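If you build the `tools` list in code, you can apply the setting to every affected web tool in one pass. This is a minimal sketch, assuming the suffix of the tool `type` is a numeric date that orders versions. The `with_direct_caller` helper is a hypothetical name.

```python
from typing import Any

# Assumption: version suffixes are YYYYMMDD dates, so they compare as integers.
DYNAMIC_FILTERING_SINCE = 20260209


# Hypothetical helper, not an SDK function.
def with_direct_caller(tool: dict[str, Any]) -> dict[str, Any]:
    """Set allowed_callers to ["direct"] on web tools that use dynamic filtering."""
    # Client tools may have no "type" field; they fall through unchanged.
    family, _, version = tool.get("type", "").rpartition("_")
    if (
        family in ("web_search", "web_fetch")
        and version.isdigit()
        and int(version) >= DYNAMIC_FILTERING_SINCE
    ):
        return {**tool, "allowed_callers": ["direct"]}
    return tool


tools = [
    {"type": "web_search_20260209", "name": "web_search"},
    {"type": "web_fetch_20250910", "name": "web_fetch"},
]
tools = [with_direct_caller(tool) for tool in tools]
```

Only the `web_search_20260209` entry changes, because the older web fetch version already defaults to `["direct"]`.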

<Note>
  Even when you use web fetch in a ZDR-eligible configuration, website publishers might retain any parameters in the URL when Claude fetches content from their site.
</Note>

## Domain filtering

Server tools that access the web accept `allowed_domains` and `blocked_domains` parameters to control which domains Claude can reach. Both are fields on the tool object:

```json
{
  "type": "web_search_20250305",
  "name": "web_search",
  "allowed_domains": ["example.com", "docs.python.org"]
}
```

When using domain filters:

* Domains should not include the HTTP/HTTPS scheme (use `example.com` instead of `https://example.com`).
* Subdomains are automatically included (`example.com` covers `docs.example.com`).
* A specific subdomain restricts results to that subdomain (`docs.example.com` returns only results from that subdomain, not from `example.com` or `api.example.com`).
* Subpaths are supported for web search and match anything after the path (`example.com/blog` matches `example.com/blog/post-1`).
* Web fetch matches on the domain only: an entry that includes a path never matches a web fetch URL.
* You can use either `allowed_domains` or `blocked_domains`, but not both in the same request.
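The matching rules above can be approximated locally to predict which URLs an entry covers. This is a sketch, not the API’s matcher: `entry_matches` is a hypothetical name, and it ignores wildcards.

```python
from urllib.parse import urlsplit


# Hypothetical helper that approximates the documented rules.
def entry_matches(entry: str, url: str, tool_name: str) -> bool:
    domain, _, path = entry.partition("/")
    domain = domain.lower()
    parts = urlsplit(url)
    host = parts.hostname or ""  # hostname is already lowercased

    # The host must be the domain itself or one of its subdomains.
    if host != domain and not host.endswith("." + domain):
        return False
    if not path:
        return True
    # An entry with a path never matches a web fetch URL.
    if tool_name == "web_fetch":
        return False
    # For web search, a subpath matches anything after the path.
    return parts.path.startswith("/" + path)


print(entry_matches("example.com", "https://docs.example.com/a", "web_search"))  # True
print(entry_matches("docs.example.com", "https://api.example.com/", "web_search"))  # False
print(entry_matches("example.com/blog", "https://example.com/blog/post-1", "web_search"))  # True
print(entry_matches("example.com/blog", "https://example.com/blog/post-1", "web_fetch"))  # False
```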

**Wildcard support:**

* Wildcards (`*`) are not allowed in the domain itself, only in the path after it.
* Valid: `example.com/*`, `example.com/*/articles`
* Invalid: `*.example.com`, `ex*.com`

Invalid domain formats are rejected at request time with a 400 `invalid_request_error`.
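A local check can catch the documented format mistakes before you send the request. This is a minimal sketch that covers only the rules on this page, so the API might reject other formats too. The `check_domain_filters` name and its messages are hypothetical.

```python
from typing import Any


# Hypothetical pre-flight check; the messages are not API error text.
def check_domain_filters(tool: dict[str, Any]) -> list[str]:
    """Return a description of each problem found in one tool definition."""
    problems = []
    if "allowed_domains" in tool and "blocked_domains" in tool:
        problems.append("use allowed_domains or blocked_domains, not both")

    for entry in tool.get("allowed_domains", []) + tool.get("blocked_domains", []):
        if entry.lower().startswith(("http://", "https://")):
            problems.append(f"{entry}: remove the scheme")
        elif "*" in entry.split("/", 1)[0]:
            # Wildcards are valid only in the path, after the first slash.
            problems.append(f"{entry}: wildcard in domain")
    return problems


tool = {
    "type": "web_search_20250305",
    "name": "web_search",
    "allowed_domains": ["example.com/*", "*.example.com"],
}
print(check_domain_filters(tool))  # ['*.example.com: wildcard in domain']
```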

<Note>
  Request-level domain restrictions work together with any organization-level domain restrictions configured in the Claude Console. Request-level `allowed_domains` must be a subset of the organization-level allowed list; entries outside it cause the API to return a validation error. A request-level allowed list that includes a domain your organization blocks is rejected with a `400` error that names the conflicting entries.
</Note>
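The two organization-level constraints can be sketched as set operations. This example assumes you keep your own copy of the organization lists and compares entries as exact strings, which might be stricter than the API’s handling of subdomains. The function name and the sample domains are hypothetical.

```python
from typing import Iterable, Optional


# Hypothetical helper. Assumption: entries are compared as exact strings.
def org_conflicts(
    request_allowed: Iterable[str],
    org_allowed: Optional[Iterable[str]],  # None when there is no organization allowed list
    org_blocked: Iterable[str] = (),
) -> dict[str, list[str]]:
    requested = set(request_allowed)
    # Entries that break the subset requirement.
    outside = requested - set(org_allowed) if org_allowed is not None else set()
    # Entries that the organization blocks.
    blocked = requested & set(org_blocked)
    return {"outside_allowed": sorted(outside), "blocked": sorted(blocked)}


print(org_conflicts(["example.com", "example.org"], ["example.com"]))
# {'outside_allowed': ['example.org'], 'blocked': []}
```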

<Warning>
  Unicode characters in domain names can bypass domain filters through homograph attacks: `аmazon.com` (with a Cyrillic `а`) looks identical to `amazon.com` but is a different domain. Use ASCII-only domain names in allow and block lists, and audit existing entries for non-ASCII characters.
</Warning>
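One way to run that audit is to list each non-ASCII character by its Unicode name, which makes look-alike letters visible. This is a minimal sketch, and `non_ascii_entries` is a hypothetical name.

```python
import unicodedata


# Hypothetical audit helper.
def non_ascii_entries(domains: list[str]) -> dict[str, list[str]]:
    """Map each entry that contains non-ASCII characters to their Unicode names."""
    return {
        entry: [unicodedata.name(char, "UNKNOWN") for char in entry if not char.isascii()]
        for entry in domains
        if not entry.isascii()
    }


# "\u0430" is the Cyrillic letter that looks like a Latin "a".
for entry, names in non_ascii_entries(["amazon.com", "\u0430mazon.com"]).items():
    print(ascii(entry), names)
# '\u0430mazon.com' ['CYRILLIC SMALL LETTER A']
```

This check passes Punycode entries (labels that start with `xn--`) because they are ASCII, so review those separately.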

For domain lists and your organization’s settings in Claude Managed Agents sessions, see [Restrict web search and web fetch domains](https://platform.claude.com/docs/en/managed-agents/tools-web-restrictions).

## Dynamic filtering with code execution

The `_20260209` and later versions of web search and web fetch use code execution internally to apply dynamic filters to the results they return.

<Note>
  You don’t need to add a `code_execution` tool for these versions: when dynamic filtering runs, the API provisions code execution for the request automatically, and both tools share a single execution container. If you do include one, use `code_execution_20260120` or later; the API rejects older code execution versions alongside these web tool versions.
</Note>
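The version constraint can be checked before you send a request. This is a minimal sketch that reads the numeric date at the end of the web search, web fetch, and code execution `type` values. Both function names are hypothetical, and `code_execution_20250825` stands in for any older version.

```python
from typing import Any


# Hypothetical helper. Web search, web fetch, and code execution types end in a YYYYMMDD suffix.
def split_type(tool: dict[str, Any]) -> tuple[str, int]:
    family, _, version = tool.get("type", "").rpartition("_")
    return (family, int(version)) if version.isdigit() else ("", 0)


# Hypothetical pre-flight check, not an SDK function.
def incompatible_code_execution(tools: list[dict[str, Any]]) -> list[str]:
    """Return code execution types that are too old for the web tools in this list."""
    parsed = [split_type(tool) for tool in tools]
    has_new_web_tool = any(
        family in ("web_search", "web_fetch") and version >= 20260209
        for family, version in parsed
    )
    if not has_new_web_tool:
        return []
    return [
        f"{family}_{version}"
        for family, version in parsed
        if family == "code_execution" and version < 20260120
    ]


tools = [
    {"type": "web_search_20260209", "name": "web_search"},
    {"type": "code_execution_20250825", "name": "code_execution"},
]
print(incompatible_code_execution(tools))  # ['code_execution_20250825']
```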

## Streaming server-tool events

Server-tool events stream as part of the normal server-sent events (SSE) flow. A `server_tool_use` block that Claude calls directly streams like a client `tool_use` block: a `content_block_start` event followed by `content_block_delta` events that carry `input_json_delta` deltas. The result block arrives complete in a single `content_block_start` event, with no deltas.
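The difference between the two block types shows up when you reassemble them. This is a minimal sketch, assuming the SSE payloads are already parsed into dictionaries. It handles tool input deltas only, and `collect_blocks` and the sample events are illustrative.

```python
import json
from typing import Any, Iterable


# Hypothetical helper that rebuilds tool blocks from parsed events.
def collect_blocks(events: Iterable[dict[str, Any]]) -> list[dict[str, Any]]:
    blocks: dict[int, dict[str, Any]] = {}
    fragments: dict[int, list[str]] = {}
    for event in events:
        if event["type"] == "content_block_start":
            # A result block is already complete at this point.
            blocks[event["index"]] = dict(event["content_block"])
        elif (
            event["type"] == "content_block_delta"
            and event["delta"]["type"] == "input_json_delta"
        ):
            fragments.setdefault(event["index"], []).append(event["delta"]["partial_json"])
        elif event["type"] == "content_block_stop":
            # Fragments are partial JSON, so parse them only after the block ends.
            raw = "".join(fragments.pop(event["index"], []))
            if raw:
                blocks[event["index"]]["input"] = json.loads(raw)
    return [blocks[index] for index in sorted(blocks)]


# Illustrative events with a placeholder ID and an empty result.
events = [
    {"type": "content_block_start", "index": 0, "content_block": {
        "type": "server_tool_use", "id": "srvtoolu_1", "name": "web_search", "input": {}}},
    {"type": "content_block_delta", "index": 0,
     "delta": {"type": "input_json_delta", "partial_json": '{"query": "quan'}},
    {"type": "content_block_delta", "index": 0,
     "delta": {"type": "input_json_delta", "partial_json": 'tum"}'}},
    {"type": "content_block_stop", "index": 0},
    {"type": "content_block_start", "index": 1, "content_block": {
        "type": "web_search_tool_result", "tool_use_id": "srvtoolu_1", "content": []}},
    {"type": "content_block_stop", "index": 1},
]
call, result = collect_blocks(events)
print(call["input"])  # {'query': 'quantum'}
```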

See [Streaming messages](https://platform.claude.com/docs/en/build-with-claude/streaming) for the full event reference. Individual tool pages document tool-specific event names where they differ.

## Batch requests

All server tools support batch processing. In a batch, the agentic loop runs just as it does for synchronous requests, with a higher per-turn iteration limit. If the loop reaches that limit, the response ends with `stop_reason: "pause_turn"`; you can continue it by submitting a follow-up request with the returned content. See [Server tools and the agentic loop](https://platform.claude.com/docs/en/build-with-claude/batch-processing#server-tools-and-the-agentic-loop) for details.
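Building those follow-up requests can be sketched as a pass over the batch results. This example assumes requests and results are parsed into dictionaries with the Message Batches `custom_id`, `params`, and `result` fields. The `continuation_requests` helper is hypothetical, and it does not handle resumption tokens.

```python
from typing import Any


# Hypothetical helper that works on parsed batch requests and results.
def continuation_requests(
    requests: list[dict[str, Any]],
    results: list[dict[str, Any]],
) -> list[dict[str, Any]]:
    """Build one follow-up request for each result that ended with pause_turn."""
    # Match results to requests by custom_id instead of by position.
    params_by_id = {request["custom_id"]: request["params"] for request in requests}
    follow_ups = []
    for entry in results:
        result = entry["result"]
        if result["type"] != "succeeded":
            continue  # only succeeded results include a message
        message = result["message"]
        if message["stop_reason"] != "pause_turn":
            continue
        params = params_by_id[entry["custom_id"]]
        paused = {"role": "assistant", "content": message["content"]}
        # Keep the model, tools, and other parameters; append the paused content.
        next_params = {**params, "messages": [*params["messages"], paused]}
        # If the response includes a container, send its ID back so its files are kept.
        if message.get("container"):
            next_params["container"] = message["container"]["id"]
        follow_ups.append({
            "custom_id": entry["custom_id"],
            "params": next_params,
        })
    return follow_ups
```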

If the request enables Resumable Messages, which are in beta, continue a `pause_turn` result in a later batch. Send its resumption token along with the paused content, as the [steps for Message Batches](https://platform.claude.com/docs/en/build-with-claude/resumption-special-cases#message-batches) describe.

Common batch workloads include enriching a dataset with information from the web, checking a large set of documents against current sources, and running analysis code over many files.

## Next steps

<CardGroup cols={2}>
  <Card title="Troubleshooting tool use" icon="wrench" href="https://platform.claude.com/docs/en/agents-and-tools/tool-use/troubleshooting-tool-use">
    Fix the most common tool-use errors with symptom-to-fix diagnostic tables.
  </Card>

  <Card title="Web search tool" icon="magnifying-glass" href="https://platform.claude.com/docs/en/agents-and-tools/tool-use/web-search-tool">
    Search the web and cite results.
  </Card>

  <Card title="Web fetch tool" icon="download" href="https://platform.claude.com/docs/en/agents-and-tools/tool-use/web-fetch-tool">
    Fetch and read content from specific URLs to augment Claude’s context with live web content.
  </Card>

  <Card title="Code execution tool" icon="terminal" href="https://platform.claude.com/docs/en/agents-and-tools/tool-use/code-execution-tool">
    Run Python and Bash code in a sandboxed container to analyze data, generate files, and iterate on solutions.
  </Card>

  <Card title="Tool search tool" icon="compass" href="https://platform.claude.com/docs/en/agents-and-tools/tool-use/tool-search-tool">
    Discover and load tools on demand.
  </Card>
</CardGroup>