---
title: Strict tool use
url: https://platform.claude.com/docs/en/agents-and-tools/tool-use/strict-tool-use
description: Enforce JSON Schema compliance on Claude's tool inputs.
featureMetadata:
  status: stable
  zdr:
    eligibility: qualified
    note: "Restrictions apply to [Covered Models](https://platform.claude.com/docs/en/manage-claude/api-and-data-retention#model-specific-data-retention-requirements). Your prompts and Claude's outputs are not stored. Only the JSON schema is cached, for up to 24 hours since last use. This also covers strict tool use (`strict: true` on tools), which uses the same grammar pipeline."
  supportedModels:
    - claude-fable-5-2
    - claude-mythos-5-2
    - claude-fable-5-1
    - claude-mythos-5-1
    - claude-fable-5
    - claude-mythos-5
    - claude-mythos-preview
    - claude-opus-5-6
    - claude-opus-5-5
    - claude-opus-5
    - claude-sonnet-5-6
    - claude-sonnet-5-5
    - claude-sonnet-5
    - claude-haiku-5-5
    - claude-haiku-4-5-20251001
    - claude-opus-4-8
    - claude-opus-4-7
    - claude-opus-4-6
    - claude-sonnet-4-6
    - claude-opus-4-5-20251101
  supportedPlatforms:
    Claude API: stable
    Amazon Bedrock: stable
    Amazon Bedrock (bedrock-runtime): stable
    Claude Platform on AWS: stable
    Claude Models on Google Cloud (Anthropic managed): stable
    Claude Models on Google Cloud (Google managed): stable
    Microsoft Foundry: stable
---

Setting `strict: true` on a tool definition makes Claude’s tool inputs follow your JSON Schema. This page covers why strict mode matters for agents, how to enable it, and common use cases. For the supported JSON Schema subset, see [JSON Schema limitations](https://platform.claude.com/docs/en/build-with-claude/structured-outputs/schema-rules#json-schema-limitations). For non-strict schema guidance, see [Define tools](https://platform.claude.com/docs/en/agents-and-tools/tool-use/define-tools).

With strict tool use, your functions receive correctly typed arguments. Use it when you need to:

* Validate tool parameters
* Build agentic workflows
* Ensure type-safe function calls
* Handle complex tools with nested properties

## Why strict tool use matters for agents

Reliable agentic systems depend on tool inputs that conform to their schemas. Without strict mode, Claude might return incompatible types (`"2"` instead of `2`) or omit required fields, which can break your functions and cause runtime errors.

Strict tool use guarantees type-safe parameters when the stop reason is `tool_use`.

For example, suppose a booking system needs `passengers: int`. Without strict mode, Claude might provide `passengers: "two"` or `passengers: "2"`. With `strict: true`, the response contains `passengers: 2`.
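
The following minimal sketch shows why the type matters: a wrong type doesn’t always raise an error, so it can corrupt a result silently. The `book_flight` tool and the `seats_needed` function are hypothetical names for illustration, and the two inputs are hand-written stand-ins for what Claude might send.

```python
# Hypothetical tool definition; only the `passengers` field comes from the example.
book_flight_tool = {
    "name": "book_flight",
    "description": "Book seats on a round trip",
    "strict": True,
    "input_schema": {
        "type": "object",
        "properties": {"passengers": {"type": "integer"}},
        "required": ["passengers"],
        "additionalProperties": False,
    },
}


def seats_needed(passengers):
    """Hypothetical handler: one seat per passenger on each of two flight legs."""
    return passengers * 2


# Schema-conforming input: integer multiplication.
strict_result = seats_needed(**{"passengers": 2})  # 4

# Input that non-strict mode might produce: Python repeats the string instead.
loose_result = seats_needed(**{"passengers": "2"})  # "22"

print(strict_result, repr(loose_result))
```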

See also [When a call doesn’t match](https://platform.claude.com/docs/en/agents-and-tools/tool-use/strict-tool-use#when-a-call-does-not-match) and [Structured outputs considerations](https://platform.claude.com/docs/en/build-with-claude/structured-outputs#important-considerations). If you use Claude 5.5 or an earlier model, see [Structured outputs on Claude 5.5 and earlier](https://platform.claude.com/docs/en/build-with-claude/structured-outputs/earlier-models).

## Quick start

<CodeGroup>
  ```bash cURL
  curl https://api.anthropic.com/v1/messages \
    -H "content-type: application/json" \
    -H "x-api-key: $ANTHROPIC_API_KEY" \
    -H "anthropic-version: 2026-10-21" \
    -d '{
      "model": "claude-opus-5-6",
      "max_tokens": 1024,
      "messages": [
        {"role": "user", "content": "What is the weather in San Francisco?"}
      ],
      "tools": [{
        "name": "get_weather",
        "description": "Get the current weather in a given location",
        "strict": true,
        "input_schema": {
          "type": "object",
          "properties": {
            "location": {
              "type": "string",
              "description": "The city and state, e.g. San Francisco, CA"
            },
            "unit": {
              "type": "string",
              "enum": ["celsius", "fahrenheit"]
            }
          },
          "required": ["location"],
          "additionalProperties": false
        }
      }]
    }'
  ```

  ```bash CLI
  ant messages create <<'YAML'
  model: claude-opus-5-6
  max_tokens: 1024
  messages:
    - role: user
      content: What is the weather in San Francisco?
  tools:
    - name: get_weather
      description: Get the current weather in a given location
      strict: true
      input_schema:
        type: object
        properties:
          location:
            type: string
            description: The city and state, e.g. San Francisco, CA
          unit:
            type: string
            enum: [celsius, fahrenheit]
        required: [location]
        additionalProperties: false
  YAML
  ```

  ```python Python
  import anthropic

  # Reads the API key from the ANTHROPIC_API_KEY environment variable
  client = anthropic.Anthropic()

  response = client.messages.create(
      model="claude-opus-5-6",
      max_tokens=1024,
      messages=[{"role": "user", "content": "What's the weather like in San Francisco?"}],
      tools=[
          {
              "name": "get_weather",
              "description": "Get the current weather in a given location",
              "strict": True,  # Enable strict mode
              "input_schema": {
                  "type": "object",
                  "properties": {
                      "location": {
                          "type": "string",
                          "description": "The city and state, e.g. San Francisco, CA",
                      },
                      "unit": {
                          "type": "string",
                          "enum": ["celsius", "fahrenheit"],
                          "description": "The unit of temperature, either 'celsius' or 'fahrenheit'",
                      },
                  },
                  "required": ["location"],
                  "additionalProperties": False,
              },
          }
      ],
  )
  print(response.content)
  ```

  ```typescript TypeScript
  import Anthropic from "@anthropic-ai/sdk";

  const client = new Anthropic({
    apiKey: process.env.ANTHROPIC_API_KEY
  });

  const response = await client.messages.create({
    model: "claude-opus-5-6",
    max_tokens: 1024,
    messages: [
      {
        role: "user",
        content: "What's the weather like in San Francisco?"
      }
    ],
    tools: [
      {
        name: "get_weather",
        description: "Get the current weather in a given location",
        strict: true, // Enable strict mode
        input_schema: {
          type: "object",
          properties: {
            location: {
              type: "string",
              description: "The city and state, e.g. San Francisco, CA"
            },
            unit: {
              type: "string",
              enum: ["celsius", "fahrenheit"]
            }
          },
          required: ["location"],
          additionalProperties: false
        }
      }
    ]
  });
  console.log(response.content);
  ```

  ```csharp C#
  using System.Text.Json;
  using Anthropic;
  using Anthropic.Models.Messages;

  AnthropicClient client = new();

  var parameters = new MessageCreateParams
  {
      Model = Model.ClaudeOpus5_6,
      MaxTokens = 1024,
      Messages = [new UserMessageParam { Content = "What's the weather like in San Francisco?" }],
      Tools = [
          new ToolUnion(new Tool()
          {
              Name = "get_weather",
              Description = "Get the current weather in a given location",
              Strict = true,
              InputSchema = new InputSchema(new Dictionary<string, JsonElement>
              {
                  ["properties"] = JsonSerializer.SerializeToElement(new Dictionary<string, object>
                  {
                      ["location"] = new { type = "string", description = "The city and state, e.g. San Francisco, CA" },
                      ["unit"] = new { type = "string", @enum = new[] { "celsius", "fahrenheit" } },
                  }),
                  ["required"] = JsonSerializer.SerializeToElement(new[] { "location" }),
                  ["additionalProperties"] = JsonSerializer.SerializeToElement(false),
              }),
          }),
      ]
  };

  var message = await client.Messages.Create(parameters);
  Console.WriteLine(message);
  ```

  ```go Go
  package main

  import (
  	"context"
  	"fmt"
  	"log"

  	"github.com/anthropics/anthropic-sdk-go/v2"
  )

  func main() {
  	client := anthropic.NewClient()

  	response, err := client.Messages.New(context.TODO(), anthropic.MessageNewParams{
  		Model:     anthropic.ModelClaudeOpus5_6,
  		MaxTokens: 1024,
  		Messages: []anthropic.MessageParam{
  			anthropic.NewUserMessage(anthropic.NewTextBlock("What's the weather like in San Francisco?")),
  		},
  		Tools: []anthropic.ToolUnionParam{
  			{OfTool: &anthropic.ToolParam{
  				Name:        "get_weather",
  				Description: anthropic.String("Get the current weather in a given location"),
  				Strict:      anthropic.Bool(true), // Enable strict mode
  				InputSchema: anthropic.ToolInputSchemaParam{
  					Properties: map[string]any{
  						"location": map[string]any{
  							"type":        "string",
  							"description": "The city and state, e.g. San Francisco, CA",
  						},
  						"unit": map[string]any{
  							"type": "string",
  							"enum": []string{"celsius", "fahrenheit"},
  						},
  					},
  					Required: []string{"location"},
  					ExtraFields: map[string]any{
  						"additionalProperties": false,
  					},
  				}}},
  		},
  	})
  	if err != nil {
  		log.Fatal(err)
  	}
  	fmt.Println(response.Content)
  }
  ```

  ```java Java
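  import com.anthropic.client.AnthropicClient;
  import com.anthropic.client.okhttp.AnthropicOkHttpClient;
  import com.anthropic.core.JsonValue;
  import com.anthropic.models.messages.Message;
  import com.anthropic.models.messages.MessageCreateParams;
  import com.anthropic.models.messages.Model;
  import com.anthropic.models.messages.Tool;
  import com.anthropic.models.messages.Tool.InputSchema;
  import java.util.List;
  import java.util.Map;

  // Compact source file: a top-level main() and IO.println assume Java 25 or later
  void main() {
      AnthropicClient client = AnthropicOkHttpClient.fromEnv();

      InputSchema schema = InputSchema.builder()
          .properties(
              JsonValue.from(
                  Map.of(
                      "location", Map.of(
                          "type", "string",
                          "description", "The city and state, e.g. San Francisco, CA"
                      ),
                      "unit", Map.of(
                          "type", "string",
                          "enum", List.of("celsius", "fahrenheit")
                      )
                  )
              )
          )
          .putAdditionalProperty("required", JsonValue.from(List.of("location")))
          .putAdditionalProperty("additionalProperties", JsonValue.from(false))
          .build();

      MessageCreateParams params = MessageCreateParams.builder()
          .model(Model.CLAUDE_OPUS_5_6)
          .maxTokens(1024L)
          .addUserMessage("What's the weather like in San Francisco?")
          .addTool(
              Tool.builder()
                  .name("get_weather")
                  .description("Get the current weather in a given location")
                  .strict(true) // Enable strict mode
                  .inputSchema(schema)
                  .build()
          )
          .build();

      Message response = client.messages().create(params);
      IO.println(response.content());
  }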
  ```

  ```php PHP
  <?php

  require_once __DIR__ . '/vendor/autoload.php'; // Composer autoloader

  use Anthropic\Client;

  $client = new Client();

  $message = $client->messages->create(
      maxTokens: 1024,
      messages: [
          ['role' => 'user', 'content' => "What's the weather like in San Francisco?"]
      ],
      model: 'claude-opus-5-6',
      tools: [
          [
              'name' => 'get_weather',
              'description' => 'Get the current weather in a given location',
              'strict' => true,
              'input_schema' => [
                  'type' => 'object',
                  'properties' => [
                      'location' => [
                          'type' => 'string',
                          'description' => 'The city and state, e.g. San Francisco, CA'
                      ],
                      'unit' => [
                          'type' => 'string',
                          'enum' => ['celsius', 'fahrenheit']
                      ]
                  ],
                  'required' => ['location'],
                  'additionalProperties' => false
              ]
          ]
      ],
  );

  echo $message;
  ```

  ```ruby Ruby
  require "anthropic"

  client = Anthropic::Client.new

  message = client.messages.create(
    model: Anthropic::Model::CLAUDE_OPUS_5_6,
    max_tokens: 1024,
    messages: [
      { role: "user", content: "What's the weather like in San Francisco?" }
    ],
    tools: [
      {
        name: "get_weather",
        description: "Get the current weather in a given location",
        strict: true,
        input_schema: {
          type: "object",
          properties: {
            location: {
              type: "string",
              description: "The city and state, e.g. San Francisco, CA"
            },
            unit: {
              type: "string",
              enum: ["celsius", "fahrenheit"]
            }
          },
          required: ["location"],
          additionalProperties: false
        }
      }
    ]
  )
  puts message.content
  ```

  ```rust Rust
  // cargo add anthropic schemars --features anthropic/schemars
  // cargo add tokio --features macros,rt-multi-thread
  use anthropic::{
      Client,
      types::messages::{MessageCreateParams, MessageParam, Model, Tool},
  };
  use schemars::JsonSchema;

  #[derive(JsonSchema)]
  struct GetWeather {
      /// The city and state, e.g. San Francisco, CA
      location: String,
      /// The unit of temperature, either 'celsius' or 'fahrenheit'
      unit: Option<Unit>,
  }

  #[derive(JsonSchema)]
  #[serde(rename_all = "lowercase")]
  enum Unit {
      Celsius,
      Fahrenheit,
  }

  #[tokio::main]
  async fn main() -> anthropic::Result<()> {
      let client = Client::from_env()?;

      // strict_for_type() enables strict mode
      let get_weather = Tool::strict_for_type::<GetWeather>("get_weather")
          .description("Get the current weather in a given location");

      let question = MessageParam::user("What's the weather like in San Francisco?");
      let params = MessageCreateParams::builder()
          .model(Model::ClaudeOpus5_6)
          .max_tokens(1024)
          .messages([question])
          .add_tool(get_weather)
          .build();
      let response = client.messages().create(params).await?;
      println!("{:#?}", response.content);
      Ok(())
  }
  ```
</CodeGroup>

**Response format:** Tool use blocks with validated inputs in `response.content[x].input`

```json Output
{
  "type": "tool_use",
  "name": "get_weather",
  "input": {
    "location": "San Francisco, CA"
  }
}
```

**Guarantees when the stop reason is `tool_use`:**

* Tool `input` strictly follows the `input_schema`
* Tool `name` is always valid (from provided tools or server tools)
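
These two guarantees let a handler look up a function by `name` and unpack `input` without extra type checks. The following is a minimal sketch that assumes the response is a plain dictionary in the Messages API JSON shape. The `get_weather` stub, the `HANDLERS` table, the `run_tool_calls` helper, and the sample `id` are hypothetical.

```python
def get_weather(location, unit="celsius"):
    """Hypothetical stub; `unit` needs a default because the schema makes it optional."""
    return f"Weather for {location} in {unit}"


# Hypothetical dispatch table: one entry per client tool sent in the request.
HANDLERS = {"get_weather": get_weather}


def run_tool_calls(response):
    """Run client tool calls and return `tool_result` blocks for the next request."""
    # The guarantees apply only when the stop reason is `tool_use`.
    if response["stop_reason"] != "tool_use":
        return []

    results = []
    for block in response["content"]:
        if block["type"] != "tool_use":
            continue  # Skip text and other non-call blocks
        output = HANDLERS[block["name"]](**block["input"])
        results.append(
            {"type": "tool_result", "tool_use_id": block["id"], "content": output}
        )
    return results


# Hand-written sample response; the `id` value is a placeholder.
sample = {
    "stop_reason": "tool_use",
    "content": [
        {
            "type": "tool_use",
            "id": "toolu_example",
            "name": "get_weather",
            "input": {"location": "San Francisco, CA"},
        }
    ],
}
print(run_tool_calls(sample))
```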

## How it works

<Steps>
  <Step title="Define your tool schema">
    Create a JSON schema for your tool’s `input_schema`. The schema uses standard JSON Schema format with some limitations (see [JSON Schema limitations](https://platform.claude.com/docs/en/build-with-claude/structured-outputs/schema-rules#json-schema-limitations)).
  </Step>

  <Step title="Add strict: true">
    Set `"strict": true` as a top-level property in your tool definition, alongside `name`, `description`, and `input_schema`.
  </Step>

  <Step title="Handle tool calls">
    When the stop reason is `tool_use`, the `input` field in the `tool_use` block strictly follows your `input_schema`, and the `name` is always valid.
  </Step>
</Steps>

The [computer use](https://platform.claude.com/docs/en/agents-and-tools/tool-use/computer-use-tool) and [browser use](https://platform.claude.com/docs/en/agents-and-tools/tool-use/browser-use-tool) toolset entries (`computer_toolset_20260801` and `browser_toolset_20260801`) don’t accept `strict: true`; a request that sets it on either entry is rejected.
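
If you build the `tools` list in code, one way to avoid that rejection is to set the flag selectively. This sketch assumes that a toolset entry carries its identifier in a `type` field and that you only want strict mode on tools that define their own `input_schema`. The `enable_strict` helper is hypothetical.

```python
# Toolset entries that reject `strict: true`.
NO_STRICT_TYPES = {"computer_toolset_20260801", "browser_toolset_20260801"}


def enable_strict(tools):
    """Hypothetical helper: return a new list with `strict` set where appropriate."""
    result = []
    for tool in tools:
        # Assumption: toolset entries are identified by their `type` field.
        if "input_schema" in tool and tool.get("type") not in NO_STRICT_TYPES:
            # `strict` is a top-level key, not part of `input_schema`.
            result.append({**tool, "strict": True})
        else:
            result.append(tool)
    return result


tools = enable_strict(
    [
        {
            "name": "get_weather",
            "description": "Get the current weather in a given location",
            "input_schema": {
                "type": "object",
                "properties": {"location": {"type": "string"}},
                "required": ["location"],
                "additionalProperties": False,
            },
        },
        {"type": "computer_toolset_20260801"},  # Other fields omitted
    ]
)
print(["strict" in tool for tool in tools])  # [True, False]
```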

### When a call doesn’t match

A strict tool call might not match its schema or might name a client tool that isn’t in the request. On models later than Claude 5.5, the response can then hold fewer tool calls than you expect, with no error. In rare cases, it stops with `schema_enforcement_failed`. Discard such a response, and don’t run its calls. To learn more, see [Troubleshooting structured outputs](https://platform.claude.com/docs/en/build-with-claude/structured-outputs/troubleshooting#schema-enforcement-failed).

A call that doesn’t match can also affect the rest of the request:

* Thinking that the response doesn’t return can count toward your output token limit, and the response might include no more thinking blocks.
* [Compaction at a token threshold](https://platform.claude.com/docs/en/build-with-claude/compaction-threshold) and [tool result clearing](https://platform.claude.com/docs/en/build-with-claude/context-editing) might not run again until your next request.
* In requests that [Inference hooks](https://platform.claude.com/docs/en/manage-claude/inference-hooks) govern, the response can stop with `schema_enforcement_failed` instead of running server tools or MCP tools.

A strict server tool runs only on a call that matches its schema. Code execution is the exception.
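
The following sketch shows one way to handle both outcomes: it discards a `schema_enforcement_failed` response, and it reports expected calls that are missing from a successful one. Retrying is an assumption about what suits your application, not a documented requirement. `send` stands in for your API call, and `request_tool_calls`, `expected`, and `max_attempts` are hypothetical names.

```python
def request_tool_calls(send, expected, max_attempts=2):
    """Hypothetical helper: return (calls, names of expected calls that are missing)."""
    for _ in range(max_attempts):
        response = send()
        if response["stop_reason"] == "schema_enforcement_failed":
            continue  # Discard the response without running its calls; retry is an assumption

        calls = []
        if response["stop_reason"] == "tool_use":
            calls = [b for b in response["content"] if b["type"] == "tool_use"]

        # A mismatched call can be dropped with no error, so compare against expectations.
        missing = set(expected) - {call["name"] for call in calls}
        return calls, missing

    raise RuntimeError("schema enforcement failed on every attempt")


# Hand-written responses: the first fails, the second holds only one of two calls.
responses = iter(
    [
        {"stop_reason": "schema_enforcement_failed", "content": []},
        {
            "stop_reason": "tool_use",
            "content": [{"type": "tool_use", "name": "search_flights", "input": {}}],
        },
    ]
)
calls, missing = request_tool_calls(
    lambda: next(responses), expected=["search_flights", "search_hotels"]
)
print(missing)  # {'search_hotels'}
```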

### Streaming strict tool calls

A strict tool’s input can arrive one parameter at a time, or all at once when the call ends. Plan for both. For example, the whole call arrives at the end in requests with a [JSON output format](https://platform.claude.com/docs/en/build-with-claude/structured-outputs) and in requests that Inference hooks govern. The `tool_use` block starts when its first input is ready.
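
One approach that covers both patterns is to buffer the input fragments for each block and parse them only when the block closes. This minimal sketch assumes decoded stream events as dictionaries, with tool input delivered in `input_json_delta` deltas through a `partial_json` field. The `collect_inputs` and `make_stream` helpers are hypothetical.

```python
import json


def collect_inputs(events):
    """Hypothetical helper: map each closed `tool_use` block index to its parsed input."""
    fragments, inputs = {}, {}
    for event in events:
        kind, index = event["type"], event.get("index")
        if kind == "content_block_start":
            if event["content_block"]["type"] == "tool_use":
                fragments[index] = []
        elif kind == "content_block_delta" and index in fragments:
            # Assumption: tool input arrives as `input_json_delta` fragments.
            if event["delta"]["type"] == "input_json_delta":
                fragments[index].append(event["delta"]["partial_json"])
        elif kind == "content_block_stop" and index in fragments:
            # Fragments are valid JSON only once joined; no fragments means empty input.
            inputs[index] = json.loads("".join(fragments[index]) or "{}")
    return inputs


def make_stream(chunks):
    """Hypothetical test helper: wrap JSON chunks in events for one tool block."""
    yield {"type": "content_block_start", "index": 0, "content_block": {"type": "tool_use"}}
    for chunk in chunks:
        delta = {"type": "input_json_delta", "partial_json": chunk}
        yield {"type": "content_block_delta", "index": 0, "delta": delta}
    yield {"type": "content_block_stop", "index": 0}


all_at_once = collect_inputs(make_stream(['{"location": "Paris", "unit": "celsius"}']))
per_parameter = collect_inputs(make_stream(['{"location": "Paris"', ', "unit": "celsius"}']))
print(all_at_once == per_parameter)  # True
```

A parsed input isn’t a signal to run the call. That decision depends on how the stream ends.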

A call can end unfinished after you’ve received part of it. In that case, the block stays open: it gets no `content_block_stop` event, its input is cut short, and no block follows it. The stream ends with `stop_reason: "schema_enforcement_failed"`, an early stop such as `max_tokens`, or an `error` event. Don’t send the open block back in your next request.

<Warning>
  Run the tool calls in a response only if the stream ends with `message_stop` and the stop reason is `tool_use`. After any other stop or an `error` event, the last call might be incomplete, and even a closed block isn’t safe to run.
</Warning>
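
These rules can be sketched as a single pass over the stream that decides whether the calls are safe to run and lists the open blocks to leave out of your next request. It assumes decoded events as dictionaries, with the stop reason delivered in a `message_delta` event. The `summarize_stream` helper and the sample events are hypothetical.

```python
def summarize_stream(events):
    """Hypothetical helper: report whether calls can run and which blocks stayed open."""
    started, closed = set(), set()
    stop_reason = last_type = None
    for event in events:
        last_type = event["type"]
        if last_type == "content_block_start":
            started.add(event["index"])
        elif last_type == "content_block_stop":
            closed.add(event["index"])
        elif last_type == "message_delta":
            # Assumption: the stop reason arrives in `message_delta`.
            stop_reason = event["delta"].get("stop_reason") or stop_reason

    return {
        # Both conditions are required; a closed block alone is not enough.
        "safe_to_run": last_type == "message_stop" and stop_reason == "tool_use",
        # Blocks with no `content_block_stop`; don't send these back.
        "open_blocks": sorted(started - closed),
    }


# Hand-written stream: block 0 closes, block 1 is cut off by `max_tokens`.
truncated = [
    {"type": "content_block_start", "index": 0},
    {"type": "content_block_stop", "index": 0},
    {"type": "content_block_start", "index": 1},
    {"type": "message_delta", "delta": {"stop_reason": "max_tokens"}},
    {"type": "message_stop"},
]
print(summarize_stream(truncated))  # {'safe_to_run': False, 'open_blocks': [1]}
```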

## Common use cases

<AccordionGroup>
  <Accordion title="Validated tool inputs">
    Ensure tool parameters exactly match your schema:

    <CodeGroup>
      ```bash cURL
      curl https://api.anthropic.com/v1/messages \
        -H "content-type: application/json" \
        -H "x-api-key: $ANTHROPIC_API_KEY" \
        -H "anthropic-version: 2026-10-21" \
        -d '{
          "model": "claude-opus-5-6",
          "max_tokens": 1024,
          "messages": [
            {"role": "user", "content": "Search for flights to Tokyo departing June 1, 2026"}
          ],
          "tools": [{
            "name": "search_flights",
            "strict": true,
            "input_schema": {
              "type": "object",
              "properties": {
                "destination": {"type": "string"},
                "departure_date": {"type": "string", "format": "date"},
                "passengers": {"type": "integer", "enum": [1, 2, 3, 4, 5, 6, 7, 8, 9, 10]}
              },
              "required": ["destination", "departure_date"],
              "additionalProperties": false
            }
          }]
        }'
      ```

      ```bash CLI
      ant messages create <<'YAML'
      model: claude-opus-5-6
      max_tokens: 1024
      messages:
        - role: user
          content: Search for flights to Tokyo departing June 1, 2026
      tools:
        - name: search_flights
          strict: true
          input_schema:
            type: object
            properties:
              destination:
                type: string
              departure_date:
                type: string
                format: date
              passengers:
                type: integer
                enum: [1, 2, 3, 4, 5, 6, 7, 8, 9, 10]
            required: [destination, departure_date]
            additionalProperties: false
      YAML
      ```

      ```python Python
      from anthropic import Anthropic

      client = Anthropic()
      response = client.messages.create(
          model="claude-opus-5-6",
          max_tokens=1024,
          messages=[
              {
                  "role": "user",
                  "content": "Search for flights to Tokyo departing June 1, 2026",
              }
          ],
          tools=[
              {
                  "name": "search_flights",
                  "strict": True,
                  "input_schema": {
                      "type": "object",
                      "properties": {
                          "destination": {"type": "string"},
                          "departure_date": {"type": "string", "format": "date"},
                          "passengers": {
                              "type": "integer",
                              "enum": [1, 2, 3, 4, 5, 6, 7, 8, 9, 10],
                          },
                      },
                      "required": ["destination", "departure_date"],
                      "additionalProperties": False,
                  },
              }
          ],
      )

      print(response)
      ```

      ```typescript TypeScript
      import Anthropic from "@anthropic-ai/sdk";

      const client = new Anthropic();

      const searchFlightsTool: Anthropic.Tool = {
        name: "search_flights",
        strict: true,
        input_schema: {
          type: "object",
          properties: {
            destination: { type: "string" },
            departure_date: { type: "string", format: "date" },
            passengers: { type: "integer", enum: [1, 2, 3, 4, 5, 6, 7, 8, 9, 10] }
          },
          required: ["destination", "departure_date"],
          additionalProperties: false
        }
      };

      const response = await client.messages.create({
        model: "claude-opus-5-6",
        max_tokens: 1024,
        messages: [{ role: "user", content: "Search for flights to Tokyo departing June 1, 2026" }],
        tools: [searchFlightsTool]
      });

      console.log(response);
      ```

      ```csharp C#
      using System.Text.Json;
      using Anthropic;
      using Anthropic.Models.Messages;

      AnthropicClient client = new();

      var parameters = new MessageCreateParams
      {
          Model = Model.ClaudeOpus5_6,
          MaxTokens = 1024,
          Messages = [new UserMessageParam { Content = "Search for flights to Tokyo departing June 1, 2026" }],
          Tools = [
              new ToolUnion(new Tool()
              {
                  Name = "search_flights",
                  Strict = true,
                  InputSchema = new InputSchema(new Dictionary<string, JsonElement>
                  {
                      ["properties"] = JsonSerializer.SerializeToElement(new Dictionary<string, object>
                      {
                          ["destination"] = new { type = "string" },
                          ["departure_date"] = new { type = "string", format = "date" },
                          ["passengers"] = new { type = "integer", @enum = new[] { 1, 2, 3, 4, 5, 6, 7, 8, 9, 10 } },
                      }),
                      ["required"] = JsonSerializer.SerializeToElement(new[] { "destination", "departure_date" }),
                      ["additionalProperties"] = JsonSerializer.SerializeToElement(false),
                  }),
              }),
          ]
      };

      var message = await client.Messages.Create(parameters);
      Console.WriteLine(message);
      ```

      ```go Go
      package main

      import (
      	"context"
      	"fmt"
      	"log"

      	"github.com/anthropics/anthropic-sdk-go/v2"
      )

      func main() {
      	client := anthropic.NewClient()

      	response, err := client.Messages.New(context.TODO(), anthropic.MessageNewParams{
      		Model:     anthropic.ModelClaudeOpus5_6,
      		MaxTokens: 1024,
      		Messages: []anthropic.MessageParam{
      			anthropic.NewUserMessage(anthropic.NewTextBlock("Search for flights to Tokyo departing June 1, 2026")),
      		},
      		Tools: []anthropic.ToolUnionParam{
      			{OfTool: &anthropic.ToolParam{
      				Name:   "search_flights",
      				Strict: anthropic.Bool(true), // Enable strict mode
      				InputSchema: anthropic.ToolInputSchemaParam{
      					Properties: map[string]any{
      						"destination": map[string]any{
      							"type": "string",
      						},
      						"departure_date": map[string]any{
      							"type":   "string",
      							"format": "date",
      						},
      						"passengers": map[string]any{
      							"type": "integer",
      							"enum": []int{1, 2, 3, 4, 5, 6, 7, 8, 9, 10},
      						},
      					},
      					Required: []string{"destination", "departure_date"},
      					ExtraFields: map[string]any{
      						"additionalProperties": false,
      					},
      				}}},
      		},
      	})
      	if err != nil {
      		log.Fatal(err)
      	}
      	fmt.Println(response.RawJSON())
      }
      ```

      ```java Java
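      import com.anthropic.client.AnthropicClient;
      import com.anthropic.client.okhttp.AnthropicOkHttpClient;
      import com.anthropic.core.JsonValue;
      import com.anthropic.models.messages.Message;
      import com.anthropic.models.messages.MessageCreateParams;
      import com.anthropic.models.messages.Model;
      import com.anthropic.models.messages.Tool;
      import com.anthropic.models.messages.Tool.InputSchema;
      import java.util.List;
      import java.util.Map;

      // Compact source file: a top-level main() and IO.println assume Java 25 or later
      void main() {
          AnthropicClient client = AnthropicOkHttpClient.fromEnv();

          InputSchema schema = InputSchema.builder()
              .properties(
                  JsonValue.from(
                      Map.of(
                          "destination", Map.of("type", "string"),
                          "departure_date", Map.of("type", "string", "format", "date"),
                          "passengers", Map.of(
                              "type", "integer",
                              "enum", List.of(1, 2, 3, 4, 5, 6, 7, 8, 9, 10)
                          )
                      )
                  )
              )
              .putAdditionalProperty("required", JsonValue.from(List.of("destination", "departure_date")))
              .putAdditionalProperty("additionalProperties", JsonValue.from(false))
              .build();

          MessageCreateParams params = MessageCreateParams.builder()
              .model(Model.CLAUDE_OPUS_5_6)
              .maxTokens(1024L)
              .addUserMessage("Search for flights to Tokyo departing June 1, 2026")
              .addTool(
                  Tool.builder()
                      .name("search_flights")
                      .strict(true) // Enable strict mode
                      .inputSchema(schema)
                      .build()
              )
              .build();

          Message response = client.messages().create(params);
          IO.println(response);
      }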
      ```

      ```php PHP
      <?php

      require_once __DIR__ . '/vendor/autoload.php'; // Composer autoloader

      use Anthropic\Client;

      $client = new Client();

      $message = $client->messages->create(
          maxTokens: 1024,
          messages: [
              ['role' => 'user', 'content' => 'Search for flights to Tokyo departing June 1, 2026']
          ],
          model: 'claude-opus-5-6',
          tools: [
              [
                  'name' => 'search_flights',
                  'strict' => true,
                  'input_schema' => [
                      'type' => 'object',
                      'properties' => [
                          'destination' => ['type' => 'string'],
                          'departure_date' => ['type' => 'string', 'format' => 'date'],
                          'passengers' => [
                              'type' => 'integer',
                              'enum' => [1, 2, 3, 4, 5, 6, 7, 8, 9, 10]
                          ]
                      ],
                      'required' => ['destination', 'departure_date'],
                      'additionalProperties' => false
                  ]
              ]
          ],
      );

      echo $message;
      ```

      ```ruby Ruby
      require "anthropic"

      client = Anthropic::Client.new

      message = client.messages.create(
        model: Anthropic::Model::CLAUDE_OPUS_5_6,
        max_tokens: 1024,
        messages: [
          { role: "user", content: "Search for flights to Tokyo departing June 1, 2026" }
        ],
        tools: [
          {
            name: "search_flights",
            strict: true,
            input_schema: {
              type: "object",
              properties: {
                destination: { type: "string" },
                departure_date: { type: "string", format: "date" },
                passengers: {
                  type: "integer",
                  enum: [1, 2, 3, 4, 5, 6, 7, 8, 9, 10]
                }
              },
              required: ["destination", "departure_date"],
              additionalProperties: false
            }
          }
        ]
      )
      puts message
      ```

      ```rust Rust
      // cargo add anthropic schemars --features anthropic/schemars
      // cargo add tokio --features macros,rt-multi-thread
      use anthropic::{
          Client,
          types::messages::{MessageCreateParams, MessageParam, Model, Tool},
      };
      use schemars::JsonSchema;

      #[derive(JsonSchema)]
      struct SearchFlights {
          destination: String,
          #[schemars(extend("format" = "date"))]
          departure_date: String,
          #[schemars(extend("type" = "integer", "enum" = [1, 2, 3, 4, 5, 6, 7, 8, 9, 10]))]
          passengers: Option<i32>,
      }

      #[tokio::main]
      async fn main() -> anthropic::Result<()> {
          let client = Client::from_env()?;

          let search_flights = Tool::strict_for_type::<SearchFlights>("search_flights");

          let question = MessageParam::user("Search for flights to Tokyo departing June 1, 2026");
          let params = MessageCreateParams::builder()
              .model(Model::ClaudeOpus5_6)
              .max_tokens(1024)
              .messages([question])
              .add_tool(search_flights)
              .build();
          let response = client.messages().create(params).await?;
          println!("{response:#?}");
          Ok(())
      }
      ```
    </CodeGroup>
  </Accordion>

  <Accordion title="Agentic workflow with multiple validated tools">
    Build reliable multistep agents whose tool parameters match each tool’s schema:

    <CodeGroup>
      ```bash cURL
      curl https://api.anthropic.com/v1/messages \
        -H "content-type: application/json" \
        -H "x-api-key: $ANTHROPIC_API_KEY" \
        -H "anthropic-version: 2026-10-21" \
        -d '{
          "model": "claude-opus-5-6",
          "max_tokens": 1024,
          "messages": [
            {"role": "user", "content": "Help me plan a trip from New York to Paris for 2 people, departing June 1, 2026"}
          ],
          "tools": [
            {
              "name": "search_flights",
              "strict": true,
              "input_schema": {
                "type": "object",
                "properties": {
                  "origin": {"type": "string"},
                  "destination": {"type": "string"},
                  "departure_date": {"type": "string", "format": "date"},
                  "travelers": {"type": "integer", "enum": [1, 2, 3, 4, 5, 6]}
                },
                "required": ["origin", "destination", "departure_date"],
                "additionalProperties": false
              }
            },
            {
              "name": "search_hotels",
              "strict": true,
              "input_schema": {
                "type": "object",
                "properties": {
                  "city": {"type": "string"},
                  "check_in": {"type": "string", "format": "date"},
                  "guests": {"type": "integer", "enum": [1, 2, 3, 4]}
                },
                "required": ["city", "check_in"],
                "additionalProperties": false
              }
            }
          ]
        }'
      ```

      ```bash CLI
      ant messages create <<'YAML'
      model: claude-opus-5-6
      max_tokens: 1024
      messages:
        - role: user
          content: >-
            Help me plan a trip from New York to Paris for 2 people,
            departing June 1, 2026
      tools:
        - name: search_flights
          strict: true
          input_schema:
            type: object
            properties:
              origin: {type: string}
              destination: {type: string}
              departure_date: {type: string, format: date}
              travelers: {type: integer, enum: [1, 2, 3, 4, 5, 6]}
            required: [origin, destination, departure_date]
            additionalProperties: false
        - name: search_hotels
          strict: true
          input_schema:
            type: object
            properties:
              city: {type: string}
              check_in: {type: string, format: date}
              guests: {type: integer, enum: [1, 2, 3, 4]}
            required: [city, check_in]
            additionalProperties: false
      YAML
      ```

      ```python Python
      from anthropic import Anthropic

      client = Anthropic()
      response = client.messages.create(
          model="claude-opus-5-6",
          max_tokens=1024,
          messages=[
              {
                  "role": "user",
                  "content": "Help me plan a trip from New York to Paris for 2 people, departing June 1, 2026",
              }
          ],
          tools=[
              {
                  "name": "search_flights",
                  "strict": True,
                  "input_schema": {
                      "type": "object",
                      "properties": {
                          "origin": {"type": "string"},
                          "destination": {"type": "string"},
                          "departure_date": {"type": "string", "format": "date"},
                          "travelers": {"type": "integer", "enum": [1, 2, 3, 4, 5, 6]},
                      },
                      "required": ["origin", "destination", "departure_date"],
                      "additionalProperties": False,
                  },
              },
              {
                  "name": "search_hotels",
                  "strict": True,
                  "input_schema": {
                      "type": "object",
                      "properties": {
                          "city": {"type": "string"},
                          "check_in": {"type": "string", "format": "date"},
                          "guests": {"type": "integer", "enum": [1, 2, 3, 4]},
                      },
                      "required": ["city", "check_in"],
                      "additionalProperties": False,
                  },
              },
          ],
      )

      print(response)
      ```

      ```typescript TypeScript
      import Anthropic from "@anthropic-ai/sdk";

      const client = new Anthropic();

      const tools: Anthropic.Tool[] = [
        {
          name: "search_flights",
          strict: true,
          input_schema: {
            type: "object",
            properties: {
              origin: { type: "string" },
              destination: { type: "string" },
              departure_date: { type: "string", format: "date" },
              travelers: { type: "integer", enum: [1, 2, 3, 4, 5, 6] }
            },
            required: ["origin", "destination", "departure_date"],
            additionalProperties: false
          }
        },
        {
          name: "search_hotels",
          strict: true,
          input_schema: {
            type: "object",
            properties: {
              city: { type: "string" },
              check_in: { type: "string", format: "date" },
              guests: { type: "integer", enum: [1, 2, 3, 4] }
            },
            required: ["city", "check_in"],
            additionalProperties: false
          }
        }
      ];

      const response = await client.messages.create({
        model: "claude-opus-5-6",
        max_tokens: 1024,
        messages: [
          {
            role: "user",
            content:
              "Help me plan a trip from New York to Paris for 2 people, departing June 1, 2026"
          }
        ],
        tools: tools
      });

      console.log(response);
      ```

      ```csharp C#
      using System.Text.Json;
      using Anthropic;
      using Anthropic.Models.Messages;

      AnthropicClient client = new();

      var parameters = new MessageCreateParams
      {
          Model = Model.ClaudeOpus5_6,
          MaxTokens = 1024,
          Messages = [new UserMessageParam { Content = "Help me plan a trip from New York to Paris for 2 people, departing June 1, 2026" }],
          Tools = [
              new ToolUnion(new Tool()
              {
                  Name = "search_flights",
                  Strict = true,
                  InputSchema = new InputSchema(new Dictionary<string, JsonElement>
                  {
                      ["properties"] = JsonSerializer.SerializeToElement(new Dictionary<string, object>
                      {
                          ["origin"] = new { type = "string" },
                          ["destination"] = new { type = "string" },
                          ["departure_date"] = new { type = "string", format = "date" },
                          ["travelers"] = new { type = "integer", @enum = new[] { 1, 2, 3, 4, 5, 6 } },
                      }),
                      ["required"] = JsonSerializer.SerializeToElement(new[] { "origin", "destination", "departure_date" }),
                      ["additionalProperties"] = JsonSerializer.SerializeToElement(false),
                  }),
              }),
              new ToolUnion(new Tool()
              {
                  Name = "search_hotels",
                  Strict = true,
                  InputSchema = new InputSchema(new Dictionary<string, JsonElement>
                  {
                      ["properties"] = JsonSerializer.SerializeToElement(new Dictionary<string, object>
                      {
                          ["city"] = new { type = "string" },
                          ["check_in"] = new { type = "string", format = "date" },
                          ["guests"] = new { type = "integer", @enum = new[] { 1, 2, 3, 4 } },
                      }),
                      ["required"] = JsonSerializer.SerializeToElement(new[] { "city", "check_in" }),
                      ["additionalProperties"] = JsonSerializer.SerializeToElement(false),
                  }),
              }),
          ]
      };

      var message = await client.Messages.Create(parameters);
      Console.WriteLine(message);
      ```

      ```go Go
      package main

      import (
      	"context"
      	"fmt"
      	"log"

      	"github.com/anthropics/anthropic-sdk-go/v2"
      )

      func main() {
      	client := anthropic.NewClient()

      	response, err := client.Messages.New(context.TODO(), anthropic.MessageNewParams{
      		Model:     anthropic.ModelClaudeOpus5_6,
      		MaxTokens: 1024,
      		Messages: []anthropic.MessageParam{
      			anthropic.NewUserMessage(anthropic.NewTextBlock("Help me plan a trip from New York to Paris for 2 people, departing June 1, 2026")),
      		},
      		Tools: []anthropic.ToolUnionParam{
      			{OfTool: &anthropic.ToolParam{
      				Name:   "search_flights",
      				Strict: anthropic.Bool(true),
      				InputSchema: anthropic.ToolInputSchemaParam{
      					Properties: map[string]any{
      						"origin":         map[string]any{"type": "string"},
      						"destination":    map[string]any{"type": "string"},
      						"departure_date": map[string]any{"type": "string", "format": "date"},
      						"travelers":      map[string]any{"type": "integer", "enum": []int{1, 2, 3, 4, 5, 6}},
      					},
      					Required: []string{"origin", "destination", "departure_date"},
      					// additionalProperties is passed through ExtraFields.
      					ExtraFields: map[string]any{
      						"additionalProperties": false,
      					},
      				}}},
      			{OfTool: &anthropic.ToolParam{
      				Name:   "search_hotels",
      				Strict: anthropic.Bool(true),
      				InputSchema: anthropic.ToolInputSchemaParam{
      					Properties: map[string]any{
      						"city":     map[string]any{"type": "string"},
      						"check_in": map[string]any{"type": "string", "format": "date"},
      						"guests":   map[string]any{"type": "integer", "enum": []int{1, 2, 3, 4}},
      					},
      					Required: []string{"city", "check_in"},
      					ExtraFields: map[string]any{
      						"additionalProperties": false,
      					},
      				}}},
      		},
      	})
      	if err != nil {
      		log.Fatal(err)
      	}
      	fmt.Println(response.RawJSON())
      }
      ```

      ```java Java
      import com.anthropic.client.AnthropicClient;
      import com.anthropic.client.okhttp.AnthropicOkHttpClient;
      import com.anthropic.core.JsonValue;
      import com.anthropic.models.messages.Message;
      import com.anthropic.models.messages.MessageCreateParams;
      import com.anthropic.models.messages.Model;
      import com.anthropic.models.messages.Tool;
      import com.anthropic.models.messages.Tool.InputSchema;
      import java.util.List;
      import java.util.Map;

      // Compact source file with an instance main method and IO.println (Java 25 or later).
      void main() {
          AnthropicClient client = AnthropicOkHttpClient.fromEnv();

          InputSchema flightsSchema = InputSchema.builder()
              .properties(
                  JsonValue.from(
                      Map.of(
                          "origin", Map.of("type", "string"),
                          "destination", Map.of("type", "string"),
                          "departure_date", Map.of("type", "string", "format", "date"),
                          "travelers", Map.of("type", "integer", "enum", List.of(1, 2, 3, 4, 5, 6))
                      )
                  )
              )
              .putAdditionalProperty("required", JsonValue.from(List.of("origin", "destination", "departure_date")))
              .putAdditionalProperty("additionalProperties", JsonValue.from(false))
              .build();

          InputSchema hotelsSchema = InputSchema.builder()
              .properties(
                  JsonValue.from(
                      Map.of(
                          "city", Map.of("type", "string"),
                          "check_in", Map.of("type", "string", "format", "date"),
                          "guests", Map.of("type", "integer", "enum", List.of(1, 2, 3, 4))
                      )
                  )
              )
              .putAdditionalProperty("required", JsonValue.from(List.of("city", "check_in")))
              .putAdditionalProperty("additionalProperties", JsonValue.from(false))
              .build();

          MessageCreateParams params = MessageCreateParams.builder()
              .model(Model.CLAUDE_OPUS_5_6)
              .maxTokens(1024L)
              .addUserMessage("Help me plan a trip from New York to Paris for 2 people, departing June 1, 2026")
              .addTool(
                  Tool.builder()
                      .name("search_flights")
                      .strict(true)
                      .inputSchema(flightsSchema)
                      .build()
              )
              .addTool(
                  Tool.builder()
                      .name("search_hotels")
                      .strict(true)
                      .inputSchema(hotelsSchema)
                      .build()
              )
              .build();

          Message response = client.messages().create(params);
          IO.println(response);
      }
      ```

      ```php PHP
      <?php

      require 'vendor/autoload.php';

      use Anthropic\Client;

      $client = new Client();

      $message = $client->messages->create(
          maxTokens: 1024,
          messages: [
              ['role' => 'user', 'content' => 'Help me plan a trip from New York to Paris for 2 people, departing June 1, 2026']
          ],
          model: 'claude-opus-5-6',
          tools: [
              [
                  'name' => 'search_flights',
                  'strict' => true,
                  'input_schema' => [
                      'type' => 'object',
                      'properties' => [
                          'origin' => ['type' => 'string'],
                          'destination' => ['type' => 'string'],
                          'departure_date' => ['type' => 'string', 'format' => 'date'],
                          'travelers' => ['type' => 'integer', 'enum' => [1, 2, 3, 4, 5, 6]]
                      ],
                      'required' => ['origin', 'destination', 'departure_date'],
                      'additionalProperties' => false
                  ]
              ],
              [
                  'name' => 'search_hotels',
                  'strict' => true,
                  'input_schema' => [
                      'type' => 'object',
                      'properties' => [
                          'city' => ['type' => 'string'],
                          'check_in' => ['type' => 'string', 'format' => 'date'],
                          'guests' => ['type' => 'integer', 'enum' => [1, 2, 3, 4]]
                      ],
                      'required' => ['city', 'check_in'],
                      'additionalProperties' => false
                  ]
              ]
          ],
      );

      echo $message;
      ```

      ```ruby Ruby
      require "anthropic"

      client = Anthropic::Client.new

      message = client.messages.create(
        model: Anthropic::Model::CLAUDE_OPUS_5_6,
        max_tokens: 1024,
        messages: [
          { role: "user", content: "Help me plan a trip from New York to Paris for 2 people, departing June 1, 2026" }
        ],
        tools: [
          {
            name: "search_flights",
            strict: true,
            input_schema: {
              type: "object",
              properties: {
                origin: { type: "string" },
                destination: { type: "string" },
                departure_date: { type: "string", format: "date" },
                travelers: { type: "integer", enum: [1, 2, 3, 4, 5, 6] }
              },
              required: ["origin", "destination", "departure_date"],
              additionalProperties: false
            }
          },
          {
            name: "search_hotels",
            strict: true,
            input_schema: {
              type: "object",
              properties: {
                city: { type: "string" },
                check_in: { type: "string", format: "date" },
                guests: { type: "integer", enum: [1, 2, 3, 4] }
              },
              required: ["city", "check_in"],
              additionalProperties: false
            }
          }
        ]
      )
      puts message
      ```

      ```rust Rust
      // cargo add anthropic schemars --features anthropic/schemars
      // cargo add tokio --features macros,rt-multi-thread
      use anthropic::{
          Client,
          types::messages::{MessageCreateParams, MessageParam, Model, Tool},
      };
      use schemars::JsonSchema;

      #[derive(JsonSchema)]
      struct SearchFlights {
          origin: String,
          destination: String,
          #[schemars(extend("format" = "date"))]
          departure_date: String,
          #[schemars(extend("type" = "integer", "enum" = [1, 2, 3, 4, 5, 6]))]
          travelers: Option<i32>,
      }

      #[derive(JsonSchema)]
      struct SearchHotels {
          city: String,
          #[schemars(extend("format" = "date"))]
          check_in: String,
          #[schemars(extend("type" = "integer", "enum" = [1, 2, 3, 4]))]
          guests: Option<i32>,
      }

      #[tokio::main]
      async fn main() -> anthropic::Result<()> {
          let client = Client::from_env()?;

          let search_flights = Tool::strict_for_type::<SearchFlights>("search_flights");

          let search_hotels = Tool::strict_for_type::<SearchHotels>("search_hotels");

          let question = MessageParam::user(
              "Help me plan a trip from New York to Paris for 2 people, departing June 1, 2026",
          );
          let params = MessageCreateParams::builder()
              .model(Model::ClaudeOpus5_6)
              .max_tokens(1024)
              .messages([question])
              .tools([search_flights, search_hotels])
              .build();
          let response = client.messages().create(params).await?;
          println!("{response:#?}");
          Ok(())
      }
      ```
    </CodeGroup>
  </Accordion>
</AccordionGroup>
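
In the trip-planning schemas, `travelers` and `guests` are not listed in `required`, so a schema-compliant call can still omit them. The following is a minimal sketch of dispatching those calls, assuming the response is available as a plain dictionary in the raw JSON shape. The handler bodies, the default of 1, the `run_tool_calls` helper, and the sample message are hypothetical.

```python
# Hypothetical handlers: replace the bodies with real search logic.
# The default of 1 is an assumption for the optional fields.
def search_flights(origin, destination, departure_date, travelers=1):
    return f"{origin} to {destination} on {departure_date}, travelers: {travelers}"


def search_hotels(city, check_in, guests=1):
    return f"{city} from {check_in}, guests: {guests}"


HANDLERS = {"search_flights": search_flights, "search_hotels": search_hotels}


def run_tool_calls(message):
    """Hypothetical helper: return one tool_result block per tool_use block."""
    # Run tools only when Claude stopped in order to call them.
    if message["stop_reason"] != "tool_use":
        return []

    results = []
    for block in message["content"]:
        if block["type"] != "tool_use":
            continue
        # additionalProperties: false rules out unexpected keyword arguments.
        output = HANDLERS[block["name"]](**block["input"])
        results.append(
            {"type": "tool_result", "tool_use_id": block["id"], "content": output}
        )
    return results


# Hand-written sample message, not real API output. It omits "guests".
sample = {
    "stop_reason": "tool_use",
    "content": [
        {"type": "text", "text": "Searching for hotels."},
        {
            "type": "tool_use",
            "id": "toolu_example",
            "name": "search_hotels",
            "input": {"city": "Paris", "check_in": "2026-06-02"},
        },
    ],
}

print(run_tool_calls(sample)[0]["content"])  # Paris from 2026-06-02, guests: 1
```

If a handler has no sensible default for a field, add that field to `required` instead.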

## Data retention

Strict tool use compiles each tool's `input_schema` into a grammar using the same pipeline as [structured outputs](https://platform.claude.com/docs/en/build-with-claude/structured-outputs). Tool schemas are cached for up to 24 hours after their last use. Prompts and responses are not retained beyond the API response unless a model’s own [data retention requirements](https://platform.claude.com/docs/en/manage-claude/api-and-data-retention#model-specific-data-retention-requirements) apply or retention is needed to comply with the law or combat misuse.
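
Because the window is measured from the last use, the upper bound moves forward each time a request uses the schema. The following sketch shows only that arithmetic. The `latest_expiry` helper and the timestamps are hypothetical and do not model the cache itself.

```python
from datetime import datetime, timedelta

# Upper bound from this page; a schema may leave the cache earlier.
MAX_RETENTION = timedelta(hours=24)


def latest_expiry(request_times):
    """Hypothetical helper: latest time a schema could remain cached."""
    return max(request_times) + MAX_RETENTION


# Hypothetical times of two requests that use the same schema.
uses = [datetime(2026, 6, 1, 9, 0), datetime(2026, 6, 1, 20, 0)]

print(latest_expiry(uses))  # 2026-06-02 20:00:00
```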

Strict tool use is HIPAA eligible, but **protected health information (PHI) must not be included in tool schema definitions**. The API caches compiled schemas separately from message content, and cached schemas do not receive the same PHI protections as prompts and responses. Do not include PHI in `input_schema` property names, `enum` values, `const` values, or `pattern` regular expressions. Place PHI only in message content (prompts and responses), where HIPAA safeguards apply.
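
One way to catch mistakes before a request is sent is to scan every key and value in a schema for known identifier formats. The following is a minimal sketch, assuming a hypothetical record number format (`MRN-` followed by four digits). The helpers, schemas, and record numbers are illustrative, and a pattern scan like this one does not detect all PHI.

```python
import re

# Assumption: a hypothetical record number format, for illustration only.
RECORD_NUMBER = re.compile(r"MRN-\d{4}")


def schema_strings(node):
    """Yield every key and scalar value in a schema as a string.

    This covers property names and enum, const, and pattern values.
    """
    if isinstance(node, dict):
        for key, value in node.items():
            yield key
            yield from schema_strings(value)
    elif isinstance(node, list):
        for item in node:
            yield from schema_strings(item)
    else:
        yield str(node)


def find_record_numbers(schema):
    """Hypothetical helper: return schema strings that match the format."""
    return [text for text in schema_strings(schema) if RECORD_NUMBER.search(text)]


# Avoid: fictional identifiers listed as enum values become part of the schema.
unsafe = {
    "type": "object",
    "properties": {"record": {"type": "string", "enum": ["MRN-0001", "MRN-0002"]}},
    "required": ["record"],
    "additionalProperties": False,
}

# Prefer: a generic field, with the actual values supplied in message content.
safe = {
    "type": "object",
    "properties": {"record": {"type": "string"}},
    "required": ["record"],
    "additionalProperties": False,
}

print(find_record_numbers(unsafe))  # ['MRN-0001', 'MRN-0002']
print(find_record_numbers(safe))  # []
```

The generic schema no longer restricts `record` to known values, so your tool handler should check the value against your own records.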

## Next steps

<CardGroup cols={2}>
  <Card title="Web fetch tool" icon="link" href="https://platform.claude.com/docs/en/agents-and-tools/tool-use/web-fetch-tool">
    Fetch and read content from specific URLs to bring live web content into Claude’s context.
  </Card>

  <Card title="Tool use with prompt caching" icon="database" href="https://platform.claude.com/docs/en/agents-and-tools/tool-use/tool-use-with-prompt-caching">
    Cache tool definitions across turns to reduce cost and latency.
  </Card>

  <Card title="Structured outputs" icon="code-brackets" href="https://platform.claude.com/docs/en/build-with-claude/structured-outputs">
    Get validated JSON responses.
  </Card>

  <Card title="Define tools" icon="hammer" href="https://platform.claude.com/docs/en/agents-and-tools/tool-use/define-tools">
    Specify tool schemas, write effective descriptions, and control when Claude calls your tools.
  </Card>
</CardGroup>

## Availability

Strict tool use is available on every model and is HIPAA eligible.

### API support

#### Claude API, [Amazon Bedrock](https://platform.claude.com/docs/en/build-with-claude/claude-in-amazon-bedrock), [Amazon Bedrock (bedrock-runtime)](https://platform.claude.com/docs/en/build-with-claude/claude-on-amazon-bedrock-legacy), [Claude Platform on AWS](https://platform.claude.com/docs/en/build-with-claude/claude-platform-on-aws), [Claude Models on Google Cloud (Anthropic managed)](https://platform.claude.com/docs/en/build-with-claude/claude-models-on-google-cloud/anthropic-managed), [Claude Models on Google Cloud (Google managed)](https://platform.claude.com/docs/en/build-with-claude/claude-models-on-google-cloud/google-managed), [Microsoft Foundry](https://platform.claude.com/docs/en/build-with-claude/claude-in-microsoft-foundry)

| API | Status | Models |
| ----- | ----- | ----- |
| [Messages API](https://platform.claude.com/docs/en/build-with-claude/working-with-messages) | Available | [All models](https://platform.claude.com/docs/en/models/overview) |

### Data handling

[Data handling overview](https://platform.claude.com/docs/en/manage-claude/api-and-data-retention#feature-eligibility)

| Item | Zero data retention | HIPAA |
| ----- | ----- | ----- |
| Status | Eligible (qualified; restrictions apply to [Covered Models](https://platform.claude.com/docs/en/manage-claude/api-and-data-retention#model-specific-data-retention-requirements)) | Eligible |
| Details | Your prompts and Claude’s outputs are not stored. Only the JSON schema is cached, for up to 24 hours since last use. Strict tool use (`strict: true` on tools) uses the same grammar pipeline as structured outputs, so the same handling applies. [Learn more](https://platform.claude.com/docs/en/build-with-claude/structured-outputs#data-retention) | PHI must not be included in JSON schema definitions; see the PHI handling guidelines. [Learn more](https://platform.claude.com/docs/en/manage-claude/api-and-data-retention#phi-handling-guidelines) |

Applicable endpoints:

* `/v1/messages`