---
title: Text editor tool
url: https://platform.claude.com/docs/en/agents-and-tools/tool-use/text-editor-tool
description: Give Claude the Anthropic-defined text editor tool to view, create, and edit files, and handle its view, str_replace, create, and insert commands.
featureMetadata:
  status: stable
  zdr:
    eligibility: eligible
    note: Restrictions apply to [Covered Models](https://platform.claude.com/docs/en/manage-claude/api-and-data-retention#model-specific-data-retention-requirements). Client-side tool run in your environment.
  supportedModels:
    - claude-fable-5-2
    - claude-mythos-5-2
    - claude-fable-5-1
    - claude-mythos-5-1
    - claude-fable-5
    - claude-mythos-5
    - claude-mythos-preview
    - claude-opus-5-6
    - claude-opus-5-5
    - claude-opus-5
    - claude-sonnet-5-6
    - claude-sonnet-5-5
    - claude-sonnet-5
    - claude-haiku-5-5
    - claude-haiku-4-5-20251001
    - claude-opus-4-8
    - claude-opus-4-7
    - claude-opus-4-6
    - claude-sonnet-4-6
    - claude-opus-4-5-20251101
  supportedPlatforms:
    Claude API: stable
    Amazon Bedrock: stable
    Amazon Bedrock (bedrock-runtime): stable
    Claude Platform on AWS: stable
    Claude Models on Google Cloud (Anthropic managed): stable
    Claude Models on Google Cloud (Google managed): stable
    Microsoft Foundry: stable
---

The text editor tool is an Anthropic-defined tool that lets Claude view and modify text files, helping you debug, fix, and improve your code or other text documents. It is a client-side tool: Claude requests each file operation and your application runs it in your environment, so Claude can work on your files directly rather than only suggesting changes.

For model support, see the [Tool reference](https://platform.claude.com/docs/en/agents-and-tools/tool-use/tool-reference).

## When to use the text editor tool

Common uses for the text editor tool include:

* **Code debugging:** Have Claude identify and fix bugs in your code, from syntax errors to logic issues.
* **Code refactoring:** Let Claude improve your code structure, readability, and performance through targeted edits.
* **Documentation generation:** Ask Claude to add docstrings, comments, or README files to your code base.
* **Test creation:** Have Claude create unit tests for your code based on its analysis of the implementation.

## Use the text editor tool

Provide the text editor tool to Claude in the `tools` array of a Messages API request, using the name `str_replace_based_edit_tool`.

You can optionally set the `max_characters` parameter to limit how many characters are returned when Claude views a large file.

<Note>
  `max_characters` is only compatible with `text_editor_20250728` and later versions of the text editor tool.
</Note>

<CodeGroup>
  ```bash cURL
  curl https://api.anthropic.com/v1/messages \
    -H "content-type: application/json" \
    -H "x-api-key: $ANTHROPIC_API_KEY" \
    -H "anthropic-version: 2026-10-21" \
    -d '{
      "model": "claude-opus-5-6",
      "max_tokens": 1024,
      "tools": [
        {
          "type": "text_editor_20250728",
          "name": "str_replace_based_edit_tool",
          "max_characters": 10000
        }
      ],
      "messages": [
        {
          "role": "user",
          "content": "There'\''s a syntax error in my primes.py file. Can you help me fix it?"
        }
      ]
    }'
  ```

  ```bash CLI
  ant messages create \
    --model claude-opus-5-6 \
    --max-tokens 1024 \
    --tool '{type: text_editor_20250728, name: str_replace_based_edit_tool, max_characters: 10000}' \
    --message '{role: user, content: There is a syntax error in my primes.py file. Can you help me fix it?}'
  ```

  ```python Python
  import anthropic

  client = anthropic.Anthropic()

  response = client.messages.create(
      model="claude-opus-5-6",
      max_tokens=1024,
      tools=[
          {
              "type": "text_editor_20250728",
              "name": "str_replace_based_edit_tool",
              "max_characters": 10000,
          }
      ],
      messages=[
          {
              "role": "user",
              "content": "There's a syntax error in my primes.py file. Can you help me fix it?",
          }
      ],
  )

  print(response)
  ```

  ```typescript TypeScript
  import Anthropic from "@anthropic-ai/sdk";

  const anthropic = new Anthropic();

  const response = await anthropic.messages.create({
    model: "claude-opus-5-6",
    max_tokens: 1024,
    tools: [
      {
        type: "text_editor_20250728",
        name: "str_replace_based_edit_tool",
        max_characters: 10000
      }
    ],
    messages: [
      {
        role: "user",
        content: "There's a syntax error in my primes.py file. Can you help me fix it?"
      }
    ]
  });

  console.log(response);
  ```

  ```csharp C#
  using Anthropic;
  using Anthropic.Models.Messages;

  var client = new AnthropicClient();

  var response = await client.Messages.Create(
      new()
      {
          Model = Model.ClaudeOpus5_6,
          MaxTokens = 1024,
          Tools = [new ToolTextEditor20250728 { MaxCharacters = 10000 }],
          Messages =
          [
              new UserMessageParam
              {
                  Content = "There's a syntax error in my primes.py file. Can you help me fix it?",
              },
          ],
      }
  );

  Console.WriteLine(response);
  ```

  ```go Go
  package main

  import (
  	"context"
  	"fmt"
  	"log"

  	"github.com/anthropics/anthropic-sdk-go/v2"
  )

  func main() {
  	client := anthropic.NewClient()

  	response, err := client.Messages.New(context.TODO(), anthropic.MessageNewParams{
  		Model:     anthropic.ModelClaudeOpus5_6,
  		MaxTokens: 1024,
  		Tools: []anthropic.ToolUnionParam{
  			{OfTextEditor20250728: &anthropic.ToolTextEditor20250728Param{
  				MaxCharacters: anthropic.Int(10000),
  			}},
  		},
  		Messages: []anthropic.MessageParam{
  			anthropic.NewUserMessage(anthropic.NewTextBlock("There's a syntax error in my primes.py file. Can you help me fix it?")),
  		},
  	})
  	if err != nil {
  		log.Fatal(err)
  	}
  	fmt.Println(response)
  }
  ```

  ```java Java
  import com.anthropic.models.messages.ToolTextEditor20250728;
  // ...
  void main() {
      AnthropicClient client = AnthropicOkHttpClient.fromEnv();

      ToolTextEditor20250728 editorTool =
          ToolTextEditor20250728.builder()
              .maxCharacters(10000L)
              .build();

      MessageCreateParams params = MessageCreateParams.builder()
          .model(Model.CLAUDE_OPUS_5_6)
          .maxTokens(1024)
          .addTool(editorTool)
          .addUserMessage("There's a syntax error in my primes.py file. Can you help me fix it?")
          .build();

      Message message = client.messages().create(params);
      IO.println(message);
  }
  ```

  ```php PHP
  $client = new Client();

  $response = $client->messages->create(
      model: Model::CLAUDE_OPUS_5_6,
      maxTokens: 1024,
      tools: [ToolTextEditor20250728::with(maxCharacters: 10000)],
      messages: [
          [
              'role' => 'user',
              'content' => "There's a syntax error in my primes.py file. Can you help me fix it?",
          ],
      ],
  );

  echo $response;
  ```

  ```ruby Ruby
  require "anthropic"

  client = Anthropic::Client.new

  response = client.messages.create(
    model: Anthropic::Model::CLAUDE_OPUS_5_6,
    max_tokens: 1024,
    tools: [
      {
        type: "text_editor_20250728",
        name: "str_replace_based_edit_tool",
        max_characters: 10000
      }
    ],
    messages: [
      {
        role: "user",
        content: "There's a syntax error in my primes.py file. Can you help me fix it?"
      }
    ]
  )

  puts response
  ```

  ```rust Rust
  let client = Client::from_env()?;

  let question =
      MessageParam::user("There's a syntax error in my primes.py file. Can you help me fix it?");
  let params = MessageCreateParams::builder()
      .model(Model::ClaudeOpus5_6)
      .max_tokens(1024)
      .messages([question])
      .add_tool(ToolTextEditor20250728::new().max_characters(10000))
      .build();
  let response = client.messages().create(params).await?;
  println!("{response:#?}");
  ```
</CodeGroup>
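
The requests above set `max_characters` to 10000, and your application applies that limit when it returns `view` output. The following is a minimal sketch of one way to do so. The `truncate_view_output` helper and the `[truncated]` notice are hypothetical, and keeping the notice inside the character budget is an assumption rather than a requirement.

```python
from typing import Optional

# Hypothetical marker that tells Claude the output was cut short.
TRUNCATION_NOTICE = "\n[truncated]"


def truncate_view_output(text: str, max_characters: Optional[int]) -> str:
    """Hypothetical helper: return text limited to max_characters characters."""
    # No limit configured, or the text already fits.
    if max_characters is None or len(text) <= max_characters:
        return text

    # Assumption: reserve room for the notice so the result stays within the limit.
    keep = max_characters - len(TRUNCATION_NOTICE)
    if keep <= 0:
        # The limit is too small for the notice, so cut the text without it.
        return text[:max_characters]
    return text[:keep] + TRUNCATION_NOTICE


print(len(truncate_view_output("a" * 20000, 10000)))  # 10000
```

A visible notice can help Claude recognize that it has seen only part of the file and request the rest with `view_range`.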

A typical exchange with the text editor tool follows these steps:

<Steps>
  <Step title="Provide Claude with the text editor tool and a user prompt">
    * Include the text editor tool in your API request.
    * Provide a user prompt that might require examining or modifying files, such as “Can you fix the syntax error in my code?”
  </Step>

  <Step title="Claude uses the tool to examine files or directories">
    * Claude decides what it needs to look at and uses the `view` command to examine file contents or list directory contents.
    * The API response has a `stop_reason` of `tool_use` and contains a `tool_use` content block with the `view` command.
  </Step>

  <Step title="Run the view command and return results">
    * Extract the file or directory path from Claude’s tool use request.
    * Read the file’s contents or list the directory contents.
    * If you specified a `max_characters` parameter in the tool configuration, truncate the file contents to that length.
    * Return the results to Claude by continuing the conversation with a new `user` message containing a `tool_result` content block.
  </Step>

  <Step title="Claude uses the tool to modify files">
    * After examining the file or directory, Claude might use a command such as `str_replace` to make changes or `insert` to add text at a specific line number.
    * For `str_replace`, the tool use request contains the text to find (`old_str`) and the text to replace it with (`new_str`).
  </Step>

  <Step title="Make the edit and return results">
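    * Extract the file path and the edit parameters from Claude’s tool use request: `old_str` and `new_str` for `str_replace`, or `insert_line` and `insert_text` for `insert`.
    * Apply the edit to the file.
    * Return the result to Claude in a new `user` message containing a `tool_result` content block.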
  </Step>

  <Step title="Claude provides its analysis and explanation">
    * After examining and possibly editing the files, Claude provides a complete explanation of what it found and what changes it made.
  </Step>
</Steps>
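
The steps above repeat until Claude stops requesting tools, so they can be sketched as a loop. This is a minimal sketch, assuming `client` is an `anthropic.Anthropic()` instance. The `run_editor_loop` function, the `handle_command` callback (which runs one command and returns its output as a string), and the `max_turns` cap are hypothetical names introduced for illustration.

```python
from typing import Any, Callable

TOOLS = [{"type": "text_editor_20250728", "name": "str_replace_based_edit_tool"}]


def run_editor_loop(
    client: Any,
    prompt: str,
    handle_command: Callable[[dict], str],  # hypothetical: runs one command
    max_turns: int = 10,  # hypothetical safety cap on round trips
) -> str:
    """Hypothetical helper: exchange tool requests and results until Claude is done."""
    messages: list = [{"role": "user", "content": prompt}]

    for _ in range(max_turns):
        response = client.messages.create(
            model="claude-opus-5-6",
            max_tokens=1024,
            tools=TOOLS,
            messages=messages,
        )
        # Keep Claude's turn in the history so each result can refer to its request.
        messages.append({"role": "assistant", "content": response.content})

        # No tool request: return Claude's text as the final explanation.
        if response.stop_reason != "tool_use":
            return "".join(b.text for b in response.content if b.type == "text")

        results = []
        for block in response.content:
            if block.type != "tool_use":
                continue
            try:
                output, is_error = handle_command(block.input), False
            except (OSError, ValueError) as exc:
                # Report the failure to Claude instead of ending the loop.
                output, is_error = f"Error: {exc}", True
            results.append(
                {
                    "type": "tool_result",
                    "tool_use_id": block.id,
                    "content": output,
                    "is_error": is_error,
                }
            )
        messages.append({"role": "user", "content": results})

    raise RuntimeError(f"No final answer after {max_turns} turns")
```

Returning errors as `tool_result` blocks gives Claude a chance to correct a wrong path or a non-matching string on its next turn.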

### Text editor tool commands

The text editor tool supports several commands for viewing and modifying files:

#### view

The `view` command allows Claude to examine the contents of a file or list the contents of a directory. It can read the entire file or a specific range of lines.

Parameters:

* `command`: Must be `view`
* `path`: The path to the file or directory to view
* `view_range` (optional): An array of two integers specifying the start and end line numbers to view. Line numbers are 1-indexed, and -1 for the end line means read to the end of the file. This parameter only applies when viewing files, not directories.

<Accordion title="Example view commands">
  Example for viewing a file:

  ```json
  {
    "type": "tool_use",
    "id": "toolu_01A09q90qw90lq917835lq9",
    "name": "str_replace_based_edit_tool",
    "input": {
      "command": "view",
      "path": "primes.py"
    }
  }
  ```

  Example for viewing a directory:

  ```json
  {
    "type": "tool_use",
    "id": "toolu_02B19r91rw91mr917835mr9",
    "name": "str_replace_based_edit_tool",
    "input": {
      "command": "view",
      "path": "src/"
    }
  }
  ```
</Accordion>
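
A handler for `view` has to distinguish files from directories and translate the 1-indexed, inclusive `view_range` into a slice. The following is a minimal sketch, assuming UTF-8 files and a `path` that your application has already validated. The `view` function is hypothetical, and the `N: line` output format and one-level directory listing are illustrative choices.

```python
import tempfile
from pathlib import Path
from typing import Optional, Sequence


def view(path: str, view_range: Optional[Sequence[int]] = None) -> str:
    """Hypothetical handler: list a directory or return numbered file lines."""
    target = Path(path)

    # view_range does not apply to directories, so it is ignored here.
    if target.is_dir():
        return "\n".join(sorted(entry.name for entry in target.iterdir()))

    lines = target.read_text(encoding="utf-8").splitlines()
    start, end = view_range if view_range else (1, -1)
    if start < 1:
        raise ValueError("view_range start must be 1 or greater")
    if end == -1:
        end = len(lines)  # -1 means read to the end of the file

    # Lines start..end (1-indexed, inclusive) map to the slice [start - 1:end].
    selected = lines[start - 1 : end]
    return "\n".join(f"{n}: {text}" for n, text in enumerate(selected, start=start))


with tempfile.TemporaryDirectory() as tmp:
    sample = Path(tmp) / "sample.py"
    sample.write_text("a = 1\nb = 2\nc = 3\n", encoding="utf-8")
    print(view(str(sample), [2, -1]))
    # 2: b = 2
    # 3: c = 3
```

Numbering from `start` rather than from 1 keeps the reported line numbers aligned with the file, which matters if Claude later passes one of them as `insert_line`.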

#### str\_replace

The `str_replace` command allows Claude to make a precise edit by replacing a specific string in a file with a new string.

Parameters:

* `command`: Must be `str_replace`
* `path`: The path to the file to modify
* `old_str`: The text to replace (must match exactly, including whitespace and indentation)
* `new_str`: The new text to insert in place of the old text

<Accordion title="Example str_replace command">
  ```json
  {
    "type": "tool_use",
    "id": "toolu_01A09q90qw90lq917835lq9",
    "name": "str_replace_based_edit_tool",
    "input": {
      "command": "str_replace",
      "path": "primes.py",
      "old_str": "for num in range(2, limit + 1)",
      "new_str": "for num in range(2, limit + 1):"
    }
  }
  ```
</Accordion>
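
Because `old_str` must match exactly, a handler needs a policy for zero matches and for multiple matches. The following minimal sketch assumes that anything other than exactly one match is an error, and that files are UTF-8. The `str_replace` function and its messages are hypothetical.

```python
import tempfile
from pathlib import Path


def str_replace(path: str, old_str: str, new_str: str) -> str:
    """Hypothetical handler: replace the single occurrence of old_str."""
    # newline="" disables newline translation, so line endings are left unchanged.
    with open(path, encoding="utf-8", newline="") as f:
        content = f.read()

    matches = content.count(old_str)
    if matches == 0:
        raise ValueError("No match found for old_str")
    if matches > 1:
        # Assumption: reject ambiguous edits rather than guess which match was meant.
        raise ValueError(f"Found {matches} matches; old_str needs more context")

    with open(path, "w", encoding="utf-8", newline="") as f:
        f.write(content.replace(old_str, new_str))
    return "Replaced text at exactly one location."


with tempfile.TemporaryDirectory() as tmp:
    sample = Path(tmp) / "primes.py"
    sample.write_text("for num in range(2, limit + 1)", encoding="utf-8")
    str_replace(
        str(sample),
        "for num in range(2, limit + 1)",
        "for num in range(2, limit + 1):",
    )
    print(sample.read_text(encoding="utf-8"))  # for num in range(2, limit + 1):
```

The file is written only after the match count is checked, so a rejected edit leaves it untouched.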

#### create

The `create` command allows Claude to create a new file with specified content.

Parameters:

* `command`: Must be `create`
* `path`: The path where the new file should be created
* `file_text`: The content to write to the new file

<Accordion title="Example create command">
  ```json
  {
    "type": "tool_use",
    "id": "toolu_01A09q90qw90lq917835lq9",
    "name": "str_replace_based_edit_tool",
    "input": {
      "command": "create",
      "path": "test_primes.py",
      "file_text": "import unittest\nimport primes\n\nclass TestPrimes(unittest.TestCase):\n    def test_is_prime(self):\n        self.assertTrue(primes.is_prime(2))\n        self.assertTrue(primes.is_prime(3))\n        self.assertFalse(primes.is_prime(4))\n\nif __name__ == '__main__':\n    unittest.main()"
    }
  }
  ```
</Accordion>
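
A handler for `create` writes `file_text` to `path`. The following is a minimal sketch with two assumptions that this page does not specify: missing parent directories are created, and an existing file is never overwritten. The `create` function is hypothetical.

```python
import tempfile
from pathlib import Path


def create(path: str, file_text: str) -> str:
    """Hypothetical handler: write file_text to a new file."""
    target = Path(path)

    # Assumption: create any missing parent directories.
    target.parent.mkdir(parents=True, exist_ok=True)

    # Assumption: mode "x" raises FileExistsError instead of overwriting.
    with target.open("x", encoding="utf-8") as f:
        f.write(file_text)
    return f"Created {target.name}"


with tempfile.TemporaryDirectory() as tmp:
    new_file = Path(tmp) / "tests" / "test_primes.py"
    print(create(str(new_file), "import unittest\n"))  # Created test_primes.py
```

If your application should let Claude rewrite existing files, use mode `"w"` instead and consider saving a backup first.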

#### insert

The `insert` command allows Claude to insert text at a specific location in a file.

Parameters:

* `command`: Must be `insert`
* `path`: The path to the file to modify
* `insert_line`: The line number after which to insert the text (0 inserts at the beginning of the file)
* `insert_text`: The text to insert

<Accordion title="Example insert command">
  ```json
  {
    "type": "tool_use",
    "id": "toolu_01A09q90qw90lq917835lq9",
    "name": "str_replace_based_edit_tool",
    "input": {
      "command": "insert",
      "path": "primes.py",
      "insert_line": 0,
      "insert_text": "\"\"\"Module for working with prime numbers.\n\nThis module provides functions to check if a number is prime\nand to generate a list of prime numbers up to a given limit.\n\"\"\"\n"
    }
  }
  ```
</Accordion>
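
Inserting after 1-indexed line `N` is the same as inserting at index `N` of a 0-indexed list of lines, which is why `insert_line` 0 places text at the top of the file. The following minimal sketch shows that mapping, assuming UTF-8 files. The `insert` function is hypothetical, and adding missing trailing newlines is an illustrative choice.

```python
import tempfile
from pathlib import Path


def insert(path: str, insert_line: int, insert_text: str) -> str:
    """Hypothetical handler: insert text after the given 1-indexed line."""
    target = Path(path)
    lines = target.read_text(encoding="utf-8").splitlines(keepends=True)

    if not 0 <= insert_line <= len(lines):
        raise ValueError(f"insert_line must be between 0 and {len(lines)}")

    # When appending, end the last line so the new text starts on its own line.
    if lines and insert_line == len(lines) and not lines[-1].endswith("\n"):
        lines[-1] += "\n"
    # Assumption: end the inserted text so it does not merge with the next line.
    if not insert_text.endswith("\n"):
        insert_text += "\n"

    lines.insert(insert_line, insert_text)
    target.write_text("".join(lines), encoding="utf-8")
    return f"Inserted text after line {insert_line}"


with tempfile.TemporaryDirectory() as tmp:
    sample = Path(tmp) / "primes.py"
    sample.write_text("limit = 100\n", encoding="utf-8")
    insert(str(sample), 0, '"""Module for working with prime numbers."""\n')
    print(sample.read_text(encoding="utf-8"), end="")
    # """Module for working with prime numbers."""
    # limit = 100
```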

### Example: Fixing a syntax error with the text editor tool

This example demonstrates how Claude uses the text editor tool to fix a syntax error in a Python file.

First, your application provides Claude with the text editor tool and a prompt to fix a syntax error:

<CodeGroup>
  ```bash cURL
  curl https://api.anthropic.com/v1/messages \
    -H "content-type: application/json" \
    -H "x-api-key: $ANTHROPIC_API_KEY" \
    -H "anthropic-version: 2026-10-21" \
    -d '{
      "model": "claude-opus-5-6",
      "max_tokens": 1024,
      "tools": [
        {
          "type": "text_editor_20250728",
          "name": "str_replace_based_edit_tool"
        }
      ],
      "messages": [
        {
          "role": "user",
          "content": "There'\''s a syntax error in my primes.py file. Can you help me fix it?"
        }
      ]
    }'
  ```

  ```bash CLI
  ant messages create \
    --model claude-opus-5-6 \
    --max-tokens 1024 \
    --tool '{type: text_editor_20250728, name: str_replace_based_edit_tool}' \
    --message '{role: user, content: There is a syntax error in my primes.py file. Can you help me fix it?}'
  ```

  ```python Python
  import anthropic

  client = anthropic.Anthropic()

  response = client.messages.create(
      model="claude-opus-5-6",
      max_tokens=1024,
      tools=[{"type": "text_editor_20250728", "name": "str_replace_based_edit_tool"}],
      messages=[
          {
              "role": "user",
              "content": "There's a syntax error in my primes.py file. Can you help me fix it?",
          }
      ],
  )

  print(response)
  ```

  ```typescript TypeScript
  import Anthropic from "@anthropic-ai/sdk";

  const anthropic = new Anthropic();

  const response = await anthropic.messages.create({
    model: "claude-opus-5-6",
    max_tokens: 1024,
    tools: [
      {
        type: "text_editor_20250728",
        name: "str_replace_based_edit_tool"
      }
    ],
    messages: [
      {
        role: "user",
        content: "There's a syntax error in my primes.py file. Can you help me fix it?"
      }
    ]
  });

  console.log(response);
  ```

  ```csharp C#
  using Anthropic;
  using Anthropic.Models.Messages;

  var client = new AnthropicClient();

  var response = await client.Messages.Create(
      new()
      {
          Model = Model.ClaudeOpus5_6,
          MaxTokens = 1024,
          Tools = [new ToolTextEditor20250728()],
          Messages =
          [
              new UserMessageParam
              {
                  Content = "There's a syntax error in my primes.py file. Can you help me fix it?",
              },
          ],
      }
  );

  Console.WriteLine(response);
  ```

  ```go Go
  package main

  import (
  	"context"
  	"fmt"
  	"log"

  	"github.com/anthropics/anthropic-sdk-go/v2"
  )

  func main() {
  	client := anthropic.NewClient()

  	response, err := client.Messages.New(context.TODO(), anthropic.MessageNewParams{
  		Model:     anthropic.ModelClaudeOpus5_6,
  		MaxTokens: 1024,
  		Tools: []anthropic.ToolUnionParam{
  			{OfTextEditor20250728: &anthropic.ToolTextEditor20250728Param{}},
  		},
  		Messages: []anthropic.MessageParam{
  			anthropic.NewUserMessage(anthropic.NewTextBlock("There's a syntax error in my primes.py file. Can you help me fix it?")),
  		},
  	})
  	if err != nil {
  		log.Fatal(err)
  	}
  	fmt.Println(response)
  }
  ```

  ```java Java
  import com.anthropic.models.messages.ToolTextEditor20250728;
  // ...
  void main() {
      AnthropicClient client = AnthropicOkHttpClient.fromEnv();

      ToolTextEditor20250728 editorTool =
          ToolTextEditor20250728.builder().build();

      MessageCreateParams params = MessageCreateParams.builder()
          .model(Model.CLAUDE_OPUS_5_6)
          .maxTokens(1024)
          .addTool(editorTool)
          .addUserMessage("There's a syntax error in my primes.py file. Can you help me fix it?")
          .build();

      Message message = client.messages().create(params);
      IO.println(message);
  }
  ```

  ```php PHP
  $client = new Client();

  $response = $client->messages->create(
      model: Model::CLAUDE_OPUS_5_6,
      maxTokens: 1024,
      tools: [new ToolTextEditor20250728()],
      messages: [
          [
              'role' => 'user',
              'content' => "There's a syntax error in my primes.py file. Can you help me fix it?",
          ],
      ],
  );

  echo $response;
  ```

  ```ruby Ruby
  require "anthropic"

  client = Anthropic::Client.new

  response = client.messages.create(
    model: Anthropic::Model::CLAUDE_OPUS_5_6,
    max_tokens: 1024,
    tools: [{type: "text_editor_20250728", name: "str_replace_based_edit_tool"}],
    messages: [
      {
        role: "user",
        content: "There's a syntax error in my primes.py file. Can you help me fix it?"
      }
    ]
  )

  puts response
  ```

  ```rust Rust
  let client = Client::from_env()?;

  let question =
      MessageParam::user("There's a syntax error in my primes.py file. Can you help me fix it?");
  let params = MessageCreateParams::builder()
      .model(Model::ClaudeOpus5_6)
      .max_tokens(1024)
      .messages([question])
      .add_tool(ToolTextEditor20250728::new())
      .build();
  let response = client.messages().create(params).await?;
  println!("{response:#?}");
  ```
</CodeGroup>

Claude first uses the text editor tool to view the file:

```json Output
{
  "id": "msg_01XAbCDeFgHiJkLmNoPQrStU",
  "model": "claude-opus-5-6",
  "stop_reason": "tool_use",
  "role": "assistant",
  "content": [
    {
      "type": "text",
      "text": "I'll help you fix the syntax error in your primes.py file. First, let me take a look at the file to identify the issue."
    },
    {
      "type": "tool_use",
      "id": "toolu_01AbCdEfGhIjKlMnOpQrStU",
      "name": "str_replace_based_edit_tool",
      "input": {
        "command": "view",
        "path": "primes.py"
      }
    }
  ]
}
```
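
The response gives your application the two values it needs: the `path` to read and the `id` to echo back as `tool_use_id`. The following minimal sketch builds the next `user` message from the parsed JSON response. It assumes Python 3.9 or later, that the request views a whole file, and that relative paths such as `primes.py` resolve against a workspace directory. The `answer_view_requests` function and its `root` parameter are hypothetical.

```python
import tempfile
from pathlib import Path


def answer_view_requests(response: dict, root: Path) -> dict:
    """Hypothetical helper: build the user message that answers view requests."""
    root = root.resolve()
    results = []
    for block in response["content"]:
        if block["type"] != "tool_use":
            continue  # text blocks need no result
        if block["input"]["command"] != "view":
            raise ValueError("This sketch only handles the view command")

        # Assumption: reject paths that resolve outside the workspace directory.
        target = (root / block["input"]["path"]).resolve()
        if not target.is_relative_to(root):
            raise PermissionError(f"Path is outside the workspace: {target}")

        lines = target.read_text(encoding="utf-8").splitlines()
        numbered = "\n".join(f"{n}: {text}" for n, text in enumerate(lines, start=1))
        results.append(
            {"type": "tool_result", "tool_use_id": block["id"], "content": numbered}
        )
    return {"role": "user", "content": results}


example_response = {
    "content": [
        {
            "type": "tool_use",
            "id": "toolu_01AbCdEfGhIjKlMnOpQrStU",
            "name": "str_replace_based_edit_tool",
            "input": {"command": "view", "path": "primes.py"},
        }
    ]
}

with tempfile.TemporaryDirectory() as tmp:
    (Path(tmp) / "primes.py").write_text("def is_prime(n):\n", encoding="utf-8")
    message = answer_view_requests(example_response, Path(tmp))
    print(message["content"][0]["content"])  # 1: def is_prime(n):
```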

Your application then reads the file and returns its contents to Claude in a `tool_result` block:

<CodeGroup>
  ```bash cURL
  curl https://api.anthropic.com/v1/messages \
    -H "content-type: application/json" \
    -H "x-api-key: $ANTHROPIC_API_KEY" \
    -H "anthropic-version: 2026-10-21" \
    -d '{
      "model": "claude-opus-5-6",
      "max_tokens": 1024,
      "tools": [
        {
          "type": "text_editor_20250728",
          "name": "str_replace_based_edit_tool"
        }
      ],
      "messages": [
        {
          "role": "user",
          "content": "There'\''s a syntax error in my primes.py file. Can you help me fix it?"
        },
        {
          "role": "assistant",
          "content": [
            {
              "type": "text",
              "text": "I'\''ll help you fix the syntax error in your primes.py file. First, let me take a look at the file to identify the issue."
            },
            {
              "type": "tool_use",
              "id": "toolu_01AbCdEfGhIjKlMnOpQrStU",
              "name": "str_replace_based_edit_tool",
              "input": {
                "command": "view",
                "path": "primes.py"
              }
            }
          ]
        },
        {
          "role": "user",
          "content": [
            {
              "type": "tool_result",
              "tool_use_id": "toolu_01AbCdEfGhIjKlMnOpQrStU",
              "content": "1: def is_prime(n):\n2:     \"\"\"Check if a number is prime.\"\"\"\n3:     if n <= 1:\n4:         return False\n5:     if n <= 3:\n6:         return True\n7:     if n % 2 == 0 or n % 3 == 0:\n8:         return False\n9:     i = 5\n10:     while i * i <= n:\n11:         if n % i == 0 or n % (i + 2) == 0:\n12:             return False\n13:         i += 6\n14:     return True\n15: \n16: def get_primes(limit):\n17:     \"\"\"Generate a list of prime numbers up to the given limit.\"\"\"\n18:     primes = []\n19:     for num in range(2, limit + 1)\n20:         if is_prime(num):\n21:             primes.append(num)\n22:     return primes\n23: \n24: def main():\n25:     \"\"\"Main function to demonstrate prime number generation.\"\"\"\n26:     limit = 100\n27:     prime_list = get_primes(limit)\n28:     print(f\"Prime numbers up to {limit}:\")\n29:     print(prime_list)\n30:     print(f\"Found {len(prime_list)} prime numbers.\")\n31: \n32: if __name__ == \"__main__\":\n33:     main()"
            }
          ]
        }
      ]
    }'
  ```

  ```bash CLI
  ant messages create <<'YAML'
  model: claude-opus-5-6
  max_tokens: 1024
  tools:
    - type: text_editor_20250728
      name: str_replace_based_edit_tool
  messages:
    - role: user
      content: There's a syntax error in my primes.py file. Can you help me fix it?
    - role: assistant
      content:
        - type: text
          text: >-
            I'll help you fix the syntax error in your primes.py file. First,
            let me take a look at the file to identify the issue.
        - type: tool_use
          id: toolu_01AbCdEfGhIjKlMnOpQrStU
          name: str_replace_based_edit_tool
          input:
            command: view
            path: primes.py
    - role: user
      content:
        - type: tool_result
          tool_use_id: toolu_01AbCdEfGhIjKlMnOpQrStU
          content: |-
            1: def is_prime(n):
            2:     """Check if a number is prime."""
            3:     if n <= 1:
            4:         return False
            5:     if n <= 3:
            6:         return True
            7:     if n % 2 == 0 or n % 3 == 0:
            8:         return False
            9:     i = 5
            10:     while i * i <= n:
            11:         if n % i == 0 or n % (i + 2) == 0:
            12:             return False
            13:         i += 6
            14:     return True
            15:
            16: def get_primes(limit):
            17:     """Generate a list of prime numbers up to the given limit."""
            18:     primes = []
            19:     for num in range(2, limit + 1)
            20:         if is_prime(num):
            21:             primes.append(num)
            22:     return primes
            23:
            24: def main():
            25:     """Main function to demonstrate prime number generation."""
            26:     limit = 100
            27:     prime_list = get_primes(limit)
            28:     print(f"Prime numbers up to {limit}:")
            29:     print(prime_list)
            30:     print(f"Found {len(prime_list)} prime numbers.")
            31:
            32: if __name__ == "__main__":
            33:     main()
  YAML
  ```

  ```python Python
  import anthropic

  client = anthropic.Anthropic()

  response = client.messages.create(
      model="claude-opus-5-6",
      max_tokens=1024,
      tools=[{"type": "text_editor_20250728", "name": "str_replace_based_edit_tool"}],
      messages=[
          {
              "role": "user",
              "content": "There's a syntax error in my primes.py file. Can you help me fix it?",
          },
          {
              "role": "assistant",
              "content": [
                  {
                      "type": "text",
                      "text": "I'll help you fix the syntax error in your primes.py file. First, let me take a look at the file to identify the issue.",
                  },
                  {
                      "type": "tool_use",
                      "id": "toolu_01AbCdEfGhIjKlMnOpQrStU",
                      "name": "str_replace_based_edit_tool",
                      "input": {"command": "view", "path": "primes.py"},
                  },
              ],
          },
          {
              "role": "user",
              "content": [
                  {
                      "type": "tool_result",
                      "tool_use_id": "toolu_01AbCdEfGhIjKlMnOpQrStU",
                      "content": '1: def is_prime(n):\n2:     """Check if a number is prime."""\n3:     if n <= 1:\n4:         return False\n5:     if n <= 3:\n6:         return True\n7:     if n % 2 == 0 or n % 3 == 0:\n8:         return False\n9:     i = 5\n10:     while i * i <= n:\n11:         if n % i == 0 or n % (i + 2) == 0:\n12:             return False\n13:         i += 6\n14:     return True\n15: \n16: def get_primes(limit):\n17:     """Generate a list of prime numbers up to the given limit."""\n18:     primes = []\n19:     for num in range(2, limit + 1)\n20:         if is_prime(num):\n21:             primes.append(num)\n22:     return primes\n23: \n24: def main():\n25:     """Main function to demonstrate prime number generation."""\n26:     limit = 100\n27:     prime_list = get_primes(limit)\n28:     print(f"Prime numbers up to {limit}:")\n29:     print(prime_list)\n30:     print(f"Found {len(prime_list)} prime numbers.")\n31: \n32: if __name__ == "__main__":\n33:     main()',
                  }
              ],
          },
      ],
  )

  print(response)
  ```

  ```typescript TypeScript
  import Anthropic from "@anthropic-ai/sdk";

  const anthropic = new Anthropic();

  const response = await anthropic.messages.create({
    model: "claude-opus-5-6",
    max_tokens: 1024,
    tools: [
      {
        type: "text_editor_20250728",
        name: "str_replace_based_edit_tool"
      }
    ],
    messages: [
      {
        role: "user",
        content: "There's a syntax error in my primes.py file. Can you help me fix it?"
      },
      {
        role: "assistant",
        content: [
          {
            type: "text",
            text: "I'll help you fix the syntax error in your primes.py file. First, let me take a look at the file to identify the issue."
          },
          {
            type: "tool_use",
            id: "toolu_01AbCdEfGhIjKlMnOpQrStU",
            name: "str_replace_based_edit_tool",
            input: {
              command: "view",
              path: "primes.py"
            }
          }
        ]
      },
      {
        role: "user",
        content: [
          {
            type: "tool_result",
            tool_use_id: "toolu_01AbCdEfGhIjKlMnOpQrStU",
            content:
              '1: def is_prime(n):\n2:     """Check if a number is prime."""\n3:     if n <= 1:\n4:         return False\n5:     if n <= 3:\n6:         return True\n7:     if n % 2 == 0 or n % 3 == 0:\n8:         return False\n9:     i = 5\n10:     while i * i <= n:\n11:         if n % i == 0 or n % (i + 2) == 0:\n12:             return False\n13:         i += 6\n14:     return True\n15: \n16: def get_primes(limit):\n17:     """Generate a list of prime numbers up to the given limit."""\n18:     primes = []\n19:     for num in range(2, limit + 1)\n20:         if is_prime(num):\n21:             primes.append(num)\n22:     return primes\n23: \n24: def main():\n25:     """Main function to demonstrate prime number generation."""\n26:     limit = 100\n27:     prime_list = get_primes(limit)\n28:     print(f"Prime numbers up to {limit}:")\n29:     print(prime_list)\n30:     print(f"Found {len(prime_list)} prime numbers.")\n31: \n32: if __name__ == "__main__":\n33:     main()'
          }
        ]
      }
    ]
  });

  console.log(response);
  ```

  ```csharp C#
  using System.Text.Json;
  using Anthropic;
  using Anthropic.Models.Messages;

  var client = new AnthropicClient();

  var response = await client.Messages.Create(
      new()
      {
          Model = Model.ClaudeOpus5_6,
          MaxTokens = 1024,
          Tools = [new ToolTextEditor20250728()],
          Messages =
          [
              new UserMessageParam
              {
                  Content = "There's a syntax error in my primes.py file. Can you help me fix it?",
              },
              new AssistantMessageParam
              {
                  Content = new List<ContentBlockParam>
                  {
                      new ContentBlockParam(new TextBlockParam()
                      {
                          Text = "I'll help you fix the syntax error in your primes.py file. First, let me take a look at the file to identify the issue.",
                      }),
                      new ContentBlockParam(new ToolUseBlockParam()
                      {
                          ID = "toolu_01AbCdEfGhIjKlMnOpQrStU",
                          Name = "str_replace_based_edit_tool",
                          Input = new Dictionary<string, JsonElement>
                          {
                              ["command"] = JsonSerializer.SerializeToElement("view"),
                              ["path"] = JsonSerializer.SerializeToElement("primes.py"),
                          },
                      }),
                  },
              },
              new UserMessageParam
              {
                  Content = new List<ContentBlockParam>
                  {
                      new ContentBlockParam(new ToolResultBlockParam()
                      {
                          ToolUseID = "toolu_01AbCdEfGhIjKlMnOpQrStU",
                          Content = "1: def is_prime(n):\n2:     \"\"\"Check if a number is prime.\"\"\"\n3:     if n <= 1:\n4:         return False\n5:     if n <= 3:\n6:         return True\n7:     if n % 2 == 0 or n % 3 == 0:\n8:         return False\n9:     i = 5\n10:     while i * i <= n:\n11:         if n % i == 0 or n % (i + 2) == 0:\n12:             return False\n13:         i += 6\n14:     return True\n15: \n16: def get_primes(limit):\n17:     \"\"\"Generate a list of prime numbers up to the given limit.\"\"\"\n18:     primes = []\n19:     for num in range(2, limit + 1)\n20:         if is_prime(num):\n21:             primes.append(num)\n22:     return primes\n23: \n24: def main():\n25:     \"\"\"Main function to demonstrate prime number generation.\"\"\"\n26:     limit = 100\n27:     prime_list = get_primes(limit)\n28:     print(f\"Prime numbers up to {limit}:\")\n29:     print(prime_list)\n30:     print(f\"Found {len(prime_list)} prime numbers.\")\n31: \n32: if __name__ == \"__main__\":\n33:     main()",
                      }),
                  },
              },
          ],
      }
  );

  Console.WriteLine(response);
  ```

  ```go Go
  package main

  import (
  	"context"
  	"fmt"
  	"log"

  	"github.com/anthropics/anthropic-sdk-go/v2"
  )

  func main() {
  	client := anthropic.NewClient()

  	response, err := client.Messages.New(context.TODO(), anthropic.MessageNewParams{
  		Model:     anthropic.ModelClaudeOpus5_6,
  		MaxTokens: 1024,
  		Tools: []anthropic.ToolUnionParam{
  			{OfTextEditor20250728: &anthropic.ToolTextEditor20250728Param{}},
  		},
  		Messages: []anthropic.MessageParam{
  			anthropic.NewUserMessage(anthropic.NewTextBlock("There's a syntax error in my primes.py file. Can you help me fix it?")),
  			anthropic.NewAssistantMessage(
  				anthropic.NewTextBlock("I'll help you fix the syntax error in your primes.py file. First, let me take a look at the file to identify the issue."),
  				anthropic.NewToolUseBlock(
  					"toolu_01AbCdEfGhIjKlMnOpQrStU",
  					map[string]any{"command": "view", "path": "primes.py"},
  					"str_replace_based_edit_tool",
  				),
  			),
  			anthropic.NewUserMessage(
  				anthropic.NewToolResultBlock(
  					"toolu_01AbCdEfGhIjKlMnOpQrStU",
  					"1: def is_prime(n):\n2:     \"\"\"Check if a number is prime.\"\"\"\n3:     if n <= 1:\n4:         return False\n5:     if n <= 3:\n6:         return True\n7:     if n % 2 == 0 or n % 3 == 0:\n8:         return False\n9:     i = 5\n10:     while i * i <= n:\n11:         if n % i == 0 or n % (i + 2) == 0:\n12:             return False\n13:         i += 6\n14:     return True\n15: \n16: def get_primes(limit):\n17:     \"\"\"Generate a list of prime numbers up to the given limit.\"\"\"\n18:     primes = []\n19:     for num in range(2, limit + 1)\n20:         if is_prime(num):\n21:             primes.append(num)\n22:     return primes\n23: \n24: def main():\n25:     \"\"\"Main function to demonstrate prime number generation.\"\"\"\n26:     limit = 100\n27:     prime_list = get_primes(limit)\n28:     print(f\"Prime numbers up to {limit}:\")\n29:     print(prime_list)\n30:     print(f\"Found {len(prime_list)} prime numbers.\")\n31: \n32: if __name__ == \"__main__\":\n33:     main()",
  					false,
  				),
  			),
  		},
  	})
  	if err != nil {
  		log.Fatal(err)
  	}
  	fmt.Println(response)
  }
  ```

  ```java Java
  AnthropicClient client = AnthropicOkHttpClient.fromEnv();

  MessageCreateParams params = MessageCreateParams.builder()
      .model(Model.CLAUDE_OPUS_5_6)
      .maxTokens(1024)
      .addTool(ToolTextEditor20250728.builder().build())
      .addUserMessage("There's a syntax error in my primes.py file. Can you help me fix it?")
      .addAssistantMessageOfContentBlockParams(
          List.of(
              ContentBlockParam.ofText(
                  TextBlockParam.builder()
                      .text("I'll help you fix the syntax error in your primes.py file. First, let me take a look at the file to identify the issue.")
                      .build()
              ),
              ContentBlockParam.ofToolUse(
                  ToolUseBlockParam.builder()
                      .id("toolu_01AbCdEfGhIjKlMnOpQrStU")
                      .name("str_replace_based_edit_tool")
                      .input(
                          ToolUseBlockParam.Input.builder()
                              .putAdditionalProperty("command", JsonValue.from("view"))
                              .putAdditionalProperty("path", JsonValue.from("primes.py"))
                              .build()
                      )
                      .build()
              )
          )
      )
      .addUserMessageOfContentBlockParams(
          List.of(
              ContentBlockParam.ofToolResult(
                  ToolResultBlockParam.builder()
                      .toolUseId("toolu_01AbCdEfGhIjKlMnOpQrStU")
                      .content("1: def is_prime(n):\n2:     \"\"\"Check if a number is prime.\"\"\"\n3:     if n <= 1:\n4:         return False\n5:     if n <= 3:\n6:         return True\n7:     if n % 2 == 0 or n % 3 == 0:\n8:         return False\n9:     i = 5\n10:     while i * i <= n:\n11:         if n % i == 0 or n % (i + 2) == 0:\n12:             return False\n13:         i += 6\n14:     return True\n15: \n16: def get_primes(limit):\n17:     \"\"\"Generate a list of prime numbers up to the given limit.\"\"\"\n18:     primes = []\n19:     for num in range(2, limit + 1)\n20:         if is_prime(num):\n21:             primes.append(num)\n22:     return primes\n23: \n24: def main():\n25:     \"\"\"Main function to demonstrate prime number generation.\"\"\"\n26:     limit = 100\n27:     prime_list = get_primes(limit)\n28:     print(f\"Prime numbers up to {limit}:\")\n29:     print(prime_list)\n30:     print(f\"Found {len(prime_list)} prime numbers.\")\n31: \n32: if __name__ == \"__main__\":\n33:     main()")
                      .build()
              )
          )
      )
      .build();

  Message message = client.messages().create(params);
  System.out.println(message);
  ```

  ```php PHP
  $client = new Client();

  $response = $client->messages->create(
      model: Model::CLAUDE_OPUS_5_6,
      maxTokens: 1024,
      tools: [new ToolTextEditor20250728()],
      messages: [
          [
              'role' => 'user',
              'content' => "There's a syntax error in my primes.py file. Can you help me fix it?",
          ],
          [
              'role' => 'assistant',
              'content' => [
                  [
                      'type' => 'text',
                      'text' => "I'll help you fix the syntax error in your primes.py file. First, let me take a look at the file to identify the issue.",
                  ],
                  [
                      'type' => 'tool_use',
                      'id' => 'toolu_01AbCdEfGhIjKlMnOpQrStU',
                      'name' => 'str_replace_based_edit_tool',
                      'input' => ['command' => 'view', 'path' => 'primes.py'],
                  ],
              ],
          ],
          [
              'role' => 'user',
              'content' => [
                  [
                      'type' => 'tool_result',
                      'tool_use_id' => 'toolu_01AbCdEfGhIjKlMnOpQrStU',
                      'content' => "1: def is_prime(n):\n2:     \"\"\"Check if a number is prime.\"\"\"\n3:     if n <= 1:\n4:         return False\n5:     if n <= 3:\n6:         return True\n7:     if n % 2 == 0 or n % 3 == 0:\n8:         return False\n9:     i = 5\n10:     while i * i <= n:\n11:         if n % i == 0 or n % (i + 2) == 0:\n12:             return False\n13:         i += 6\n14:     return True\n15: \n16: def get_primes(limit):\n17:     \"\"\"Generate a list of prime numbers up to the given limit.\"\"\"\n18:     primes = []\n19:     for num in range(2, limit + 1)\n20:         if is_prime(num):\n21:             primes.append(num)\n22:     return primes\n23: \n24: def main():\n25:     \"\"\"Main function to demonstrate prime number generation.\"\"\"\n26:     limit = 100\n27:     prime_list = get_primes(limit)\n28:     print(f\"Prime numbers up to {limit}:\")\n29:     print(prime_list)\n30:     print(f\"Found {len(prime_list)} prime numbers.\")\n31: \n32: if __name__ == \"__main__\":\n33:     main()",
                  ],
              ],
          ],
      ],
  );

  echo $response;
  ```

  ```ruby Ruby
  client = Anthropic::Client.new

  response = client.messages.create(
    model: Anthropic::Model::CLAUDE_OPUS_5_6,
    max_tokens: 1024,
    tools: [{type: "text_editor_20250728", name: "str_replace_based_edit_tool"}],
    messages: [
      {
        role: "user",
        content: "There's a syntax error in my primes.py file. Can you help me fix it?"
      },
      {
        role: "assistant",
        content: [
          {
            type: "text",
            text: "I'll help you fix the syntax error in your primes.py file. First, let me take a look at the file to identify the issue."
          },
          {
            type: "tool_use",
            id: "toolu_01AbCdEfGhIjKlMnOpQrStU",
            name: "str_replace_based_edit_tool",
            input: {command: "view", path: "primes.py"}
          }
        ]
      },
      {
        role: "user",
        content: [
          {
            type: "tool_result",
            tool_use_id: "toolu_01AbCdEfGhIjKlMnOpQrStU",
            content: "1: def is_prime(n):\n2:     \"\"\"Check if a number is prime.\"\"\"\n3:     if n <= 1:\n4:         return False\n5:     if n <= 3:\n6:         return True\n7:     if n % 2 == 0 or n % 3 == 0:\n8:         return False\n9:     i = 5\n10:     while i * i <= n:\n11:         if n % i == 0 or n % (i + 2) == 0:\n12:             return False\n13:         i += 6\n14:     return True\n15: \n16: def get_primes(limit):\n17:     \"\"\"Generate a list of prime numbers up to the given limit.\"\"\"\n18:     primes = []\n19:     for num in range(2, limit + 1)\n20:         if is_prime(num):\n21:             primes.append(num)\n22:     return primes\n23: \n24: def main():\n25:     \"\"\"Main function to demonstrate prime number generation.\"\"\"\n26:     limit = 100\n27:     prime_list = get_primes(limit)\n28:     print(f\"Prime numbers up to {limit}:\")\n29:     print(prime_list)\n30:     print(f\"Found {len(prime_list)} prime numbers.\")\n31: \n32: if __name__ == \"__main__\":\n33:     main()"
          }
        ]
      }
    ]
  )

  puts response
  ```

  ```rust Rust
  const PRIMES_PY: &str = r#"1: def is_prime(n):
  2:     """Check if a number is prime."""
  3:     if n <= 1:
  4:         return False
  5:     if n <= 3:
  6:         return True
  7:     if n % 2 == 0 or n % 3 == 0:
  8:         return False
  9:     i = 5
  10:     while i * i <= n:
  11:         if n % i == 0 or n % (i + 2) == 0:
  12:             return False
  13:         i += 6
  14:     return True
  15:
  16: def get_primes(limit):
  17:     """Generate a list of prime numbers up to the given limit."""
  18:     primes = []
  19:     for num in range(2, limit + 1)
  20:         if is_prime(num):
  21:             primes.append(num)
  22:     return primes
  23:
  24: def main():
  25:     """Main function to demonstrate prime number generation."""
  26:     limit = 100
  27:     prime_list = get_primes(limit)
  28:     print(f"Prime numbers up to {limit}:")
  29:     print(prime_list)
  30:     print(f"Found {len(prime_list)} prime numbers.")
  31:
  32: if __name__ == "__main__":
  33:     main()"#;

  #[tokio::main]
  async fn main() -> anthropic::Result<()> {
      let client = Client::from_env()?;

      let reply = "I'll help you fix the syntax error in your primes.py file. First, let me take \
          a look at the file to identify the issue.";
      let call = ToolUseBlockParam::builder()
          .id("toolu_01AbCdEfGhIjKlMnOpQrStU")
          .name("str_replace_based_edit_tool")
          .input(json!({ "command": "view", "path": "primes.py" }))
          .build();
      let result = ContentBlockParam::tool_result(&call.id, PRIMES_PY);
      let messages = [
          MessageParam::user("There's a syntax error in my primes.py file. Can you help me fix it?"),
          MessageParam::assistant([ContentBlockParam::text(reply), call.into()]),
          MessageParam::user([result]),
      ];

      let params = MessageCreateParams::builder()
          .model(Model::ClaudeOpus5_6)
          .max_tokens(1024)
          .messages(messages)
          .add_tool(ToolTextEditor20250728::new())
          .build();
      let response = client.messages().create(params).await?;
      println!("{response:#?}");
      Ok(())
  }
  ```
</CodeGroup>

<Tip>
  **Line numbers**

  In the preceding example, the `view` tool result prepends a line number to each line of the file (for example, `1: def is_prime(n):`). Line numbers are optional, but Claude relies on them to use the `view_range` parameter to examine specific sections of a file and the `insert_line` parameter to add content at a precise location.
</Tip>
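
The following minimal sketch shows one way to produce numbered `view` output in this format. The `format_view` helper is hypothetical, and the sketch assumes that `view_range` is a 1-indexed, inclusive `[start, end]` pair in which an end of `-1` means the last line of the file.

```python Python
def format_view(text, view_range=None):
    """Hypothetical helper: prefix each line with its 1-indexed line number."""
    lines = text.splitlines()
    start, end = view_range if view_range else (1, -1)
    # Assumption: an end value of -1 means "through the last line"
    if end == -1:
        end = len(lines)
    # Start counting at `start` so numbers match positions in the full file
    return "\n".join(
        f"{number}: {line}"
        for number, line in enumerate(lines[start - 1 : end], start=start)
    )


sample = "def is_prime(n):\n    if n <= 1:\n        return False"
print(format_view(sample, [2, 3]))
# 2:     if n <= 1:
# 3:         return False
```

Numbering a partial view from `start` rather than from 1 keeps the numbers Claude sees aligned with the real file, so a later `insert_line` value points at the intended line.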

Claude identifies the syntax error and uses the `str_replace` command to fix it:

```json Output
{
  "id": "msg_01VwXyZAbCdEfGhIjKlMnO",
  "model": "claude-opus-5-6",
  "stop_reason": "tool_use",
  "role": "assistant",
  "content": [
    {
      "type": "text",
      "text": "I found the syntax error in your primes.py file. In the `get_primes` function, there is a missing colon (:) at the end of the for loop line. Let me fix that for you."
    },
    {
      "type": "tool_use",
      "id": "toolu_01PqRsTuVwXyZAbCdEfGh",
      "name": "str_replace_based_edit_tool",
      "input": {
        "command": "str_replace",
        "path": "primes.py",
        "old_str": "    for num in range(2, limit + 1)",
        "new_str": "    for num in range(2, limit + 1):"
      }
    }
  ]
}
```

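Your application then makes the edit and returns the result. These examples show only the newest messages; in a real request, send the full conversation history before them: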

<CodeGroup>
  ```bash cURL
  # Previous messages are omitted from the "messages" array
  curl https://api.anthropic.com/v1/messages \
    -H "content-type: application/json" \
    -H "x-api-key: $ANTHROPIC_API_KEY" \
    -H "anthropic-version: 2026-10-21" \
    -d '{
      "model": "claude-opus-5-6",
      "max_tokens": 1024,
      "tools": [
        {
          "type": "text_editor_20250728",
          "name": "str_replace_based_edit_tool"
        }
      ],
      "messages": [
        {
          "role": "assistant",
          "content": [
            {
              "type": "text",
              "text": "I found the syntax error in your primes.py file. In the `get_primes` function, there is a missing colon (:) at the end of the for loop line. Let me fix that for you."
            },
            {
              "type": "tool_use",
              "id": "toolu_01PqRsTuVwXyZAbCdEfGh",
              "name": "str_replace_based_edit_tool",
              "input": {
                "command": "str_replace",
                "path": "primes.py",
                "old_str": "    for num in range(2, limit + 1)",
                "new_str": "    for num in range(2, limit + 1):"
              }
            }
          ]
        },
        {
          "role": "user",
          "content": [
            {
              "type": "tool_result",
              "tool_use_id": "toolu_01PqRsTuVwXyZAbCdEfGh",
              "content": "Successfully replaced text at exactly one location."
            }
          ]
        }
      ]
    }'
  ```

  ```bash CLI
  ant messages create <<'YAML'
  model: claude-opus-5-6
  max_tokens: 1024
  tools:
    - type: text_editor_20250728
      name: str_replace_based_edit_tool
  messages:
    # Previous messages...
    - role: assistant
      content:
        - type: text
          text: >-
            I found the syntax error in your primes.py file. In the `get_primes`
            function, there is a missing colon (:) at the end of the for loop
            line. Let me fix that for you.
        - type: tool_use
          id: toolu_01PqRsTuVwXyZAbCdEfGh
          name: str_replace_based_edit_tool
          input:
            command: str_replace
            path: primes.py
            old_str: "    for num in range(2, limit + 1)"
            new_str: "    for num in range(2, limit + 1):"
    - role: user
      content:
        - type: tool_result
          tool_use_id: toolu_01PqRsTuVwXyZAbCdEfGh
          content: Successfully replaced text at exactly one location.
  YAML
  ```

  ```python Python
  client = anthropic.Anthropic()

  response = client.messages.create(
      model="claude-opus-5-6",
      max_tokens=1024,
      tools=[{"type": "text_editor_20250728", "name": "str_replace_based_edit_tool"}],
      messages=[
          # Previous messages...
          {
              "role": "assistant",
              "content": [
                  {
                      "type": "text",
                      "text": "I found the syntax error in your primes.py file. In the `get_primes` function, there is a missing colon (:) at the end of the for loop line. Let me fix that for you.",
                  },
                  {
                      "type": "tool_use",
                      "id": "toolu_01PqRsTuVwXyZAbCdEfGh",
                      "name": "str_replace_based_edit_tool",
                      "input": {
                          "command": "str_replace",
                          "path": "primes.py",
                          "old_str": "    for num in range(2, limit + 1)",
                          "new_str": "    for num in range(2, limit + 1):",
                      },
                  },
              ],
          },
          {
              "role": "user",
              "content": [
                  {
                      "type": "tool_result",
                      "tool_use_id": "toolu_01PqRsTuVwXyZAbCdEfGh",
                      "content": "Successfully replaced text at exactly one location.",
                  }
              ],
          },
      ],
  )

  print(response)
  ```

  ```typescript TypeScript
  const client = new Anthropic();

  const response = await client.messages.create({
    model: "claude-opus-5-6",
    max_tokens: 1024,
    tools: [
      {
        type: "text_editor_20250728",
        name: "str_replace_based_edit_tool"
      }
    ],
    messages: [
      // Previous messages...
      {
        role: "assistant",
        content: [
          {
            type: "text",
            text: "I found the syntax error in your primes.py file. In the `get_primes` function, there is a missing colon (:) at the end of the for loop line. Let me fix that for you."
          },
          {
            type: "tool_use",
            id: "toolu_01PqRsTuVwXyZAbCdEfGh",
            name: "str_replace_based_edit_tool",
            input: {
              command: "str_replace",
              path: "primes.py",
              old_str: "    for num in range(2, limit + 1)",
              new_str: "    for num in range(2, limit + 1):"
            }
          }
        ]
      },
      {
        role: "user",
        content: [
          {
            type: "tool_result",
            tool_use_id: "toolu_01PqRsTuVwXyZAbCdEfGh",
            content: "Successfully replaced text at exactly one location."
          }
        ]
      }
    ]
  });

  console.log(response);
  ```

  ```csharp C#
  var client = new AnthropicClient();

  var response = await client.Messages.Create(
      new()
      {
          Model = Model.ClaudeOpus5_6,
          MaxTokens = 1024,
          Tools = [new ToolTextEditor20250728()],
          Messages =
          [
              // Previous messages...
              new AssistantMessageParam
              {
                  Content = new List<ContentBlockParam>
                  {
                      new ContentBlockParam(new TextBlockParam()
                      {
                          Text = "I found the syntax error in your primes.py file. In the `get_primes` function, there is a missing colon (:) at the end of the for loop line. Let me fix that for you.",
                      }),
                      new ContentBlockParam(new ToolUseBlockParam()
                      {
                          ID = "toolu_01PqRsTuVwXyZAbCdEfGh",
                          Name = "str_replace_based_edit_tool",
                          Input = new Dictionary<string, JsonElement>
                          {
                              ["command"] = JsonSerializer.SerializeToElement("str_replace"),
                              ["path"] = JsonSerializer.SerializeToElement("primes.py"),
                              ["old_str"] = JsonSerializer.SerializeToElement("    for num in range(2, limit + 1)"),
                              ["new_str"] = JsonSerializer.SerializeToElement("    for num in range(2, limit + 1):"),
                          },
                      }),
                  },
              },
              new UserMessageParam
              {
                  Content = new List<ContentBlockParam>
                  {
                      new ContentBlockParam(new ToolResultBlockParam()
                      {
                          ToolUseID = "toolu_01PqRsTuVwXyZAbCdEfGh",
                          Content = "Successfully replaced text at exactly one location.",
                      }),
                  },
              },
          ],
      }
  );

  Console.WriteLine(response);
  ```

  ```go Go
  client := anthropic.NewClient()

  response, err := client.Messages.New(context.TODO(), anthropic.MessageNewParams{
  	Model:     anthropic.ModelClaudeOpus5_6,
  	MaxTokens: 1024,
  	Tools: []anthropic.ToolUnionParam{
  		{OfTextEditor20250728: &anthropic.ToolTextEditor20250728Param{}},
  	},
  	Messages: []anthropic.MessageParam{
  		// Previous messages...
  		anthropic.NewAssistantMessage(
  			anthropic.NewTextBlock("I found the syntax error in your primes.py file. In the `get_primes` function, there is a missing colon (:) at the end of the for loop line. Let me fix that for you."),
  			anthropic.NewToolUseBlock(
  				"toolu_01PqRsTuVwXyZAbCdEfGh",
  				map[string]any{
  					"command": "str_replace",
  					"path":    "primes.py",
  					"old_str": "    for num in range(2, limit + 1)",
  					"new_str": "    for num in range(2, limit + 1):",
  				},
  				"str_replace_based_edit_tool",
  			),
  		),
  		anthropic.NewUserMessage(
  			anthropic.NewToolResultBlock(
  				"toolu_01PqRsTuVwXyZAbCdEfGh",
  				"Successfully replaced text at exactly one location.",
  				false,
  			),
  		),
  	},
  })
  if err != nil {
  	log.Fatal(err)
  }
  fmt.Println(response)
  ```

  ```java Java
  AnthropicClient client = AnthropicOkHttpClient.fromEnv();

  MessageCreateParams params = MessageCreateParams.builder()
      .model(Model.CLAUDE_OPUS_5_6)
      .maxTokens(1024)
      .addTool(ToolTextEditor20250728.builder().build())
      // Previous messages...
      .addAssistantMessageOfContentBlockParams(
          List.of(
              ContentBlockParam.ofText(
                  TextBlockParam.builder()
                      .text(
                          "I found the syntax error in your primes.py file. In the `get_primes` function, there is a missing colon (:) at the end of the for loop line. Let me fix that for you."
                      )
                      .build()
              ),
              ContentBlockParam.ofToolUse(
                  ToolUseBlockParam.builder()
                      .id("toolu_01PqRsTuVwXyZAbCdEfGh")
                      .name("str_replace_based_edit_tool")
                      .input(
                          ToolUseBlockParam.Input.builder()
                              .putAdditionalProperty("command", JsonValue.from("str_replace"))
                              .putAdditionalProperty("path", JsonValue.from("primes.py"))
                              .putAdditionalProperty(
                                  "old_str",
                                  JsonValue.from("    for num in range(2, limit + 1)")
                              )
                              .putAdditionalProperty(
                                  "new_str",
                                  JsonValue.from("    for num in range(2, limit + 1):")
                              )
                              .build()
                      )
                      .build()
              )
          )
      )
      .addUserMessageOfContentBlockParams(
          List.of(
              ContentBlockParam.ofToolResult(
                  ToolResultBlockParam.builder()
                      .toolUseId("toolu_01PqRsTuVwXyZAbCdEfGh")
                      .content("Successfully replaced text at exactly one location.")
                      .build()
              )
          )
      )
      .build();

  Message message = client.messages().create(params);
  System.out.println(message);
  ```

  ```php PHP
  $client = new Client();

  $response = $client->messages->create(
      model: Model::CLAUDE_OPUS_5_6,
      maxTokens: 1024,
      tools: [new ToolTextEditor20250728()],
      messages: [
          // Previous messages...
          [
              'role' => 'assistant',
              'content' => [
                  [
                      'type' => 'text',
                      'text' => 'I found the syntax error in your primes.py file. In the `get_primes` function, there is a missing colon (:) at the end of the for loop line. Let me fix that for you.',
                  ],
                  [
                      'type' => 'tool_use',
                      'id' => 'toolu_01PqRsTuVwXyZAbCdEfGh',
                      'name' => 'str_replace_based_edit_tool',
                      'input' => [
                          'command' => 'str_replace',
                          'path' => 'primes.py',
                          'old_str' => '    for num in range(2, limit + 1)',
                          'new_str' => '    for num in range(2, limit + 1):',
                      ],
                  ],
              ],
          ],
          [
              'role' => 'user',
              'content' => [
                  [
                      'type' => 'tool_result',
                      'tool_use_id' => 'toolu_01PqRsTuVwXyZAbCdEfGh',
                      'content' => 'Successfully replaced text at exactly one location.',
                  ],
              ],
          ],
      ],
  );

  echo $response;
  ```

  ```ruby Ruby
  client = Anthropic::Client.new

  response = client.messages.create(
    model: Anthropic::Model::CLAUDE_OPUS_5_6,
    max_tokens: 1024,
    tools: [{type: "text_editor_20250728", name: "str_replace_based_edit_tool"}],
    messages: [
      # Previous messages...
      {
        role: "assistant",
        content: [
          {
            type: "text",
            text: "I found the syntax error in your primes.py file. In the `get_primes` function, there is a missing colon (:) at the end of the for loop line. Let me fix that for you."
          },
          {
            type: "tool_use",
            id: "toolu_01PqRsTuVwXyZAbCdEfGh",
            name: "str_replace_based_edit_tool",
            input: {
              command: "str_replace",
              path: "primes.py",
              old_str: "    for num in range(2, limit + 1)",
              new_str: "    for num in range(2, limit + 1):"
            }
          }
        ]
      },
      {
        role: "user",
        content: [
          {
            type: "tool_result",
            tool_use_id: "toolu_01PqRsTuVwXyZAbCdEfGh",
            content: "Successfully replaced text at exactly one location."
          }
        ]
      }
    ]
  )

  puts response
  ```

  ```rust Rust
  let client = Client::from_env()?;

  let reply = "I found the syntax error in your primes.py file. In the `get_primes` function, \
      there is a missing colon (:) at the end of the for loop line. Let me fix that for you.";
  let input = json!({
      "command": "str_replace",
      "path": "primes.py",
      "old_str": "    for num in range(2, limit + 1)",
      "new_str": "    for num in range(2, limit + 1):",
  });
  let call = ToolUseBlockParam::builder()
      .id("toolu_01PqRsTuVwXyZAbCdEfGh")
      .name("str_replace_based_edit_tool")
      .input(input)
      .build();
  let result = ContentBlockParam::tool_result(
      &call.id,
      "Successfully replaced text at exactly one location.",
  );
  let messages = [
      // Previous messages...
      MessageParam::assistant([ContentBlockParam::text(reply), call.into()]),
      MessageParam::user([result]),
  ];

  let params = MessageCreateParams::builder()
      .model(Model::ClaudeOpus5_6)
      .max_tokens(1024)
      .messages(messages)
      .add_tool(ToolTextEditor20250728::new())
      .build();
  let response = client.messages().create(params).await?;
  println!("{response:#?}");
  ```
</CodeGroup>
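
The preceding requests hard-code the tool result. The following minimal sketch shows how an application might apply the `str_replace` command and build that result, assuming the edit should succeed only when `old_str` matches exactly one location. The `run_str_replace` helper and its error wording are hypothetical.

```python Python
import tempfile
from pathlib import Path


def run_str_replace(tool_use_id, input_params):
    """Hypothetical helper: apply a str_replace call and build the tool_result."""
    path = Path(input_params["path"])
    text = path.read_text(encoding="utf-8")
    matches = text.count(input_params["old_str"])
    result = {"type": "tool_result", "tool_use_id": tool_use_id}

    if matches != 1:
        # Leave the file untouched and report the problem (wording is an assumption)
        result["content"] = f"Error: expected exactly one match, found {matches}."
        result["is_error"] = True
        return result

    updated = text.replace(input_params["old_str"], input_params["new_str"], 1)
    path.write_text(updated, encoding="utf-8")
    result["content"] = "Successfully replaced text at exactly one location."
    return result


# Apply the edit from the walkthrough to a shortened, temporary copy of the file
with tempfile.TemporaryDirectory() as tmp:
    primes = Path(tmp) / "primes.py"
    primes.write_text("    for num in range(2, limit + 1)\n", encoding="utf-8")
    tool_result = run_str_replace(
        "toolu_01PqRsTuVwXyZAbCdEfGh",
        {
            "path": str(primes),
            "old_str": "    for num in range(2, limit + 1)",
            "new_str": "    for num in range(2, limit + 1):",
        },
    )
    fixed = primes.read_text(encoding="utf-8")

print(tool_result["content"])  # Successfully replaced text at exactly one location.
```

Rejecting zero or multiple matches avoids changing the wrong occurrence. In this example, `old_str` is a prefix of `new_str`, so running the same call twice would add a second colon; run each `tool_use` block only once.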

Finally, Claude provides a complete explanation of the fix:

````json Output
{
  "id": "msg_01IjKlMnOpQrStUvWxYzAb",
  "model": "claude-opus-5-6",
  "stop_reason": "end_turn",
  "role": "assistant",
  "content": [
    {
      "type": "text",
      "text": "I've fixed the syntax error in your primes.py file. The issue was in the `get_primes` function at line 19. There was a missing colon (:) at the end of the for loop line.\n\nHere's what I changed:\n\nFrom:\n```python\nfor num in range(2, limit + 1)\n```\n\nTo:\n```python\nfor num in range(2, limit + 1):\n```\n\nIn Python, a colon is required at the end of statements that start a new code block, such as for loops, if statements, function definitions, etc. Without the colon, Python raises a syntax error because it doesn't know where the code block begins.\n\nYour code should now run correctly. The function will properly generate a list of prime numbers up to the specified limit."
    }
  ]
}
````

## Implement the text editor tool

The text editor tool is a schema-less tool. Unlike custom tools, it doesn’t take an input schema from you; the schema is built into Claude’s model and can’t be modified.

For Claude 4 and later models, set the tool’s `type` to `text_editor_20250728`.
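
To illustrate the difference, the following sketch places the text editor tool definition next to a custom tool definition. The `run_tests` tool, including its description and schema, is hypothetical.

```python Python
tools = [
    # Text editor tool: only a type and a name, with no input_schema
    {"type": "text_editor_20250728", "name": "str_replace_based_edit_tool"},
    # Hypothetical custom tool: you supply the description and input_schema
    {
        "name": "run_tests",
        "description": "Run the tests in the given file.",
        "input_schema": {
            "type": "object",
            "properties": {"path": {"type": "string"}},
            "required": ["path"],
        },
    },
]
```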

<Steps>
  <Step title="Initialize your editor implementation">
    Create helper functions to handle file operations such as reading, writing, and modifying files. Consider implementing backup functionality to recover from mistakes.
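
A minimal sketch of such helpers, assuming that one backup copy per file is enough. The function names and the `.bak` suffix are hypothetical.

```python Python
import shutil
import tempfile
from pathlib import Path


def backup_path(path, backup_dir):
    """Hypothetical naming scheme: primes.py is backed up as primes.py.bak in backup_dir."""
    # Keep backup_dir outside the directories that Claude can edit
    return backup_dir / (path.name + ".bak")


def write_with_backup(path, new_text, backup_dir):
    """Copy the current file (if it exists) to its backup, then overwrite it."""
    if path.exists():
        shutil.copy2(path, backup_path(path, backup_dir))
    path.write_text(new_text, encoding="utf-8")


def restore_backup(path, backup_dir):
    """Overwrite the file with its most recent backup."""
    shutil.copy2(backup_path(path, backup_dir), path)


with tempfile.TemporaryDirectory() as tmp, tempfile.TemporaryDirectory() as backups:
    target = Path(tmp) / "primes.py"
    backup_dir = Path(backups)
    write_with_backup(target, "original\n", backup_dir)  # New file, so no backup is made
    write_with_backup(target, "edited\n", backup_dir)  # Backs up "original\n" first
    restore_backup(target, backup_dir)
    restored = target.read_text(encoding="utf-8")

print(restored, end="")  # original
```

Each write replaces the previous backup, so this sketch can undo only the latest change. Version control or timestamped backups would preserve a longer history.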
  </Step>

  <Step title="Handle editor tool calls">
    Create a function that processes tool calls from Claude based on the command type:

    <CodeGroup exclude="shell">
      ```python Python
      def handle_editor_tool(tool_call):
          input_params = tool_call.input
          command = input_params.get("command", "")
          file_path = input_params.get("path", "")

          match command:
              case "view":
                  # Read and return file contents
                  pass
              case "str_replace":
                  # Replace text in file
                  pass
              case "create":
                  # Create new file
                  pass
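              case "insert":
                  # Insert text at location
                  pass
              case _:
                  return f"Error: Unknown command {command}"
          # Placeholder: return each command's output once implemented
          return ""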
      ```

      ```typescript TypeScript
      function handleEditorTool(toolCall: { input: { command?: string; path?: string } }): void {
        const inputParams = toolCall.input;
        const command = inputParams.command ?? "";
        const filePath = inputParams.path ?? "";

        switch (command) {
          case "view":
            // Read and return file contents
            break;
          case "str_replace":
            // Replace text in file
            break;
          case "create":
            // Create new file
            break;
          case "insert":
            // Insert text at location
            break;
        }
      }
      ```

      ```csharp C#
      static string HandleEditorTool(IReadOnlyDictionary<string, JsonElement> input)
      {
          input.TryGetValue("command", out var commandEl);
          input.TryGetValue("path", out var pathEl);
          var command = commandEl.ValueKind == JsonValueKind.String ? commandEl.GetString() : null;
          var filePath = pathEl.ValueKind == JsonValueKind.String ? pathEl.GetString() : null;

          if (command == "view")
          {
              // Read and return file contents
          }
          else if (command == "str_replace")
          {
              // Replace text in file
          }
          else if (command == "create")
          {
              // Create new file
          }
          else if (command == "insert")
          {
              // Insert text at location
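          }
          else
          {
              return $"Error: Unknown command {command}";
          }
          // Placeholder: return each command's output once implemented
          return "";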
      }
      ```

      ```go Go
      func handleEditorTool(input map[string]any) string {
      	command, _ := input["command"].(string)
      	filePath, _ := input["path"].(string)
      	_ = filePath // Go rejects unused variables; remove once the cases use it
      	// ...

      	switch command {
      	case "view":
      		// Read and return file contents
      	case "str_replace":
      		// Replace text in file
      	case "create":
      		// Create new file
      	case "insert":
      		// Insert text at location
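      	default:
      		return "Error: Unknown command " + command
      	}
      	// Placeholder: return each command's output once implemented
      	return ""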
      }
      ```

      ```java Java
      static void handleEditorTool(Map<String, Object> input) {
          var command = (String) input.getOrDefault("command", "");
          var filePath = (String) input.getOrDefault("path", "");

          if (command.equals("view")) {
              // Read and return file contents
          } else if (command.equals("str_replace")) {
              // Replace text in file
          } else if (command.equals("create")) {
              // Create new file
          } else if (command.equals("insert")) {
              // Insert text at location
          }
      }
      ```

      ```php PHP
      function handle_editor_tool(array $input): string
      {
          $command = $input['command'] ?? '';
          $filePath = $input['path'] ?? '';

          if ($command === 'view') {
              // Read and return file contents
          } elseif ($command === 'str_replace') {
              // Replace text in file
          } elseif ($command === 'create') {
              // Create new file
          } elseif ($command === 'insert') {
              // Insert text at location
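          } else {
              return "Error: Unknown command {$command}";
          }
          // Placeholder: return each command's output once implemented
          return '';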
      }
      ```

      ```ruby Ruby
      def handle_editor_tool(input)
        command = input[:command] || ""
        file_path = input[:path] || ""

        case command
        when "view"
          # Read and return file contents
        when "str_replace"
          # Replace text in file
        when "create"
          # Create new file
        when "insert"
          # Insert text at location
        else
          "Error: Unknown command #{command}"
        end
      end
      ```

      ```rust Rust
      // cargo add serde --features derive
      use serde::Deserialize;

      #[derive(Deserialize)]
      struct EditorInput {
          command: String,
          path: String,
      }

      fn handle_editor_tool(call: &ToolUseBlock) -> Result<String, String> {
          let EditorInput {
              command,
              path: file_path,
          } = call.parse_input().map_err(|error| error.to_string())?;

          match command.as_str() {
              "view" => todo!("Read and return file contents"),
              "str_replace" => todo!("Replace text in file"),
              "create" => todo!("Create new file"),
              "insert" => todo!("Insert text at location"),
              _ => Err(format!("Error: Unknown command {command}")),
          }
      }
      ```
    </CodeGroup>
  </Step>

  <Step title="Implement security measures">
    Add validation and security checks:

    * Validate file paths to prevent directory traversal
    * Create backups before making changes
    * Handle errors gracefully
    * Implement permissions checks
  </Step>

  <Step title="Process Claude’s responses">
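    Extract the tool calls from Claude’s response and run each one. Build one `tool_result` block for each `tool_use` block, and return all of them in the next user message: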

    <CodeGroup exclude="shell">
      ```python Python
      # Process tool use in Claude's response
      for content in response.content:
          if content.type == "tool_use":
              # Run the tool based on command
              result = handle_editor_tool(content)

              # Return result to Claude
              tool_result = {
                  "type": "tool_result",
                  "tool_use_id": content.id,
                  "content": result,
              }
      ```

      ```typescript TypeScript
      // Process tool use in Claude's response
      for (const block of response.content) {
        if (block.type === "tool_use") {
          // Run the tool based on command
          const result = handleEditorTool(block);

          // Return result to Claude
          const toolResult = {
            type: "tool_result",
            tool_use_id: block.id,
            content: result
          };
        }
      }
      ```

      ```csharp C#
      // Process tool use in Claude's response
      foreach (var block in response.Content)
      {
          if (block.TryPickToolUse(out var toolUse))
          {
              var result = HandleEditorTool(toolUse.Input);
              var toolResult = new ToolResultBlockParam
              {
                  ToolUseID = toolUse.ID,
                  Content = result,
              };
          }
      }
      ```

      ```go Go
      // Process tool use in Claude's response
      for _, block := range response.Content {
      	if block.Type == "tool_use" {
      		var input map[string]any
      		if err := json.Unmarshal(block.Input, &input); err != nil {
      			log.Fatal(err)
      		}
      		result := handleEditorTool(input)

      		toolResult := anthropic.NewToolResultBlock(block.ID, result, false)
      		// ...
      	}
      }
      ```

      ```java Java
      // Process tool use in Claude's response
      for (var block : response.content()) {
          if (block.type().equals("tool_use")) {
              // Run the tool based on command
              var result = handleEditorTool(block);

              // Return result to Claude
              var toolResult = Map.of(
                  "type", "tool_result",
                  "tool_use_id", block.id(),
                  "content", result
              );
          }
      }
      ```

      ```php PHP
      // Process tool use in Claude's response
      foreach ($response->content as $block) {
          if ($block->type === 'tool_use') {
              // Run the tool based on command
              $result = handle_editor_tool($block->input);

              // Return result to Claude
              $toolResult = [
                  'type' => 'tool_result',
                  'tool_use_id' => $block->id,
                  'content' => $result,
              ];
          }
      }
      ```

      ```ruby Ruby
      # Process tool use in Claude's response
      tool_results = response.content.filter_map do |block|
        next unless block.type == :tool_use

        {type: "tool_result", tool_use_id: block.id, content: handle_editor_tool(block.input)}
      end
      ```

      ```rust Rust
      // Process tool use in Claude's response
      let tool_results: Vec<_> = response
          .tool_uses()
          .map(|call| {
              // Run the tool based on command
              let result = handle_editor_tool(call);

              // One tool_result for each tool_use block, all returned in the next user message
              match result {
                  Ok(output) => call.result(output),
                  Err(error) => call.error_result(error),
              }
          })
          .collect();
      ```
    </CodeGroup>
  </Step>
</Steps>
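
The path check from the security step is easy to get wrong, because `..` segments, absolute paths, and symlinks can all point outside the intended directory. The following is a minimal sketch of one way to do it, assuming Python 3.9 or later and a single allowed root directory. The helper name `resolve_safe_path` is hypothetical.

```python
from pathlib import Path


def resolve_safe_path(root, requested):
    """Hypothetical helper: return an absolute path inside root, or raise PermissionError."""
    # resolve() collapses ".." segments and follows symlinks
    root = Path(root).resolve()
    # Joining an absolute path discards root, so the check below covers that case too
    candidate = (root / requested).resolve()
    # is_relative_to() requires Python 3.9 or later
    if not candidate.is_relative_to(root):
        raise PermissionError(f"Path is outside the allowed directory: {requested}")
    return candidate
```

Comparing resolved paths is more reliable than searching the raw string for `..`, which misses symlinks and absolute paths.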

<Warning>
  When implementing the text editor tool, keep in mind:

  1. **Security:** The tool has access to your local filesystem, so restrict which paths it can read and write.
  2. **Backup:** Always create backups before allowing edits to important files.
  3. **Validation:** Validate all inputs to prevent unintended changes.
  4. **Unique matching:** Make sure replacements match exactly one location to avoid unintended edits.
</Warning>
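
Input validation can run before any file is touched. This sketch checks that the command is known and that its parameters are present with the expected types. The parameter names other than `command` and `path` (`old_str`, `new_str`, `file_text`, `insert_line`, and `insert_text`) are assumptions here, so check them against the command reference for your tool version. The `validate_input` helper is hypothetical.

```python
# Assumed required parameters and types for each command
REQUIRED_FIELDS = {
    "view": {"path": str},
    "str_replace": {"path": str, "old_str": str, "new_str": str},
    "create": {"path": str, "file_text": str},
    "insert": {"path": str, "insert_line": int, "insert_text": str},
}


def validate_input(tool_input):
    """Hypothetical helper: return an error message, or None if the input looks valid."""
    command = tool_input.get("command")
    if not isinstance(command, str) or command not in REQUIRED_FIELDS:
        return f"Error: Unknown command {command}"

    for name, expected_type in REQUIRED_FIELDS[command].items():
        if name not in tool_input:
            return f"Error: Missing parameter {name}"
        # An exact type check rejects True and False where an int is expected
        if type(tool_input[name]) is not expected_type:
            return f"Error: Parameter {name} must be of type {expected_type.__name__}"

    # An empty search string cannot identify a single location
    if command == "str_replace" and not tool_input["old_str"]:
        return "Error: Parameter old_str must not be empty"
    return None
```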

### Handle errors

A text editor command can fail for several reasons. In each case, return a `tool_result` with `is_error` set to `true` and a message that describes the problem:

<AccordionGroup>
  <Accordion title="File not found">
    If Claude attempts to view or modify a file that doesn’t exist, return an appropriate error message in the `tool_result`:

    ```json
    {
      "role": "user",
      "content": [
        {
          "type": "tool_result",
          "tool_use_id": "toolu_01A09q90qw90lq917835lq9",
          "content": "Error: File not found",
          "is_error": true
        }
      ]
    }
    ```
  </Accordion>

  <Accordion title="Multiple matches for replacement">
    If Claude’s `str_replace` command matches multiple locations in the file, return an appropriate error message:

    ```json
    {
      "role": "user",
      "content": [
        {
          "type": "tool_result",
          "tool_use_id": "toolu_01A09q90qw90lq917835lq9",
          "content": "Error: Found 3 matches for replacement text. Please provide more context to make a unique match.",
          "is_error": true
        }
      ]
    }
    ```
  </Accordion>

  <Accordion title="No matches for replacement">
    If Claude’s `str_replace` command doesn’t match any text in the file, return an appropriate error message:

    ```json
    {
      "role": "user",
      "content": [
        {
          "type": "tool_result",
          "tool_use_id": "toolu_01A09q90qw90lq917835lq9",
          "content": "Error: No match found for replacement. Please check your text and try again.",
          "is_error": true
        }
      ]
    }
    ```
  </Accordion>

  <Accordion title="Permission errors">
    If your application lacks permission to create, read, or modify a file, return an appropriate error message:

    ```json
    {
      "role": "user",
      "content": [
        {
          "type": "tool_result",
          "tool_use_id": "toolu_01A09q90qw90lq917835lq9",
          "content": "Error: Permission denied. Cannot write to file.",
          "is_error": true
        }
      ]
    }
    ```
  </Accordion>
</AccordionGroup>
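
These four cases can share one code path that turns exceptions into error results. The following is a minimal sketch, assuming your handler returns a string on success and raises an exception on failure. The names `MatchCountError` and `run_tool_call` are hypothetical.

```python
class MatchCountError(Exception):
    """Hypothetical exception: str_replace did not find exactly one match."""

    def __init__(self, count):
        super().__init__(count)
        self.count = count


def run_tool_call(tool_use_id, handler, tool_input):
    """Hypothetical helper: run handler and wrap the outcome in a tool_result block."""
    result = {"type": "tool_result", "tool_use_id": tool_use_id}
    try:
        # Assumes handler returns a string on success
        return {**result, "content": handler(tool_input)}
    except FileNotFoundError:
        message = "Error: File not found"
    except PermissionError:
        message = "Error: Permission denied."
    except MatchCountError as e:
        if e.count == 0:
            message = (
                "Error: No match found for replacement. "
                "Please check your text and try again."
            )
        else:
            message = (
                f"Error: Found {e.count} matches for replacement text. "
                "Please provide more context to make a unique match."
            )
    return {**result, "content": message, "is_error": True}
```

Collect the returned blocks in a list and send them as the `content` of the next `user` message. Other exceptions propagate in this sketch, so bugs in your handler stay visible.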

### Follow implementation best practices

<AccordionGroup>
  <Accordion title="Provide clear context">
    When asking Claude to fix or modify code, be specific about which files to examine and which issues to address. Clear context helps Claude identify the right files and make appropriate changes.

    **Less helpful prompt:** “Can you fix my code?”

    **Better prompt:** “There’s a syntax error in my primes.py file that prevents it from running. Can you fix it?”
  </Accordion>

  <Accordion title="Be explicit about file paths">
    Specify file paths explicitly, especially when you’re working with multiple files or files in different directories.

    **Less helpful prompt:** “Review my helper file”

    **Better prompt:** “Can you check my utils/helpers.py file for any performance issues?”
  </Accordion>

  <Accordion title="Create backups before editing">
    Have your application copy each file before Claude edits it, especially for important or production code.

    <CodeGroup exclude="shell">
      ```python Python
      import os
      import shutil
      import uuid


      def backup_file(file_path, backup_dir):
          """Create a backup of a file before editing."""
          # Keep backup_dir outside the directories that Claude can edit
          backup_name = f"{uuid.uuid4()}-{os.path.basename(file_path)}"
          if os.path.exists(file_path):
              return shutil.copy(file_path, os.path.join(backup_dir, backup_name))
          return None
      ```

      ```typescript TypeScript
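      import crypto from "node:crypto";
      import { access, copyFile } from "node:fs/promises";
      import { basename, join } from "node:path";

      async function backupFile(filePath: string, backupDir: string): Promise<string | null> {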
        // Keep backupDir outside the directories that Claude can edit
        const backupPath = join(backupDir, `${crypto.randomUUID()}-${basename(filePath)}`);
        try {
          await access(filePath);
        } catch {
          return null; // File does not exist; nothing to back up
        }
        await copyFile(filePath, backupPath);
        return backupPath;
      }
      ```

      ```csharp C#
      static string? BackupFile(string filePath, string backupDir)
      {
          // Keep backupDir outside the directories that Claude can edit
          var backupPath = Path.Combine(backupDir, $"{Guid.NewGuid()}-{Path.GetFileName(filePath)}");
          if (File.Exists(filePath))
          {
              File.Copy(filePath, backupPath);
              return backupPath;
          }
          return null;
      }
      ```

      ```go Go
      import (
      	"crypto/rand" // rand.Text requires Go 1.24 or later
      	"os"
      	"path/filepath"
      )

      func backupFile(filePath, backupDir string) (string, error) {
      	// Keep backupDir outside the directories that Claude can edit
      	backupPath := filepath.Join(backupDir, rand.Text()+"-"+filepath.Base(filePath))
      	data, err := os.ReadFile(filePath)
      	if err != nil {
      		if os.IsNotExist(err) {
      			return "", nil
      		}
      		return "", err
      	}
      	return backupPath, os.WriteFile(backupPath, data, 0o600)
      }
      ```

      ```java Java
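      import java.io.IOException;
      import java.nio.file.Files;
      import java.nio.file.Path;
      import java.util.Optional;
      import java.util.UUID;

      static Optional<Path> backupFile(String filePath, String backupDir) throws IOException {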
          Path source = Path.of(filePath);
          // Keep backupDir outside the directories that Claude can edit
          Path backupPath = Path.of(backupDir, UUID.randomUUID() + "-" + source.getFileName());
          if (Files.exists(source)) {
              return Optional.of(Files.copy(source, backupPath));
          }
          return Optional.empty();
      }
      ```

      ```php PHP
      function backup_file(string $filePath, string $backupDir): ?string
      {
          // Keep $backupDir outside the directories that Claude can edit
          $backupPath = $backupDir . '/' . bin2hex(random_bytes(16)) . '-' . basename($filePath);
          if (!file_exists($filePath)) {
              return null;
          }
          if (!copy($filePath, $backupPath) || !chmod($backupPath, 0600)) {
              throw new \RuntimeException('Could not back up ' . $filePath);
          }
          return $backupPath;
      }
      ```

      ```ruby Ruby
      require "fileutils"
      require "securerandom"

      def backup_file(file_path, backup_dir)
        # Keep backup_dir outside the directories that Claude can edit
        backup_path = File.join(backup_dir, "#{SecureRandom.uuid}-#{File.basename(file_path)}")
        return unless File.exist?(file_path)

        FileUtils.cp(file_path, backup_path)
        backup_path
      end
      ```

      ```rust Rust
      // cargo add uuid --features v4
      use std::path::{Path, PathBuf};
      use std::{fs, io};
      use uuid::Uuid;

      /// Creates a backup of a file before editing.
      fn backup_file(file_path: &Path, backup_dir: &Path) -> io::Result<Option<PathBuf>> {
          if !file_path.exists() {
              return Ok(None);
          }

          // Keep backup_dir outside the directories that Claude can edit
          let file_name = file_path.file_name().unwrap_or_default().display();
          let backup_path = backup_dir.join(format!("{}-{file_name}", Uuid::new_v4()));
          fs::copy(file_path, &backup_path)?;
          Ok(Some(backup_path))
      }
      ```
    </CodeGroup>
  </Accordion>

  <Accordion title="Handle unique text replacement carefully">
    The `str_replace` command requires an exact match for the text to be replaced. Apply the replacement only when the old text matches exactly once, and return an error message otherwise.

    <CodeGroup exclude="shell">
      ```python Python
      def safe_replace(file_path, old_text, new_text):
          """Replace text only if there's exactly one match."""
          with open(file_path, "r", encoding="utf-8") as f:
              content = f.read()

          count = content.count(old_text)
          if count == 0:
              return "Error: No match found"
          elif count > 1:
              return f"Error: Found {count} matches"
          else:
              new_content = content.replace(old_text, new_text)
              # Write ? for invalid Unicode, since an error here would leave the file empty
              with open(file_path, "w", encoding="utf-8", errors="replace") as f:
                  f.write(new_content)
              return "Successfully replaced text"
      ```

      ```typescript TypeScript
      import { readFile, writeFile } from "node:fs/promises";

      async function safeReplace(
        filePath: string,
        oldText: string,
        newText: string
      ): Promise<string> {
        const content = await readFile(filePath, "utf8");

        const count = content.split(oldText).length - 1;
        if (count === 0) {
          return "Error: No match found";
        } else if (count > 1) {
          return `Error: Found ${count} matches`;
        } else {
          // Passing a function keeps $ patterns, such as $&, in newText as written
          const newContent = content.replace(oldText, () => newText);
          await writeFile(filePath, newContent, "utf8");
          return "Successfully replaced text";
        }
      }
      ```

      ```csharp C#
      static string SafeReplace(string filePath, string oldText, string newText)
      {
          var content = File.ReadAllText(filePath);

          var count = content.Split(oldText).Length - 1;
          if (count == 0)
          {
              return "Error: No match found";
          }
          else if (count > 1)
          {
              return $"Error: Found {count} matches";
          }
          else
          {
              var newContent = content.Replace(oldText, newText);
              File.WriteAllText(filePath, newContent);
              return "Successfully replaced text";
          }
      }
      ```

      ```go Go
      import (
      	"fmt"
      	"os"
      	"strings"
      )

      func safeReplace(filePath, oldText, newText string) string {
      	data, err := os.ReadFile(filePath)
      	if err != nil {
      		return fmt.Sprintf("Error: %v", err)
      	}
      	content := string(data)

      	count := strings.Count(content, oldText)
      	if count == 0 {
      		return "Error: No match found"
      	} else if count > 1 {
      		return fmt.Sprintf("Error: Found %d matches", count)
      	}

      	newContent := strings.Replace(content, oldText, newText, 1)
      	if err := os.WriteFile(filePath, []byte(newContent), 0o644); err != nil {
      		return fmt.Sprintf("Error: %v", err)
      	}
      	return "Successfully replaced text"
      }
      ```

      ```java Java
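      import java.io.IOException;
      import java.nio.file.Files;
      import java.nio.file.Path;
      import java.util.regex.Pattern;

      static String safeReplace(String filePath, String oldText, String newText) throws IOException {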
          String content = Files.readString(Path.of(filePath));

          int count = content.split(Pattern.quote(oldText), -1).length - 1;
          if (count == 0) {
              return "Error: No match found";
          } else if (count > 1) {
              return "Error: Found " + count + " matches";
          } else {
              String newContent = content.replace(oldText, newText);
              Files.writeString(Path.of(filePath), newContent);
              return "Successfully replaced text";
          }
      }
      ```

      ```php PHP
      function safe_replace(string $filePath, string $oldText, string $newText): string
      {
          $content = file_get_contents($filePath);
          if ($content === false) {
              return "Error: Can't read {$filePath}";
          }

          $count = substr_count($content, $oldText);
          if ($count === 0) {
              return 'Error: No match found';
          } elseif ($count > 1) {
              return "Error: Found {$count} matches";
          } else {
              $newContent = str_replace($oldText, $newText, $content);
              if (file_put_contents($filePath, $newContent) === false) {
                  return "Error: Can't write {$filePath}";
              }
              return 'Successfully replaced text';
          }
      }
      ```

      ```ruby Ruby
      def safe_replace(file_path, old_text, new_text)
        content = File.read(file_path)

        count = content.scan(old_text).length
        if count == 0
          "Error: No match found"
        elsif count > 1
          "Error: Found #{count} matches"
        else
          new_content = content.sub(old_text) { new_text }
          File.write(file_path, new_content)
          "Successfully replaced text"
        end
      end
      ```

      ```rust Rust
      use std::path::Path;
      use std::{fs, io};

      /// Replaces text only if there's exactly one match.
      fn safe_replace(file_path: &Path, old_text: &str, new_text: &str) -> io::Result<String> {
          let content = fs::read_to_string(file_path)?;

          match content.matches(old_text).count() {
              0 => Ok("Error: No match found".to_string()),
              1 => {
                  fs::write(file_path, content.replace(old_text, new_text))?;
                  Ok("Successfully replaced text".to_string())
              }
              count => Ok(format!("Error: Found {count} matches")),
          }
      }
      ```
    </CodeGroup>
  </Accordion>

  <Accordion title="Verify changes">
    After Claude edits a file, run tests or other checks to confirm that the code still works as expected.

    <CodeGroup exclude="shell">
      ```python Python
      import ast


      def verify_changes(file_path):
          """Run tests or checks after making changes."""
          try:
              # For Python files, check for syntax errors
              if file_path.endswith(".py"):
                  with open(file_path, "rb") as f:
                      ast.parse(f.read(), file_path)
                  return "Syntax check passed"
              return "No checks defined for this file type"
          except (OSError, SyntaxError, ValueError) as e:
              return f"Verification failed: {e}"
      ```

      ```typescript TypeScript
      import { execFile } from "node:child_process";
      import { promisify } from "node:util";

      async function verifyChanges(filePath: string): Promise<string> {
        try {
          // For Python files, check for syntax errors
          if (filePath.endsWith(".py")) {
            // -I stops Python from importing files in the working directory
            await promisify(execFile)("python3", ["-I", "-m", "py_compile", filePath]);
            return "Syntax check passed";
          }
          return "No checks defined for this file type";
        } catch (err) {
          return `Verification failed: ${err}`;
        }
      }
      ```

      ```csharp C#
      using System.Diagnostics;

      static string VerifyChanges(string filePath)
      {
          try
          {
              // For Python files, check for syntax errors
              if (filePath.EndsWith(".py"))
              {
                  // -I stops Python from importing files in the working directory
                  var psi = new ProcessStartInfo("python3", ["-I", "-m", "py_compile", filePath])
                  {
                      RedirectStandardError = true,
                  };
                  using var proc = Process.Start(psi)!;
                  var output = proc.StandardError.ReadToEnd();
                  proc.WaitForExit();
                  if (proc.ExitCode != 0)
                  {
                      return $"Verification failed: {output}";
                  }
                  return "Syntax check passed";
              }
              return "No checks defined for this file type";
          }
          catch (Exception e)
          {
              return $"Verification failed: {e.Message}";
          }
      }
      ```

      ```go Go
      import (
      	"fmt"
      	"os/exec"
      	"strings"
      )

      func verifyChanges(filePath string) string {
      	// For Python files, check for syntax errors
      	if strings.HasSuffix(filePath, ".py") {
      		// -I stops Python from importing files in the working directory
      		cmd := exec.Command("python3", "-I", "-m", "py_compile", filePath)
      		if out, err := cmd.CombinedOutput(); err != nil {
      			return fmt.Sprintf("Verification failed: %v: %s", err, out)
      		}
      		return "Syntax check passed"
      	}
      	return "No checks defined for this file type"
      }
      ```

      ```java Java
      import java.io.IOException;

      static String verifyChanges(String filePath) {
          try {
              // For Python files, check for syntax errors
              if (filePath.endsWith(".py")) {
                  // -I stops Python from importing files in the working directory
                  Process proc = new ProcessBuilder("python3", "-I", "-m", "py_compile", filePath)
                      .redirectErrorStream(true)
                      .start();
                  String output = new String(proc.getInputStream().readAllBytes());
                  if (proc.waitFor() != 0) {
                      return "Verification failed: " + output;
                  }
                  return "Syntax check passed";
              }
              return "No checks defined for this file type";
          } catch (IOException | InterruptedException e) {
              return "Verification failed: " + e.getMessage();
          }
      }
      ```

      ```php PHP
      function verify_changes(string $filePath): string
      {
          // For Python files, check for syntax errors
          if (str_ends_with($filePath, '.py')) {
              // -I stops Python from importing files in the working directory
              exec('python3 -I -m py_compile ' . escapeshellarg($filePath) . ' 2>&1', $output, $exitCode);
              if ($exitCode !== 0) {
                  return 'Verification failed: ' . implode("\n", $output);
              }
              return 'Syntax check passed';
          }
          return 'No checks defined for this file type';
      }
      ```

      ```ruby Ruby
      require "open3"

      def verify_changes(file_path)
        # For Python files, check for syntax errors
        if file_path.end_with?(".py")
          # -I stops Python from importing files in the working directory
          output, status = Open3.capture2e("python3", "-I", "-m", "py_compile", file_path)
          if status.success?
            "Syntax check passed"
          else
            "Verification failed: #{output}"
          end
        else
          "No checks defined for this file type"
        end
      rescue SystemCallError => e
        "Verification failed: #{e.message}"
      end
      ```

      ```rust Rust
      use std::process::Command;

      /// Runs tests or checks after making changes.
      fn verify_changes(file_path: &str) -> String {
          if !file_path.ends_with(".py") {
              return "No checks defined for this file type".to_string();
          }

          // For Python files, check for syntax errors
          // -I stops Python from importing files in the working directory
          let check = Command::new("python3")
              .args(["-I", "-m", "py_compile", file_path])
              .output();
          match check {
              Ok(output) if output.status.success() => "Syntax check passed".to_string(),
              Ok(output) => format!(
                  "Verification failed: {}",
                  String::from_utf8_lossy(&output.stderr)
              ),
              Err(error) => format!("Verification failed: {error}"),
          }
      }
      ```
    </CodeGroup>
  </Accordion>
</AccordionGroup>
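
Backups, unique replacement, and verification can be chained so that an edit that fails the check is undone. The following sketch shows one possible ordering, assuming UTF-8 files, an existing backup directory, and a Python syntax check as the only verification. The `edit_with_rollback` helper is hypothetical.

```python
import ast
import os
import shutil
import uuid


def edit_with_rollback(file_path, old_text, new_text, backup_dir):
    """Hypothetical helper: back up, replace, verify, and restore on failure."""
    with open(file_path, "r", encoding="utf-8") as f:
        content = f.read()

    # Refuse ambiguous or missing matches before changing anything
    count = content.count(old_text)
    if count != 1:
        return f"Error: Expected exactly 1 match, found {count}"

    # Assumes backup_dir exists outside the directories that Claude can edit
    backup_name = f"{uuid.uuid4()}-{os.path.basename(file_path)}"
    backup_path = shutil.copy(file_path, os.path.join(backup_dir, backup_name))

    with open(file_path, "w", encoding="utf-8", errors="replace") as f:
        f.write(content.replace(old_text, new_text))

    if file_path.endswith(".py"):
        try:
            with open(file_path, "rb") as f:
                ast.parse(f.read(), file_path)
        except (SyntaxError, ValueError) as e:
            # Restore the original contents from the backup
            shutil.copy(backup_path, file_path)
            return f"Error: Edit reverted because verification failed: {e}"
    return "Successfully replaced text"
```

Automatic rollback suits files that parsed cleanly before the edit. If a file has several syntax errors that Claude fixes one at a time, consider keeping the edit and reporting the remaining error instead.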

***

## Pricing and token usage

The text editor tool is priced like other tools used with Claude: you pay the standard input and output token rates for the model you’re using.

On top of the base tokens, the text editor tool adds the following input tokens:

| Tool | Additional input tokens |
| ----- | ----- |
| `text_editor_20250728` (Claude 4.7 and later models and Claude Mythos Preview) | 974 tokens |
| `text_editor_20250728` (Claude 4.6 and earlier models) | 745 tokens |
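
As a rough budgeting sketch, the overhead from the table can be added to each request in a conversation. This assumes the additional tokens apply to every request that includes the tool. The dictionary keys, the function name, and the base token counts are hypothetical.

```python
# Additional input tokens from the table (key names are hypothetical)
TEXT_EDITOR_OVERHEAD = {"4.7_and_later": 974, "4.6_and_earlier": 745}


def estimate_input_tokens(base_tokens_per_request, model_group):
    """Hypothetical helper: total input tokens across a list of requests."""
    overhead = TEXT_EDITOR_OVERHEAD[model_group]
    # Assumes the overhead is counted once per request that includes the tool
    return sum(base + overhead for base in base_tokens_per_request)


# Three requests with made-up base counts: 7,700 + 3 * 974
print(estimate_input_tokens([2000, 2600, 3100], "4.7_and_later"))  # 10622
```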

For more detailed information about tool pricing, see [Tool use pricing](https://platform.claude.com/docs/en/agents-and-tools/tool-use/overview#pricing).

## Integrate the text editor tool with other tools

You can use the text editor tool alongside other Claude tools. When you combine tools:

* Match the tool version with the model you’re using
* Account for the additional token usage for all tools included in your request
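
With more than one tool in a request, each `tool_use` block needs to be routed by its `name`. The following is a minimal sketch that pairs the text editor tool with the bash tool. The tool names and the `bash_20250124` version are assumptions to check against the tool reference for your model, and the handlers are hypothetical stubs.

```python
# Assumed tool names and bash version; confirm them for your model
tools = [
    {"type": "text_editor_20250728", "name": "str_replace_based_edit_tool"},
    {"type": "bash_20250124", "name": "bash"},
]

# Hypothetical stubs; replace them with your real implementations
handlers = {
    "str_replace_based_edit_tool": lambda tool_input: f"editor: {tool_input['command']}",
    "bash": lambda tool_input: f"bash: {tool_input['command']}",
}


def route_tool_call(name, tool_input):
    """Hypothetical helper: send a tool call to the handler registered for its name."""
    handler = handlers.get(name)
    if handler is None:
        return f"Error: Unknown tool {name}"
    return handler(tool_input)
```

Pass `tools` in the request, then call `route_tool_call(block.name, block.input)` for each `tool_use` block in the response.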

## Change log

| Date | Version | Changes |
| ----- | ----- | ----- |
| July 28, 2025 | `text_editor_20250728` | Release of an updated text editor tool that fixes some issues and adds an optional `max_characters` parameter. It is otherwise identical to `text_editor_20250429`. |
| April 29, 2025 | `text_editor_20250429` | Release of the text editor tool for Claude 4. This version removes the `undo_edit` command but maintains all other capabilities. The tool name has been updated to reflect its `str_replace`-based architecture. |
| March 13, 2025 | `text_editor_20250124` | Introduction of standalone text editor tool documentation. This version is optimized for Claude Sonnet 3.7 but has identical capabilities to the previous version. |
| October 22, 2024 | `text_editor_20241022` | Initial release of the text editor tool with Claude Sonnet 3.5 (retired; see [Model deprecations](https://platform.claude.com/docs/en/about-claude/model-deprecations)). Provides capabilities for viewing, creating, and editing files through the `view`, `create`, `str_replace`, `insert`, and `undo_edit` commands. |

## Next steps

Here are some ways to build on the text editor tool:

* **Integrate with your development workflow:** Build the text editor tool into your development tools or IDE.
* **Create a code review system:** Have Claude review your code and make improvements.
* **Build a debugging assistant:** Create a system where Claude can help you diagnose and fix issues in your code.
* **Implement file format conversion:** Let Claude help you convert files from one format to another.
* **Automate documentation:** Set up workflows for Claude to automatically document your code.

The text editor tool allows Claude to work directly with your code base, supporting workflows from debugging to automated documentation.

<CardGroup cols={3}>
  <Card title="Tool use overview" icon="wrench" href="https://platform.claude.com/docs/en/agents-and-tools/tool-use/overview">
    Learn how to implement tool workflows for use with Claude.
  </Card>

  <Card title="Bash tool" icon="terminal" href="https://platform.claude.com/docs/en/agents-and-tools/tool-use/bash-tool">
    Run shell commands with Claude.
  </Card>
</CardGroup>

## Availability

The text editor tool is available on every model and is eligible for zero data retention and HIPAA readiness.

### API support

#### Claude API, [Amazon Bedrock](https://platform.claude.com/docs/en/build-with-claude/claude-in-amazon-bedrock), [Amazon Bedrock (bedrock-runtime)](https://platform.claude.com/docs/en/build-with-claude/claude-on-amazon-bedrock-legacy), [Claude Platform on AWS](https://platform.claude.com/docs/en/build-with-claude/claude-platform-on-aws), [Claude Models on Google Cloud (Anthropic managed)](https://platform.claude.com/docs/en/build-with-claude/claude-models-on-google-cloud/anthropic-managed), [Claude Models on Google Cloud (Google managed)](https://platform.claude.com/docs/en/build-with-claude/claude-models-on-google-cloud/google-managed), [Microsoft Foundry](https://platform.claude.com/docs/en/build-with-claude/claude-in-microsoft-foundry)

| API | Status | Models |
| ----- | ----- | ----- |
| [Messages API](https://platform.claude.com/docs/en/build-with-claude/working-with-messages) | Available | [All models](https://platform.claude.com/docs/en/models/overview) |

### Data handling

[Data handling overview](https://platform.claude.com/docs/en/manage-claude/api-and-data-retention#feature-eligibility)

| Item | Zero data retention | HIPAA |
| ----- | ----- | ----- |
| Status | Eligible (restrictions apply to [Covered Models](https://platform.claude.com/docs/en/manage-claude/api-and-data-retention#model-specific-data-retention-requirements)) | Eligible |
| Details | Client-side tool run in your environment. | — |

Applicable endpoints:

* `/v1/messages` with `text_editor` tool