---
title: Tool runner (SDK)
url: https://platform.claude.com/docs/en/agents-and-tools/tool-use/tool-runner
description: Use the SDK's tool runner to handle the agentic loop, error wrapping, and type safety automatically.
featureMetadata:
  status: beta
  supportedModels:
    - claude-fable-5-2
    - claude-mythos-5-2
    - claude-fable-5-1
    - claude-mythos-5-1
    - claude-fable-5
    - claude-mythos-5
    - claude-mythos-preview
    - claude-opus-5-6
    - claude-opus-5-5
    - claude-opus-5
    - claude-sonnet-5-6
    - claude-sonnet-5-5
    - claude-sonnet-5
    - claude-haiku-5-5
    - claude-haiku-4-5-20251001
    - claude-opus-4-8
    - claude-opus-4-7
    - claude-opus-4-6
    - claude-sonnet-4-6
    - claude-opus-4-5-20251101
  supportedPlatforms:
    Claude API: beta
    Amazon Bedrock: beta
    Amazon Bedrock (bedrock-runtime): beta
    Claude Platform on AWS: beta
    Claude Models on Google Cloud (Anthropic managed): beta
    Claude Models on Google Cloud (Google managed): beta
    Microsoft Foundry: beta
---

The tool runner handles the agentic loop, error wrapping, and type safety so you don’t have to. When you need human-in-the-loop approval, custom logging, or conditional execution, use the [manual loop](https://platform.claude.com/docs/en/agents-and-tools/tool-use/handle-tool-calls) instead.

Instead of leaving you to handle tool calls, tool results, and conversation management by hand, the tool runner automatically:

* Runs tools when Claude calls them
* Handles the request/response cycle
* Manages conversation state
* Provides type safety and validation

The tool runner is available in the [Python SDK](https://github.com/anthropics/anthropic-sdk-python/blob/main/tools.md), [TypeScript SDK](https://github.com/anthropics/anthropic-sdk-typescript/blob/main/helpers.md#tool-helpers), [C# SDK](https://github.com/anthropics/anthropic-sdk-csharp/blob/main/examples/ToolRunnerExample/Program.cs), [Go SDK](https://github.com/anthropics/anthropic-sdk-go/blob/main/tools.md), [Java SDK](https://github.com/anthropics/anthropic-sdk-java/blob/main/anthropic-java-example/src/main/java/com/anthropic/example/BetaToolRunnerRunnableToolExample.java), [PHP SDK](https://github.com/anthropics/anthropic-sdk-php/blob/main/examples/beta/beta_tool_runner.php), and [Ruby SDK](https://github.com/anthropics/anthropic-sdk-ruby/blob/main/helpers.md#3-auto-looping-tool-runner-beta).

## Basic usage

Define tools using the SDK helpers, then use the tool runner to run them.

Depending on the SDK’s tool signature, a tool returns its result as a string or as content blocks (text, image, or document blocks), so a tool can return multimodal results. A returned string becomes a single text content block. To return structured data, such as a JSON object or a number, encode it as a string first.
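The encoding rule can be sketched as a small Python function that a tool calls on its return value. `to_tool_result` is a hypothetical helper, not part of any SDK, and using JSON as the string format is an assumption:

```python
import json


def to_tool_result(value: object) -> str:
    """Hypothetical helper: encode a tool's return value as a string."""
    if isinstance(value, str):
        return value  # Strings pass through unchanged.
    # Assumption: dicts, lists, numbers, booleans, and None are sent as JSON text.
    return json.dumps(value, ensure_ascii=False)


print(to_tool_result({"temperature": 20, "unit": "celsius"}))
# {"temperature": 20, "unit": "celsius"}
print(to_tool_result(15 + 27))
# 42
```

`json.dumps()` is a better fit than `str()` for objects, because `str()` on a dictionary produces Python’s own representation, which isn’t valid JSON.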

<Tabs exclude="shell">
  <Tab title="Python">
    Use the `@beta_tool` decorator to define tools with type hints and docstrings.

    <Note>
      If you’re using the async client, replace `@beta_tool` with `@beta_async_tool` and define the function with `async def`.
    </Note>

    ```python
    import json
    from anthropic import Anthropic, beta_tool

    client = Anthropic()


    @beta_tool
    def get_weather(location: str, unit: str = "fahrenheit") -> str:
        """Get the current weather in a given location.

        Args:
            location: The city and state, e.g. San Francisco, CA
            unit: Temperature unit, either 'celsius' or 'fahrenheit'
        """
        # Stubbed response. A real tool would call a weather API and honor `unit`.
        return json.dumps({"temperature": "20°C", "condition": "Sunny"})


    @beta_tool
    def calculate_sum(a: int, b: int) -> str:
        """Add two numbers together.

        Args:
            a: First number
            b: Second number
        """
        return str(a + b)


    runner = client.beta.messages.tool_runner(
        model="claude-opus-5-6",
        max_tokens=1024,
        tools=[get_weather, calculate_sum],
        messages=[
            {
                "role": "user",
                "content": "What's the weather like in Paris? Also, what's 15 + 27?",
            }
        ],
    )
    for message in runner:
        print(message)
    ```

    The `@beta_tool` decorator inspects the function arguments and docstring to derive the JSON schema for you.
  </Tab>

  <Tab title="TypeScript">
    TypeScript offers two approaches for defining tools: `betaZodTool()` for Zod schemas and `betaTool()` for JSON Schema.

    **Using Zod (recommended):** Use `betaZodTool()` for type-safe tool definitions with Zod validation (requires Zod 3.25.0 or higher):

    ```typescript
    import Anthropic from "@anthropic-ai/sdk";
    import { betaZodTool } from "@anthropic-ai/sdk/helpers/beta/zod";
    import { z } from "zod";

    const client = new Anthropic();

    const getWeatherTool = betaZodTool({
      name: "get_weather",
      description: "Get the current weather in a given location",
      inputSchema: z.object({
        location: z.string().describe("The city and state, e.g. San Francisco, CA"),
        unit: z.enum(["celsius", "fahrenheit"]).default("fahrenheit").describe("Temperature unit")
      }),
      run: async (input) => {
        return JSON.stringify({ temperature: "20°C", condition: "Sunny" });
      }
    });

    const finalMessage = await client.beta.messages.toolRunner({
      model: "claude-opus-5-6",
      max_tokens: 1024,
      tools: [getWeatherTool],
      messages: [{ role: "user", content: "What's the weather like in Paris?" }]
    });

    for (const block of finalMessage.content) {
      if (block.type === "text") {
        console.log(block.text);
      }
    }
    ```

    **Using JSON Schema:** Use `betaTool()` for type-safe tool definitions without Zod:

    <Note>
      The input generated by Claude is not validated at runtime. Perform validation inside the `run` function if needed.
    </Note>

    ```typescript
    import Anthropic from "@anthropic-ai/sdk";
    import { betaTool } from "@anthropic-ai/sdk/helpers/beta/json-schema";

    const client = new Anthropic();

    const calculateSumTool = betaTool({
      name: "calculate_sum",
      description: "Add two numbers together",
      inputSchema: {
        type: "object",
        properties: {
          a: { type: "number", description: "First number" },
          b: { type: "number", description: "Second number" }
        },
        required: ["a", "b"]
      },
      run: async (input) => {
        return String(input.a + input.b);
      }
    });

    const finalMessage = await client.beta.messages.toolRunner({
      model: "claude-opus-5-6",
      max_tokens: 1024,
      tools: [calculateSumTool],
      messages: [{ role: "user", content: "What's 15 + 27?" }]
    });

    for (const block of finalMessage.content) {
      if (block.type === "text") {
        console.log(block.text);
      }
    }
    ```
  </Tab>

  <Tab title="C#">
    Define each tool as a `BetaRunnableTool`, providing a `Definition` with a JSON schema and a `Run` delegate that runs when Claude calls the tool.

    ```csharp
    using System.Text.Json;
    using Anthropic;
    using Anthropic.Helpers.Beta;
    using Anthropic.Models.Beta.Messages;
    using MessageCreateParams = Anthropic.Models.Beta.Messages.MessageCreateParams;
    using InputSchema = Anthropic.Models.Beta.Messages.InputSchema;
    using Model = Anthropic.Models.Messages.Model;

    var client = new AnthropicClient();

    var getWeatherTool = new BetaRunnableTool
    {
        Name = "get_weather",
        Definition = new BetaTool
        {
            Name = "get_weather",
            Description = "Get the current weather in a given location.",
            InputSchema = new InputSchema
            {
                Properties = new Dictionary<string, JsonElement>
                {
                    ["location"] = JsonSerializer.SerializeToElement(
                        new { type = "string", description = "The city and state, e.g. San Francisco, CA" }
                    ),
                },
                Required = ["location"],
            },
        },
        Run = (toolUse, _) =>
        {
            var location = toolUse.Input["location"].GetString();
            return Task.FromResult<BetaToolResultBlockParamContent>(
                $"Weather in {location}: 20°C, sunny"
            );
        },
    };

    var calculateSumTool = new BetaRunnableTool
    {
        Name = "calculate_sum",
        Definition = new BetaTool
        {
            Name = "calculate_sum",
            Description = "Add two numbers together.",
            InputSchema = new InputSchema
            {
                Properties = new Dictionary<string, JsonElement>
                {
                    ["a"] = JsonSerializer.SerializeToElement(new { type = "number" }),
                    ["b"] = JsonSerializer.SerializeToElement(new { type = "number" }),
                },
                Required = ["a", "b"],
            },
        },
        Run = (toolUse, _) =>
        {
            var a = toolUse.Input["a"].GetDouble();
            var b = toolUse.Input["b"].GetDouble();
            return Task.FromResult<BetaToolResultBlockParamContent>($"{a + b}");
        },
    };

    var runner = client.Beta.Messages.ToolRunner(
        new MessageCreateParams
        {
            Model = Model.ClaudeOpus5_6,
            MaxTokens = 1024,
            Messages =
            [
                new BetaUserMessageParam
                {
                    Content = "What's the weather like in Paris? Also, what's 15 + 27?",
                },
            ],
        },
        [getWeatherTool, calculateSumTool]
    );

    await foreach (var message in runner)
    {
        Console.WriteLine(message);
    }
    ```
  </Tab>

  <Tab title="Go">
    Define a tool with `toolrunner.NewBetaToolFromJSONSchema`. The handler’s input type is a struct with `jsonschema:` tags. The SDK reflects on it to generate the JSON schema.

    ```go
    package main

    import (
    	"context"
    	"fmt"
    	"log"

    	"github.com/anthropics/anthropic-sdk-go/v2"
    	"github.com/anthropics/anthropic-sdk-go/v2/toolrunner"
    )

    type GetWeatherInput struct {
    	Location string `json:"location" jsonschema:"required" jsonschema_description:"The city and state, for example, San Francisco, CA"`
    	Unit     string `json:"unit,omitempty" jsonschema:"enum=celsius,enum=fahrenheit,description=Temperature unit"`
    }

    type CalculateSumInput struct {
    	A int `json:"a" jsonschema:"required,description=First number"`
    	B int `json:"b" jsonschema:"required,description=Second number"`
    }

    func main() {
    	client := anthropic.NewClient()
    	ctx := context.Background()

    	getWeather, err := toolrunner.NewBetaToolFromJSONSchema(
    		"get_weather",
    		"Get the current weather in a given location.",
    		func(ctx context.Context, input GetWeatherInput) (anthropic.BetaToolResultBlockParamContentUnion, error) {
    			return anthropic.BetaToolResultBlockParamContentUnion{
    				OfText: &anthropic.BetaTextBlockParam{Text: "20°C, Sunny"},
    			}, nil
    		},
    	)
    	if err != nil {
    		log.Fatal(err)
    	}

    	calculateSum, err := toolrunner.NewBetaToolFromJSONSchema(
    		"calculate_sum",
    		"Add two numbers together.",
    		func(ctx context.Context, input CalculateSumInput) (anthropic.BetaToolResultBlockParamContentUnion, error) {
    			return anthropic.BetaToolResultBlockParamContentUnion{
    				OfText: &anthropic.BetaTextBlockParam{Text: fmt.Sprintf("%d", input.A+input.B)},
    			}, nil
    		},
    	)
    	if err != nil {
    		log.Fatal(err)
    	}

    	runner := client.Beta.Messages.NewToolRunner(
    		[]anthropic.BetaTool{getWeather, calculateSum},
    		anthropic.BetaToolRunnerParams{
    			BetaMessageNewParams: anthropic.BetaMessageNewParams{
    				Model:     anthropic.ModelClaudeOpus5_6,
    				MaxTokens: 1024,
    				Messages: []anthropic.BetaMessageParam{
    					anthropic.NewBetaUserMessage(anthropic.NewBetaTextBlock(
    						"What's the weather like in Paris? Also, what's 15 + 27?",
    					)),
    				},
    			},
    		},
    	)

    	for message, err := range runner.All(ctx) {
    		if err != nil {
    			log.Fatal(err)
    		}
    		fmt.Println(message)
    	}
    }
    ```

    The `jsonschema:` struct tags generate the input schema. For example, the `calculate_sum` tool, whose input type is `CalculateSumInput`, produces this definition:

    ```json
    {
      "name": "calculate_sum",
      "description": "Add two numbers together.",
      "input_schema": {
        "type": "object",
        "properties": {
          "a": { "type": "integer", "description": "First number" },
          "b": { "type": "integer", "description": "Second number" }
        },
        "required": ["a", "b"]
      }
    }
    ```
  </Tab>

  <Tab title="Java">
    Define each tool as a `BetaRunnableTool` that pairs an input class with a function that runs when Claude calls the tool. Annotate the input class with `@JsonClassDescription` for the tool description, and each public field with `@JsonPropertyDescription` for parameter descriptions. The SDK derives the JSON schema, tool name (snake-cased class name), and input parsing from the class, and marks the tool with `strict: true` ([strict tool use](https://platform.claude.com/docs/en/agents-and-tools/tool-use/strict-tool-use)).

    The function receives the parsed input as an instance of that class and returns a `BetaToolResultBlockParam.Content`. To return text, wrap it with `BetaToolResultBlockParam.Content.ofString()`. Because the function is a lambda, it can use objects from your application, such as the `WeatherService` in the following example.

    ```java
    import com.anthropic.client.AnthropicClient;
    import com.anthropic.client.okhttp.AnthropicOkHttpClient;
    import com.anthropic.helpers.BetaRunnableTool;
    import com.anthropic.helpers.BetaToolRunner;
    import com.anthropic.models.beta.messages.BetaMessage;
    import com.anthropic.models.beta.messages.BetaToolResultBlockParam;
    import com.anthropic.models.beta.messages.MessageCreateParams;
    import com.anthropic.models.messages.Model;
    import com.fasterxml.jackson.annotation.JsonClassDescription;
    import com.fasterxml.jackson.annotation.JsonPropertyDescription;

    @JsonClassDescription("Get the current weather in a given location")
    static class GetWeather {
        @JsonPropertyDescription("The city and state, e.g. San Francisco, CA")
        public String location;

        @JsonPropertyDescription("Temperature unit, either 'celsius' or 'fahrenheit'")
        public String unit;
    }

    @JsonClassDescription("Add two numbers together")
    static class CalculateSum {
        @JsonPropertyDescription("First number")
        public double a;

        @JsonPropertyDescription("Second number")
        public double b;
    }

    // Stands in for a class your application already has,
    // such as a database client or an API wrapper.
    static class WeatherService {
        String currentWeather(String location, String unit) {
            return "{\"temperature\": \"20°C\", \"condition\": \"Sunny\"}";
        }
    }

    void main() {
        AnthropicClient client = AnthropicOkHttpClient.fromEnv();
        WeatherService weatherService = new WeatherService();

        // The lambda can use weatherService.
        BetaRunnableTool getWeather = BetaRunnableTool.of(
            GetWeather.class,
            input -> BetaToolResultBlockParam.Content.ofString(
                weatherService.currentWeather(input.location, input.unit)));

        BetaRunnableTool calculateSum = BetaRunnableTool.of(
            CalculateSum.class,
            input -> BetaToolResultBlockParam.Content.ofString(
                String.valueOf(input.a + input.b)));

        BetaToolRunner runner = client.beta()
            .messages()
            .toolRunner(MessageCreateParams.builder()
                .model(Model.CLAUDE_OPUS_5_6)
                .maxTokens(1024)
                .addUserMessage("What's the weather like in Paris? Also, what's 15 + 27?")
                .addTool(getWeather)
                .addTool(calculateSum)
                .build());

        for (BetaMessage message : runner) {
            IO.println(message);
        }
    }
    ```

    The class name `CalculateSum` becomes the tool name `calculate_sum`, and the SDK generates a JSON schema from the annotated fields:

    ```json
    {
      "name": "calculate_sum",
      "description": "Add two numbers together",
      "input_schema": {
        "type": "object",
        "properties": {
          "a": { "description": "First number", "type": "number" },
          "b": { "description": "Second number", "type": "number" }
        },
        "required": ["a", "b"],
        "additionalProperties": false
      },
      "strict": true
    }
    ```
  </Tab>

  <Tab title="PHP">
    Define each tool as a `BetaRunnableTool` that pairs the tool’s JSON schema definition with a closure that runs it.

    ```php
    <?php

    use Anthropic\Client;
    use Anthropic\Beta\Messages\BetaTextBlock;
    use Anthropic\Beta\Messages\BetaToolUseBlock;
    use Anthropic\Lib\Tools\BetaRunnableTool;
    use Anthropic\Messages\Model;

    $client = new Client();

    $getWeather = new BetaRunnableTool(
        definition: [
            'name' => 'get_weather',
            'description' => 'Get the current weather in a given location.',
            'input_schema' => [
                'type' => 'object',
                'properties' => [
                    'location' => [
                        'type' => 'string',
                        'description' => 'The city and state, e.g. San Francisco, CA',
                    ],
                    'unit' => [
                        'type' => 'string',
                        'enum' => ['celsius', 'fahrenheit'],
                    ],
                ],
                'required' => ['location'],
            ],
        ],
        run: fn (array $input): string => json_encode([
            'temperature' => '20°C',
            'condition' => 'Sunny',
        ]),
    );

    $calculateSum = new BetaRunnableTool(
        definition: [
            'name' => 'calculate_sum',
            'description' => 'Add two numbers together.',
            'input_schema' => [
                'type' => 'object',
                'properties' => [
                    'a' => ['type' => 'number', 'description' => 'First number'],
                    'b' => ['type' => 'number', 'description' => 'Second number'],
                ],
                'required' => ['a', 'b'],
            ],
        ],
        run: fn (array $input): string => (string) ($input['a'] + $input['b']),
    );

    $runner = $client->beta->messages->toolRunner(
        maxTokens: 1024,
        messages: [
            ['role' => 'user', 'content' => "What's the weather like in Paris? Also, what's 15 + 27?"],
        ],
        model: Model::CLAUDE_OPUS_5_6,
        tools: [$getWeather, $calculateSum],
    );

    foreach ($runner as $message) {
        foreach ($message->content as $block) {
            switch (true) {
                case $block instanceof BetaTextBlock:
                    echo $block->text, "\n";
                    break;
                case $block instanceof BetaToolUseBlock:
                    echo "[Tool call: {$block->name}]\n";
                    break;
            }
        }
    }
    ```
  </Tab>

  <Tab title="Ruby">
    Use the `Anthropic::BaseTool` class to define tools with typed input schemas.

    ```ruby
    require "anthropic"
    require "json"

    # Initialize client
    client = Anthropic::Client.new

    # Define input schema
    class GetWeatherInput < Anthropic::BaseModel
      required :location, String, doc: "The city and state, e.g. San Francisco, CA"
      optional :unit, Anthropic::InputSchema::EnumOf["celsius", "fahrenheit"],
               doc: "Temperature unit"
    end

    # Define tool
    class GetWeather < Anthropic::BaseTool
      doc "Get the current weather in a given location"
      input_schema GetWeatherInput

      def call(input)
        # In a full implementation, you'd call a weather API here
        JSON.generate({temperature: "20°C", condition: "Sunny"})
      end
    end

    class CalculateSumInput < Anthropic::BaseModel
      required :a, Integer, doc: "First number"
      required :b, Integer, doc: "Second number"
    end

    class CalculateSum < Anthropic::BaseTool
      doc "Add two numbers together"
      input_schema CalculateSumInput

      def call(input)
        (input.a + input.b).to_s
      end
    end

    # Use the tool runner
    runner = client.beta.messages.tool_runner(
      model: Anthropic::Model::CLAUDE_OPUS_5_6,
      max_tokens: 1024,
      tools: [GetWeather.new, CalculateSum.new],
      messages: [
        {role: "user", content: "What's the weather like in Paris? Also, what's 15 + 27?"}
      ]
    )

    runner.each_message do |message|
      message.content.each do |block|
        puts block.text if block.is_a?(Anthropic::Beta::BetaTextBlock)
      end
    end
    ```

    The `Anthropic::BaseTool` class uses the `doc` method for the tool description and `input_schema` to define the expected parameters. The SDK automatically converts this to the appropriate JSON schema format.
  </Tab>

  <Tab title="Rust">
    The Rust SDK doesn’t have a tool runner. Use the [manual loop](https://platform.claude.com/docs/en/agents-and-tools/tool-use/handle-tool-calls) instead.
  </Tab>
</Tabs>
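Several SDKs derive the tool’s JSON schema from your code. The following simplified sketch shows the general idea for a Python function: type hints become property types, and parameters without defaults become required. It isn’t how `@beta_tool` is implemented. `sketch_tool_definition` and `JSON_TYPES` are hypothetical names, and the sketch ignores per-argument descriptions in the docstring:

```python
import inspect
from typing import Callable, get_type_hints

# Assumption: only these four annotation types need to be mapped.
JSON_TYPES = {str: "string", int: "integer", float: "number", bool: "boolean"}


def sketch_tool_definition(func: Callable[..., object]) -> dict:
    """Hypothetical helper: build a tool definition from a function signature."""
    hints = get_type_hints(func)
    properties = {}
    required = []
    for name, param in inspect.signature(func).parameters.items():
        properties[name] = {"type": JSON_TYPES[hints[name]]}
        # A parameter with no default value must be supplied by the caller.
        if param.default is inspect.Parameter.empty:
            required.append(name)
    doc = inspect.getdoc(func) or ""
    return {
        "name": func.__name__,
        "description": doc.partition("\n")[0],  # First docstring line only.
        "input_schema": {
            "type": "object",
            "properties": properties,
            "required": required,
        },
    }


def get_weather(location: str, unit: str = "fahrenheit") -> str:
    """Get the current weather in a given location."""
    return "20°C, Sunny"


definition = sketch_tool_definition(get_weather)
print(definition["input_schema"]["required"])
# ['location']
```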

The tool runner doesn’t support [async tools](https://platform.claude.com/docs/en/agents-and-tools/tool-use/async-tools), a Messages API feature that lets Claude keep working while a slow tool runs. That feature is unrelated to async functions in your code, such as a tool function that you define as async. With the tool runner, Claude waits for each tool’s result.

If Claude calls the feature’s [wait tool](https://platform.claude.com/docs/en/agents-and-tools/tool-use/make-tool-calls-async#declare-the-wait-tool), the runner responds with its unknown-tool error, such as `Error: Tool 'wait' not found`. A tool function also can’t return a result saying that the tool is still running. To use async tools, write the loop yourself as in [Build an async tool loop](https://platform.claude.com/docs/en/agents-and-tools/tool-use/async-tool-loop).
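A minimal sketch of name-based dispatch shows why a call to the wait tool gets that error: only the tools you registered can be found. `run_tool_call` is a hypothetical function rather than the SDK’s code, and marking the result with `is_error` is an assumption:

```python
from typing import Callable


def run_tool_call(tools: dict[str, Callable[..., str]], tool_use: dict) -> dict:
    """Hypothetical dispatcher: turn one tool_use block into a tool_result block."""
    result = {"type": "tool_result", "tool_use_id": tool_use["id"]}
    name = tool_use["name"]
    func = tools.get(name)
    if func is None:
        # Assumption: unknown tools are reported back with is_error set.
        return {**result, "content": f"Error: Tool '{name}' not found", "is_error": True}
    # The call blocks until the tool returns its final result.
    return {**result, "content": func(**tool_use["input"])}


tools = {"calculate_sum": lambda a, b: str(a + b)}

# The IDs below are placeholder values.
ok = run_tool_call(tools, {"id": "t1", "name": "calculate_sum", "input": {"a": 15, "b": 27}})
missing = run_tool_call(tools, {"id": "t2", "name": "wait", "input": {}})
print(ok["content"])  # 42
print(missing["content"])  # Error: Tool 'wait' not found
```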

## Iterating over the tool runner

The tool runner is an iterable that yields messages from Claude. On each iteration, the runner checks whether Claude requested a tool call. If so, it runs the tool, sends the result back to Claude, and yields Claude’s next message to your loop.

You can end the loop at any iteration with a `break` statement. Otherwise, the runner loops until Claude returns a message without a tool call, or until it reaches `max_iterations` (csharp, php: `maxIterations`; java: `.maxIterations()`; go: `MaxIterations`) if you set it.
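For example, you might stop as soon as Claude asks for a particular tool. In this sketch, `stop_at_tool` and the tool name `delete_file` are hypothetical, and a list of stand-in messages replaces a real runner so that the code runs offline:

```python
from collections.abc import Iterable
from types import SimpleNamespace


def stop_at_tool(runner: Iterable, tool_name: str):
    """Hypothetical helper: iterate until Claude requests tool_name."""
    last_message = None
    for message in runner:
        last_message = message
        if any(
            block.type == "tool_use" and block.name == tool_name
            for block in message.content
        ):
            break  # Leave the loop instead of asking for the next message.
    return last_message


def fake_message(*blocks):
    """Stand-in for an SDK message; only the content attribute is modeled."""
    return SimpleNamespace(content=list(blocks))


# Stand-in for client.beta.messages.tool_runner(...).
fake_runner = [
    fake_message(SimpleNamespace(type="tool_use", name="get_weather")),
    fake_message(SimpleNamespace(type="tool_use", name="delete_file")),
    fake_message(SimpleNamespace(type="text", text="Done.")),
]

stopped_at = stop_at_tool(fake_runner, "delete_file")
print(stopped_at.content[0].name)  # delete_file
```

If Claude never requests the tool, the loop runs to the end and the function returns the last message.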

If you don’t need intermediate messages, you can get the final message directly:

<Tabs exclude="shell">
  <Tab title="Python">
    Use `runner.until_done()` to get the final message.

    ```python
    client = anthropic.Anthropic()
    # ...
    runner = client.beta.messages.tool_runner(
        model="claude-opus-5-6",
        max_tokens=1024,
        tools=[get_weather, calculate_sum],
        messages=[
            {
                "role": "user",
                "content": "What's the weather like in Paris? Also, what's 15 + 27?",
            }
        ],
    )
    final_message = runner.until_done()
    for block in final_message.content:
        if block.type == "text":
            print(block.text)
    ```
  </Tab>

  <Tab title="TypeScript">
    `await` the runner to get the final message.

    ```typescript
    const client = new Anthropic();
    // ...
    const runner = client.beta.messages.toolRunner({
      model: "claude-opus-5-6",
      max_tokens: 1024,
      tools: [getWeatherTool, calculateSumTool],
      messages: [
        { role: "user", content: "What's the weather like in Paris? Also, what's 15 + 27?" }
      ]
    });

    const finalMessage = await runner;
    for (const block of finalMessage.content) {
      if (block.type === "text") {
        console.log(block.text);
      }
    }
    ```
  </Tab>

  <Tab title="C#">
    Use `runner.RunUntilDoneAsync()` to get the final message.

    ```csharp
    var client = new AnthropicClient();
    // ...
    var runner = client.Beta.Messages.ToolRunner(
        new MessageCreateParams
        {
            Model = Model.ClaudeOpus5_6,
            MaxTokens = 1024,
            Messages =
            [
                new BetaUserMessageParam
                {
                    Content = "What's the weather like in Paris? Also, what's 15 + 27?",
                },
            ],
        },
        [getWeatherTool, calculateSumTool]
    );

    var finalMessage = await runner.RunUntilDoneAsync();
    foreach (var block in finalMessage.Content)
    {
        if (block.TryPickText(out var textBlock))
        {
            Console.WriteLine(textBlock.Text);
        }
    }
    ```
  </Tab>

  <Tab title="Go">
    Use `runner.RunToCompletion(ctx)` to get the final message.

    ```go
    client := anthropic.NewClient()
    ctx := context.Background()
    // ...
    runner := client.Beta.Messages.NewToolRunner(
    	[]anthropic.BetaTool{getWeather, calculateSum},
    	anthropic.BetaToolRunnerParams{
    		BetaMessageNewParams: anthropic.BetaMessageNewParams{
    			Model:     anthropic.ModelClaudeOpus5_6,
    			MaxTokens: 1024,
    			Messages: []anthropic.BetaMessageParam{
    				anthropic.NewBetaUserMessage(anthropic.NewBetaTextBlock(
    					"What's the weather like in Paris? Also, what's 15 + 27?",
    				)),
    			},
    		},
    	},
    )

    finalMessage, err := runner.RunToCompletion(ctx)
    if err != nil {
    	log.Fatal(err)
    }
    for _, block := range finalMessage.Content {
    	if textBlock, ok := block.AsAny().(anthropic.BetaTextBlock); ok {
    		fmt.Println(textBlock.Text)
    	}
    }
    ```
  </Tab>

  <Tab title="Java">
    The Java SDK has no `until_done()` shortcut. Iterate to exhaustion and keep the last message.

    ```java
    AnthropicClient client = AnthropicOkHttpClient.fromEnv();
    // ...

    BetaToolRunner runner = client.beta()
        .messages()
        .toolRunner(MessageCreateParams.builder()
            .model(Model.CLAUDE_OPUS_5_6)
            .maxTokens(1024)
            .addUserMessage("What's the weather like in Paris? Also, what's 15 + 27?")
            .addTool(getWeather)
            .addTool(calculateSum)
            .build());

    BetaMessage finalMessage = null;
    for (BetaMessage message : runner) {
        finalMessage = message;
    }
    for (BetaContentBlock block : finalMessage.content()) {
        block.text().ifPresent(textBlock -> IO.println(textBlock.text()));
    }
    ```
  </Tab>

  <Tab title="PHP">
    Use `runUntilDone()` to get the final message.

    ```php
    $client = new Client();
    // ...
    $runner = $client->beta->messages->toolRunner(
        maxTokens: 1024,
        messages: [
            ['role' => 'user', 'content' => "What's the weather like in Paris? Also, what's 15 + 27?"],
        ],
        model: Model::CLAUDE_OPUS_5_6,
        tools: [$getWeather, $calculateSum],
    );

    $finalMessage = $runner->runUntilDone();
    foreach ($finalMessage->content as $block) {
        if ($block->type === 'text') {
            echo $block->text, "\n";
        }
    }
    ```
  </Tab>

  <Tab title="Ruby">
    Use `runner.run_until_finished` to run the loop to completion. It returns all messages rather than only the final one.

    ```ruby
    client = Anthropic::Client.new
    # ...
    runner = client.beta.messages.tool_runner(
      model: Anthropic::Model::CLAUDE_OPUS_5_6,
      max_tokens: 1024,
      tools: [GetWeather.new, CalculateSum.new],
      messages: [
        {role: "user", content: "What's the weather like in Paris? Also, what's 15 + 27?"}
      ]
    )

    all_messages = runner.run_until_finished
    all_messages.each { |msg| puts msg.content }
    ```
  </Tab>

  <Tab title="Rust">
    The Rust SDK doesn’t have a tool runner. Use the [manual loop](https://platform.claude.com/docs/en/agents-and-tools/tool-use/handle-tool-calls) instead.
  </Tab>
</Tabs>

## Advanced usage

Within the loop, you can read each response message and modify the runner’s state before the next API call. Each iteration follows this lifecycle:

1. The runner sends a request to the Messages API with its current state.

2. The runner yields the response message to your loop body.

3. Your loop body runs. You can read the message and optionally modify the runner’s state.

4. When your loop body returns, the runner checks whether you modified its message history.

   * **If you did not modify message history:** If the message contains tool calls, the runner appends the assistant message and the tool results, then continues. If there are no tool calls, the loop exits.
   * **If you modified message history:** The runner skips its automatic append and uses your state unchanged. See [Taking over message history](https://platform.claude.com/docs/en/agents-and-tools/tool-use/tool-runner#taking-over-message-history).

```mermaid
sequenceDiagram
  accTitle: The tool runner loop
  accDescr: In each iteration, the tool runner sends a request with the current state to the Messages API. It receives the response message and yields it to your code. Your loop body runs, then the tool runner resumes. If the message history is unchanged and there are tool calls, it appends the assistant message and the tool results and continues. If there are none, it exits the loop. If the message history changed, it uses your state unchanged.
  participant U as Your code
  participant TR as ToolRunner
  participant API as Messages API

  loop For each iteration
    TR->>API: Send request with current state
    API-->>TR: Response message
    TR-->>U: Yield message
    note over U: Your loop body runs
    U->>TR: Resume
    alt Message history unchanged
      TR->>TR: If tool calls, append assistant<br/>message + tool results and continue.<br/>If none, exit the loop
    else Message history changed
      TR->>TR: Use your state unchanged
    end
  end
```
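The lifecycle can be modeled as a generator that checks a “modified” flag each time your loop body returns. This is a simplified model rather than the SDK’s implementation. `LoopModel`, `send`, and `run_tool` are hypothetical names, messages are plain dictionaries, and scripted replies stand in for the Messages API:

```python
class LoopModel:
    """Hypothetical model of the tool runner lifecycle."""

    def __init__(self, send, run_tool, messages, max_iterations=10):
        self.send = send  # Stand-in for a Messages API request.
        self.run_tool = run_tool  # Maps a tool_use block to a tool_result block.
        self.messages = list(messages)
        self.max_iterations = max_iterations
        self._modified = False

    def append_messages(self, *messages):
        self.messages.extend(messages)
        self._modified = True  # Signals that the caller manages this turn.

    def __iter__(self):
        for _ in range(self.max_iterations):
            self._modified = False
            reply = self.send(self.messages)  # Step 1: send the current state.
            yield reply  # Steps 2 and 3: the caller's loop body runs here.
            if self._modified:  # Step 4: use the caller's history unchanged.
                continue
            calls = [b for b in reply["content"] if b["type"] == "tool_use"]
            if not calls:
                return  # No tool calls, so the loop exits.
            results = [self.run_tool(call) for call in calls]
            self.messages.append({"role": "assistant", "content": reply["content"]})
            self.messages.append({"role": "user", "content": results})


# Scripted replies: one tool call, then a final text answer.
replies = iter([
    {"content": [{"type": "tool_use", "id": "t1", "name": "calculate_sum", "input": {"a": 15, "b": 27}}]},
    {"content": [{"type": "text", "text": "15 + 27 = 42"}]},
])

loop = LoopModel(
    send=lambda messages: next(replies),
    run_tool=lambda call: {
        "type": "tool_result",
        "tool_use_id": call["id"],
        "content": str(call["input"]["a"] + call["input"]["b"]),
    },
    messages=[{"role": "user", "content": "What's 15 + 27?"}],
)

yielded = list(loop)
print(len(yielded))  # 2
print([m["role"] for m in loop.messages])  # ['user', 'assistant', 'user']
```

In this model, the modified branch never reaches the exit check, so a loop body that modifies history on every iteration stops only at `max_iterations`.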

### When output doesn’t match its schema

In rare cases, a response might not match your schema. On models later than Claude 5.5, the stop reason `schema_enforcement_failed` can tell you when this happens. When a response has that stop reason, the runner exits the loop, unless your code changes the messages in that turn. If you use a JSON output format, the runner can raise a parse error instead. Check the final message for this stop reason. To retry, start a new runner whose messages leave out the failed turn. To learn more, see [Troubleshooting structured outputs](https://platform.claude.com/docs/en/build-with-claude/structured-outputs/troubleshooting#schema-enforcement-failed).
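One possible retry pattern builds a fresh runner for each attempt and checks the final stop reason. `run_with_retry`, `make_runner`, and the limit of three attempts are assumptions for illustration, a fake runner replaces the SDK’s, and the parse error case isn’t handled:

```python
from types import SimpleNamespace


def run_with_retry(make_runner, attempts: int = 3):
    """Hypothetical helper: start a new runner after a schema failure."""
    for _ in range(attempts):
        # Assumption: make_runner() builds a runner from messages that
        # don't include the failed turn.
        final_message = make_runner().until_done()
        if final_message.stop_reason != "schema_enforcement_failed":
            return final_message
    raise RuntimeError(f"Output didn't match its schema after {attempts} attempts")


# Scripted outcomes: the first attempt fails and the second succeeds.
stop_reasons = iter(["schema_enforcement_failed", "end_turn"])


def make_fake_runner():
    """Stand-in for a function that calls client.beta.messages.tool_runner(...)."""
    message = SimpleNamespace(stop_reason=next(stop_reasons))
    return SimpleNamespace(until_done=lambda: message)


final = run_with_retry(make_fake_runner)
print(final.stop_reason)  # end_turn
```

If `make_runner()` restarts from the original messages, Claude can call the same tools again on each attempt. For tools with side effects, consider keeping the turns that succeeded and dropping only the failed one.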

The runner doesn’t run the tool calls of the failed turn, except in these cases:

* SDK versions released before August 26, 2026, can run them, even an unfinished call. Use the [latest version of your SDK](https://platform.claude.com/docs/en/cli-sdks-libraries/overview#latest-versions).
* In Python and TypeScript, `generate_tool_call_response()` (typescript: `generateToolResponse()`) runs them. Call it only when the stop reason is `tool_use`.
* In TypeScript and PHP, the runner runs them if you add the turn as the last message with `pushMessages()` or `setMessagesParams()`. Leave that turn out.
* In Python and TypeScript, a complete call can run before the turn stops if you turn on `run_tools_eagerly` (typescript: `runToolsEagerly`). Leave it off for tools with side effects.

If you run a call in your own code, first check that the stop reason is `tool_use`.
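A minimal sketch of that check follows. `runnable_tool_calls` is a hypothetical helper, and the messages are stand-ins that model only the `stop_reason` and `content` attributes:

```python
from types import SimpleNamespace


def runnable_tool_calls(message) -> list:
    """Hypothetical helper: return tool calls only when the turn ended on tool_use."""
    if message.stop_reason != "tool_use":
        # The turn can still contain tool_use blocks, possibly unfinished ones.
        return []
    return [block for block in message.content if block.type == "tool_use"]


call = SimpleNamespace(type="tool_use", name="get_weather")
completed = SimpleNamespace(stop_reason="tool_use", content=[call])
failed = SimpleNamespace(stop_reason="schema_enforcement_failed", content=[call])

print(len(runnable_tool_calls(completed)))  # 1
print(len(runnable_tool_calls(failed)))  # 0
```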

Where [message threads](https://platform.claude.com/docs/en/build-with-claude/message-threads) are available, the runner uses one by default. On a thread, when output doesn’t match its schema, some streams end with an API error. See [After output that doesn’t match](https://platform.claude.com/docs/en/build-with-claude/message-threads#after-output-that-does-not-match) in Message threads. To run without a thread, see [Other helper methods](https://platform.claude.com/docs/en/build-with-claude/message-threads#sdk-helper-more) on the same page.

### Taking over message history

By default, the runner manages conversation state for you: after each tool-call turn, it appends the assistant message and any tool results to its own message history. You take over message history when you want to retry a turn (discard the response and resend), inject a follow-up message, or build the tool result yourself.

You take over by modifying the runner’s messages from inside the loop body. The exact method depends on the SDK. See the per-language tabs that follow.

When you take over for an iteration, the runner does not append the assistant message or tool results from that turn. (The Go runner is the exception: it always appends them.) You become responsible for keeping the conversation valid. If you want the turn to count, append the assistant message and its tool results yourself. Modify state only conditionally, so that the loop can still exit when there are no tool calls. To bound the loop, pass `max_iterations` (C# and PHP: `maxIterations`; Java: `.maxIterations()`; Go: `MaxIterations`).
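
To show why conditional changes matter, the following toy model imitates the skip-on-modify behavior. It’s a simplified sketch, not the SDK’s implementation: `ToyRunner`, `respond`, and `count_turns` are hypothetical, and it treats every stop reason other than `tool_use` as final.

```python
class ToyRunner:
    """Hypothetical model of a runner that skips its append when you modify state."""

    def __init__(self, respond, messages, max_iterations):
        self.respond = respond
        self.messages = messages
        self.max_iterations = max_iterations
        self._modified = False

    def append_messages(self, *messages):
        self.messages.extend(messages)
        self._modified = True

    def __iter__(self):
        for _ in range(self.max_iterations):
            self._modified = False
            message = self.respond(self.messages)
            yield message
            if self._modified:
                continue  # The caller took over: no automatic append, no exit.
            self.messages.append(message)
            if message["stop_reason"] != "tool_use":
                return
            self.messages.append({"role": "user", "content": "tool result"})


def respond(messages):
    # Stand-in for the API (assumption): one tool call, then a final answer.
    stop_reason = "tool_use" if len(messages) == 1 else "end_turn"
    return {"role": "assistant", "stop_reason": stop_reason}


def count_turns(always_modify):
    runner = ToyRunner(respond, [{"role": "user", "content": "Hi"}], max_iterations=10)
    turns = 0
    for message in runner:
        turns += 1
        if always_modify or message["stop_reason"] == "tool_use":
            runner.append_messages(message, {"role": "user", "content": "tool result"})
    return turns


print(count_turns(always_modify=False))  # 2
print(count_turns(always_modify=True))  # 10
```

In this model, modifying state on every turn keeps the loop running until `max_iterations` stops it. Individual SDKs differ in the details: for example, the C# runner exits after a final stop reason even if you changed its state.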

<Tabs exclude="shell">
  <Tab title="Python">
    Use `generate_tool_call_response()` to inspect or compute the tool result. Calling `append_messages()` inside the loop tells the runner you’re managing history yourself, so include the assistant message and tool result in what you append.

    ```python
    runner = client.beta.messages.tool_runner(
        model="claude-opus-5-6",
        max_tokens=1024,
        max_iterations=10,
        tools=[get_weather],
        messages=[{"role": "user", "content": "What's the weather in San Francisco?"}],
    )

    for message in runner:
        if message.stop_reason != "tool_use":
            # No tool call to run: leave state untouched so the loop can exit.
            continue

        tool_response = runner.generate_tool_call_response()
        if tool_response is not None:
            # append_messages() flags state as modified, so the runner skips its
            # automatic append for this iteration. Append the assistant message and
            # tool result yourself, plus any follow-up.
            runner.append_messages(
                message,
                tool_response,
                {"role": "user", "content": "Please be concise."},
            )
    ```

    To change request parameters such as `max_tokens` without taking over message history, use `set_messages_params()`. The runner still appends the assistant message and tool result automatically.

    ```python
    for message in runner:
        runner.set_messages_params(lambda params: {**params, "max_tokens": 2048})
    ```
  </Tab>

  <Tab title="TypeScript">
    Use `runner.params` to read the current request parameters and `setMessagesParams()` to replace them. Calling `setMessagesParams()` or `pushMessages()` inside the loop tells the runner you’re managing state yourself: the assistant message and tool result from this iteration are dropped, and the next request goes out with your state.

    The following example retries a truncated response with a larger `max_tokens` budget.

    ```typescript
    const runner = client.beta.messages.toolRunner({
      model: "claude-opus-5-6",
      max_tokens: 1024,
      max_iterations: 10,
      tools: [getWeatherTool],
      messages: [
        {
          role: "user",
          content: "Give me a detailed weather report for every major US city."
        }
      ]
    });

    const MAX_TOKEN_CEILING = 8192;

    for await (const message of runner) {
      if (message.stop_reason === "max_tokens") {
        const current = runner.params.max_tokens;
        if (current >= MAX_TOKEN_CEILING) {
          console.warn(`Hit ceiling (${MAX_TOKEN_CEILING}); stopping.`);
          break;
        }
        const doubled = Math.min(current * 2, MAX_TOKEN_CEILING);
        console.log(`Response truncated at ${current} tokens; retrying with ${doubled}.`);
        // Bump the budget. setMessagesParams() flags state as modified, so the
        // runner does NOT append the truncated message. The next iteration retries
        // the same turn with the larger budget.
        runner.setMessagesParams((params) => ({ ...params, max_tokens: doubled }));
      }
      // Otherwise leave state untouched so the runner auto-appends and continues.
    }
    ```
  </Tab>

  <Tab title="C#">
    Calling `SetParams()` or `PushMessages()` flags state as modified, which causes the runner to skip its auto-append for that turn. The runner doesn’t run that turn’s tool calls. When you take over, push the assistant message and a tool result yourself. Otherwise, the conversation won’t make forward progress. The C# runner exits after any stop reason other than `tool_use`, `pause_turn`, or `compaction`, even if you changed its state. Change state only when the stop reason is `tool_use`.

    ```csharp
    var runner = client.Beta.Messages.ToolRunner(
        new MessageCreateParams
        {
            Model = Model.ClaudeOpus5_6,
            MaxTokens = 1024,
            Messages = [new BetaUserMessageParam { Content = "What's the weather in San Francisco?" }],
        },
        [getWeatherTool],
        maxIterations: 10
    );

    await foreach (var message in runner)
    {
        var toolUseBlock = message
            .Content.Select(block => block.TryPickToolUse(out var toolUse) ? toolUse : null)
            .FirstOrDefault(toolUse => toolUse is not null);

        if (message.StopReason != "tool_use" || toolUseBlock is null)
        {
            // No tool call to run: leave state untouched so the loop exits normally.
            continue;
        }

        // Run the tool yourself and build the result block.
        var toolResult = new BetaToolResultBlockParam(toolUseBlock.ID)
        {
            Content = await getWeatherTool.ExecuteAsync(toolUseBlock, default),
        };

        // PushMessages() flags state as modified; the runner skips its auto-append.
        // Supply the assistant turn and the tool result yourself, then add a follow-up.
        runner.PushMessages(
            new BetaAssistantMessageParam
            {
                Content = new BetaMessageContentParam(
                    JsonSerializer.SerializeToElement(
                        message.Content.Select(block => block.Json).ToArray()
                    )
                ),
            },
            new BetaUserMessageParam { Content = new List<BetaContentBlockParam> { toolResult } },
            new BetaUserMessageParam { Content = "Please be concise in your response." }
        );
    }
    ```
  </Tab>

  <Tab title="Go">
    The Go runner exposes parameters as a public `Params` field. Changes you make to `runner.Params` between calls to `NextMessage(ctx)` apply to the next API request. Unlike the other SDKs, the Go runner always appends the assistant message and tool results. Modifying `Params` does not suppress that step.

    ```go
    runner := client.Beta.Messages.NewToolRunner(
    	[]anthropic.BetaTool{getWeather},
    	anthropic.BetaToolRunnerParams{
    		BetaMessageNewParams: anthropic.BetaMessageNewParams{
    			Model:     anthropic.ModelClaudeOpus5_6,
    			MaxTokens: 1024,
    			Messages: []anthropic.BetaMessageParam{
    				anthropic.NewBetaUserMessage(anthropic.NewBetaTextBlock(
    					"What's the weather in San Francisco?",
    				)),
    			},
    		},
    		MaxIterations: 10,
    	},
    )

    for {
    	message, err := runner.NextMessage(ctx)
    	if err != nil {
    		log.Fatal(err)
    	}
    	if message == nil {
    		break // conversation complete
    	}

    	// The Go runner always appends the assistant message and tool results.
    	// Param changes here apply to the next iteration.
    	runner.Params.MaxTokens = 2048
    }
    ```
  </Tab>

  <Tab title="Java">
    Use `runner.params()` to read the current parameters and `runner.setNextParams()` to replace them for the next iteration. When you call `setNextParams()` inside the loop, the runner skips its automatic append. The just-yielded message is discarded, and the next iteration sends your new parameters unchanged.

    The following example retries a turn that hit the token limit by doubling `max_tokens`. Mutating only on the `max_tokens` branch keeps the loop converging: turns that complete normally fall through, and the runner auto-appends and exits when there are no more tool calls.

    ```java
    BetaToolRunner runner = client.beta()
        .messages()
        .toolRunner(ToolRunnerCreateParams.builder()
            .initialMessageParams(MessageCreateParams.builder()
                .model(Model.CLAUDE_OPUS_5_6)
                .maxTokens(1024)
                .addUserMessage("Give me a detailed weather report for every major US city.")
                .addTool(getWeather)
                .build())
            .maxIterations(10L)
            .build());

    long ceiling = 8192;

    for (BetaMessage message : runner) {
        if (BetaStopReason.MAX_TOKENS.equals(message.stopReason().orElse(null))) {
            long current = runner.params().maxTokens();
            if (current >= ceiling) {
                IO.println("Hit ceiling (" + ceiling + "), accepting truncated response.");
                break;
            }
            long doubled = Math.min(current * 2, ceiling);
            IO.println("Response truncated at " + current + " tokens, retrying with " + doubled + ".");

            // Calling setNextParams() flags this turn as user-managed: the runner
            // does NOT auto-append the truncated message, so the next iteration
            // re-sends the same conversation prefix with the larger budget.
            runner.setNextParams(runner.params().toBuilder()
                .maxTokens(doubled)
                .build());
        }
        // No mutation on a normal turn: the runner auto-appends and continues.
    }
    ```
  </Tab>

  <Tab title="PHP">
    Use `setMessagesParams()` and `pushMessages()` to modify the runner’s state, and `getParams()` to read it. Calling either setter inside the loop tells the runner to skip its automatic append, so the conversation continues from your modified state instead.

    The following example doubles `max_tokens` and retries when a response is cut off.

    ```php
    use Anthropic\Beta\Messages\BetaStopReason;

    $runner = $client->beta->messages->toolRunner(
        maxTokens: 1024,
        messages: [
            ['role' => 'user', 'content' => 'Give a detailed weather report for every major US city.'],
        ],
        model: Model::CLAUDE_OPUS_5_6,
        tools: [$getWeather],
        maxIterations: 10,
    );

    $maxTokenCeiling = 8192;

    foreach ($runner as $message) {
        if ($message->stopReason === BetaStopReason::MAX_TOKENS->value) {
            $current = $runner->getParams()['maxTokens'];

            if ($current >= $maxTokenCeiling) {
                echo "Hit ceiling ({$maxTokenCeiling}), accepting truncated response.\n";
                break;
            }

            $doubled = min($current * 2, $maxTokenCeiling);
            echo "Response truncated at {$current} tokens, retrying with {$doubled}.\n";

            // Calling setMessagesParams() inside the loop tells the runner to skip
            // its automatic append. The truncated message is discarded; the next
            // iteration retries with the larger budget.
            // Keys are camelCase, matching the toolRunner() named parameters.
            $runner->setMessagesParams(['maxTokens' => $doubled]);
        }
    }
    ```
  </Tab>

  <Tab title="Ruby">
    Use `next_message` for step-by-step control. By the time `next_message` returns, the assistant message and tool result for that turn are already appended. Use `feed_messages` to inject follow-up messages between turns, and `runner.params.update(...)` to change request parameters in place.

    You take over message history when, from inside an `each_message` or `each_streaming` block, you reassign `runner.params[:messages]` or call `feed_messages`. The following pattern calls `feed_messages` between `next_message` calls, which does not take over.

    ```ruby
    runner = client.beta.messages.tool_runner(
      model: Anthropic::Model::CLAUDE_OPUS_5_6,
      max_tokens: 1024,
      max_iterations: 10,
      tools: [GetWeather.new],
      messages: [{role: "user", content: "What's the weather in San Francisco?"}]
    )

    # Step the runner once. The assistant message and tool result are appended
    # to runner.params[:messages] before next_message returns.
    message = runner.next_message
    puts message.content

    # Inject a follow-up before continuing. feed_messages takes a splat, not an array.
    runner.feed_messages({role: "user", content: "Also check Boston."})

    # Change parameters in place. Reassigning runner.params[:messages] takes over
    # message history only when it happens inside an each_message or each_streaming block.
    runner.params.update(max_tokens: 2048)

    runner.run_until_finished
    ```
  </Tab>

  <Tab title="Rust">
    The Rust SDK doesn’t have a tool runner. Use the [manual loop](https://platform.claude.com/docs/en/agents-and-tools/tool-use/handle-tool-calls) instead.
  </Tab>
</Tabs>

### Changing the request mid-loop

During the loop, you can change the output token limit. Depending on your SDK, you can also [append messages or retry a turn](https://platform.claude.com/docs/en/agents-and-tools/tool-use/tool-runner#taking-over-message-history) and [edit a tool result](https://platform.claude.com/docs/en/agents-and-tools/tool-use/tool-runner#modifying-tool-results) before it’s first sent. To shorten the history, [compact the conversation](https://platform.claude.com/docs/en/agents-and-tools/tool-use/tool-runner#automatic-context-management).

On models that support [mid-conversation system messages and tool changes](https://platform.claude.com/docs/en/build-with-claude/mid-conversation-system-messages), you can also do the following:

* **Change instructions:** [Take over the message history](https://platform.claude.com/docs/en/agents-and-tools/tool-use/tool-runner#taking-over-message-history) and [append a system message](https://platform.claude.com/docs/en/build-with-claude/preserved-thinking/change-tools-or-instructions#new-instructions) after the turn’s tool results.
* **Add or remove tools:** Call the runner’s `add_tools()` (TypeScript and PHP: `addTools()`; Java: `addTool()`; C# and Go: `AddTools()`) or `remove_tools()` (TypeScript and PHP: `removeTools()`; Java: `removeTool()`; C# and Go: `RemoveTools()`) helper. Both need a runner created with the `inline-tools-2026-09-15` beta, on a [platform that accepts it](https://platform.claude.com/docs/en/build-with-claude/mid-conversation-system-messages#mid-conversation-tool-changes).
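
When you change instructions, the order of the appended messages matters. The following minimal sketch builds them in that order. `turn_with_new_instructions` and the sample messages are hypothetical.

```python
def turn_with_new_instructions(assistant_message, tool_response, instructions):
    """Hypothetical helper: the system message goes after the turn's tool results."""
    return [
        assistant_message,
        tool_response,
        # A mid-conversation system message uses the "system" role.
        {"role": "system", "content": instructions},
    ]


# Placeholder messages that stand in for a real assistant turn and tool response.
to_append = turn_with_new_instructions(
    {"role": "assistant", "content": "tool call"},
    {"role": "user", "content": "tool result"},
    "Report temperatures in Celsius from now on.",
)
print([message["role"] for message in to_append])  # ['assistant', 'user', 'system']
```

In a Python loop, you could pass the list to `runner.append_messages(*to_append)`, which takes over message history for that iteration.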

Avoid editing what the runner already sent. An edit can fail for two reasons:

* **Message threads:** The runner uses a [message thread](https://platform.claude.com/docs/en/build-with-claude/message-threads) by default where threads are available. On a thread, you can’t edit the system prompt, the tools, or the [fixed parameters](https://platform.claude.com/docs/en/build-with-claude/message-threads#what-to-send). To lift this limit, [create the runner without a thread](https://platform.claude.com/docs/en/build-with-claude/message-threads#sdk-helper-more).
* **Preserved thinking:** On [models with preserved thinking](https://platform.claude.com/docs/en/build-with-claude/preserved-thinking/prefix-checks#outcomes), editing the system prompt, the tools, or an earlier message invalidates the thinking blocks after it. The next request can get a 400 error, even if you didn’t ask for thinking.
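
One way to catch such edits early is to compare your updated parameters with a snapshot of what was sent. This is a minimal sketch, not an SDK check: `edits_sent_content` and the sample parameters are hypothetical, and it covers only the system prompt, the tools, and earlier messages, not a thread’s fixed parameters.

```python
import copy


def edits_sent_content(sent, updated):
    """Hypothetical check: True if `updated` changes content that was already sent."""
    if any(sent.get(key) != updated.get(key) for key in ("system", "tools")):
        return True
    # Appending is fine, so the sent messages must stay an unchanged prefix.
    prefix = updated["messages"][: len(sent["messages"])]
    return prefix != sent["messages"]


params = {
    "system": "You are a weather assistant.",
    "max_tokens": 1024,
    "messages": [{"role": "user", "content": "What's the weather in San Francisco?"}],
}
# Deep-copy the snapshot so that later in-place changes don't alter it too.
sent = copy.deepcopy(params)

params["max_tokens"] = 2048
params["messages"].append({"role": "user", "content": "Also check Boston."})
after_append = edits_sent_content(sent, params)

params["system"] = "You are a travel assistant."
after_system_edit = edits_sent_content(sent, params)

print(after_append, after_system_edit)  # False True
```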

### Compacting long conversations

The tool runner supports two kinds of compaction. [Choose how to compact](https://platform.claude.com/docs/en/build-with-claude/compaction#choose-how-to-compact) compares them.

* [Compaction at a token threshold](https://platform.claude.com/docs/en/build-with-claude/compaction-threshold): when the conversation reaches a token threshold that you can set, the API summarizes it. The runner automatically sends the summary back on its later requests, so the task can continue beyond the context window. Add an entry of type [`compact_20260112`](https://platform.claude.com/docs/en/api/beta/messages#beta_compact_20260112_edit) to the `edits` array of the runner’s [`context_management`](https://platform.claude.com/docs/en/api/beta/messages/create#create.context_management) request parameter. Create the runner with the `compact-2026-01-12` beta, because the runner doesn’t add it.
* [Compaction on demand](https://platform.claude.com/docs/en/build-with-claude/compaction-on-demand): you choose when to compact. Call the runner’s `compact_before_next_turn()` (Ruby: `compact_before_next_turn`; TypeScript, Java, and PHP: `compactBeforeNextTurn()`; C# and Go: `CompactBeforeNextTurn()`) helper, and the runner compacts before its next turn. [Compact in a loop](https://platform.claude.com/docs/en/build-with-claude/compaction-on-demand#compact-in-a-loop) shows the call and names the beta header that it needs.

A runner can’t compact on demand while its `context_management` holds a `compact_20260112` entry, so use only one kind of compaction per runner.
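
The following minimal sketch builds the parameters for threshold compaction and checks whether on-demand compaction is still allowed. Both helper functions are hypothetical. The `betas` parameter name, the `trigger` shape, and the threshold value are assumptions, so confirm them in the linked API reference.

```python
def threshold_compaction_params(threshold_tokens):
    """Hypothetical helper: extra runner parameters for threshold compaction."""
    return {
        # The runner doesn't add this beta for you. `betas` is an assumed name.
        "betas": ["compact-2026-01-12"],
        "context_management": {
            "edits": [
                {
                    "type": "compact_20260112",
                    # Assumed shape for setting the token threshold.
                    "trigger": {"type": "input_tokens", "value": threshold_tokens},
                }
            ]
        },
    }


def can_compact_on_demand(params):
    """Hypothetical check: False when a compact_20260112 entry is present."""
    edits = params.get("context_management", {}).get("edits", [])
    return all(edit["type"] != "compact_20260112" for edit in edits)


compaction = threshold_compaction_params(100_000)  # illustrative threshold
print(can_compact_on_demand(compaction))  # False
print(can_compact_on_demand({}))  # True
```

Under those assumptions, you could unpack the result into the runner call, as in `client.beta.messages.tool_runner(..., **compaction)`.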

### Debugging tool execution

When a tool throws an exception, the tool runner catches it and returns the error to Claude as a tool result with `is_error: true`. The tool result carries the exception’s message (in Python, its type and message), not the full stack trace.
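
The following minimal sketch approximates that wrapping so you can see the shape of the result. It’s not the SDK’s code: `run_tool`, `lookup_weather`, and the `Type: message` text format are the sketch’s own.

```python
def run_tool(tool, tool_use_id, tool_input):
    """Hypothetical wrapper: turn an exception into an error tool result."""
    try:
        content = tool(**tool_input)
    except Exception as exc:
        return {
            "type": "tool_result",
            "tool_use_id": tool_use_id,
            # Exception type and message, without the stack trace.
            "content": f"{type(exc).__name__}: {exc}",
            "is_error": True,
        }
    return {"type": "tool_result", "tool_use_id": tool_use_id, "content": content}


def lookup_weather(location):
    # Hypothetical tool that always fails.
    raise ValueError(f"Unknown location: {location}")


result = run_tool(lookup_weather, "toolu_example", {"location": "Atlantis"})
print(result["content"])  # ValueError: Unknown location: Atlantis
```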

What the SDK logs is language-specific. The Python SDK logs the full exception, including its stack trace, through the standard `logging` module whenever a tool raises an unhandled exception. The Python, TypeScript, and Java SDKs read the `ANTHROPIC_LOG` environment variable to turn on the SDK’s logging, which includes request and response detail:

```bash
# Log at info level
export ANTHROPIC_LOG=info

# Log at debug level for more verbose output
export ANTHROPIC_LOG=debug
```

The Go, Ruby, C#, and PHP SDKs don’t read `ANTHROPIC_LOG`. Outside Python, no SDK logs a failed tool: to see why a tool failed, catch and log the exception inside the tool function before returning or rethrowing it.
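
The catch, log, and rethrow pattern might look like the following sketch. It’s written in Python for brevity, although the Python SDK already logs these exceptions, so port it to your SDK’s language. `log_failures`, the logger name, and the sample tool are hypothetical.

```python
import functools
import logging

logger = logging.getLogger("my_app.tools")  # hypothetical logger name


def log_failures(tool):
    """Hypothetical decorator: log the stack trace, then rethrow the exception."""

    @functools.wraps(tool)  # keeps the tool's name and docstring
    def wrapper(*args, **kwargs):
        try:
            return tool(*args, **kwargs)
        except Exception:
            logger.exception("Tool %s failed", tool.__name__)
            # Rethrow so the runner still reports the error to Claude.
            raise

    return wrapper


@log_failures
def get_weather(location: str) -> str:
    """Hypothetical tool that rejects an empty location."""
    if not location:
        raise ValueError("location is required")
    return f"Sunny in {location}"


print(get_weather("San Francisco"))  # Sunny in San Francisco
```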

### Intercepting tool errors

By default, the tool runner passes tool errors back to Claude, which decides how to respond. You can intercept errors instead, for example, to stop execution early or to apply your own error handling.

<Tabs exclude="shell">
  <Tab title="Python">
    ```python
    import json

    import anthropic

    client = anthropic.Anthropic()
    # ...
    runner = client.beta.messages.tool_runner(
        model="claude-opus-5-6",
        max_tokens=1024,
        tools=[my_tool],
        messages=[{"role": "user", "content": "Run my_tool with the query 'hello'."}],
    )

    for message in runner:
        tool_response = None
        if message.stop_reason == "tool_use":
            tool_response = runner.generate_tool_call_response()

        if tool_response is not None:
            # tool_response is a dict: {"role": "user", "content": [...]}
            # Check if any tool result has an error
            for block in tool_response["content"]:
                if block.get("is_error"):
                    # Option 1: Raise an exception to stop the loop
                    raise RuntimeError(f"Tool failed: {json.dumps(block['content'])}")

                    # Option 2: Log and continue (let Claude handle it)
                    # logger.error(f"Tool error: {json.dumps(block['content'])}")

        # Process the message normally
        print(message.content)
    ```

    <Note>
      Call `runner.generate_tool_call_response()` in the loop to get the tool results and check them for errors before the runner sends them to Claude.
    </Note>
  </Tab>

  <Tab title="TypeScript">
    ```typescript
    import Anthropic from "@anthropic-ai/sdk";

    const client = new Anthropic();
    // ...
    const runner = client.beta.messages.toolRunner({
      model: "claude-opus-5-6",
      max_tokens: 1024,
      tools: [myTool],
      messages: [{ role: "user", content: "Run my_tool with the query 'hello'." }]
    });

    for await (const message of runner) {
      const toolResultMessage =
        message.stop_reason === "tool_use" ? await runner.generateToolResponse() : null;

      if (toolResultMessage && typeof toolResultMessage.content !== "string") {
        // Check if any tool result has an error
        for (const block of toolResultMessage.content) {
          if (block.type === "tool_result" && block.is_error) {
            // Option 1: Throw to stop the loop
            throw new Error(`Tool failed: ${JSON.stringify(block.content)}`);

            // Option 2: Log and continue (let Claude handle it)
            // console.error(`Tool error: ${JSON.stringify(block.content)}`);
          }
        }
      }

      // Process the message normally
      console.log(message.content);
    }
    ```

    <Note>
      Call `runner.generateToolResponse()` in the loop to get the tool results and check them for errors before the runner sends them to Claude.
    </Note>
  </Tab>

  <Tab title="C#">
    The C# tool runner doesn’t expose a hook for inspecting the tool result before it’s sent to Claude. To control error content, throw `BetaToolError` from inside the tool body. The runner converts it to a `tool_result` with `is_error: true` and the content you supply.

    ```csharp
    var client = new AnthropicClient();

    var getWeatherTool = new BetaRunnableTool
    {
        Name = "get_weather",
        Definition = new BetaTool
        {
            Name = "get_weather",
            Description = "Get the current weather in a given location.",
            InputSchema = new InputSchema
            {
                Properties = new Dictionary<string, JsonElement>
                {
                    ["location"] = JsonSerializer.SerializeToElement(new { type = "string" }),
                },
                Required = ["location"],
            },
        },
        Run = async (toolUse, cancellationToken) =>
        {
            try
            {
                return await CallExternalWeatherService(
                    toolUse.Input["location"].GetString()!,
                    cancellationToken
                );
            }
            catch (HttpRequestException ex)
            {
                // Log here if you need to inspect the failure before Claude sees it.
                throw new BetaToolError($"Weather service unavailable: {ex.Message}");
            }
        },
    };

    var runner = client.Beta.Messages.ToolRunner(
        new MessageCreateParams
        {
            Model = Model.ClaudeOpus5_6,
            MaxTokens = 1024,
            Messages = [new BetaUserMessageParam { Content = "What's the weather in San Francisco?" }],
        },
        [getWeatherTool]
    );

    Console.WriteLine(await runner.RunUntilDoneAsync());
    ```
  </Tab>

  <Tab title="Go">
    Intercepting tool errors before they’re sent to Claude is not currently supported in the Go SDK. The runner converts an error returned from your handler into a tool result with `is_error: true` internally. To customize the error content, catch the error inside your handler and return a result instead of returning the error.
  </Tab>

  <Tab title="Java">
    Intercepting tool errors before they’re sent to Claude is not currently supported in the Java SDK. The runner catches any exception thrown from a tool’s function and converts it into a tool result with `is_error: true` automatically. To control the error content, catch the exception inside the function and return your own content.
  </Tab>

  <Tab title="PHP">
    The PHP tool runner does not currently expose tool results before they are appended. Exceptions thrown from a tool’s `run` closure are caught and sent to Claude as tool results with `is_error: true` automatically. To inspect or replace error content, use the manual `pushMessages()` pattern shown in [Modifying tool results](https://platform.claude.com/docs/en/agents-and-tools/tool-use/tool-runner#modifying-tool-results).
  </Tab>

  <Tab title="Ruby">
    ```ruby
    require "anthropic"

    client = Anthropic::Client.new
    # ...
    runner = client.beta.messages.tool_runner(
      model: Anthropic::Model::CLAUDE_OPUS_5_6,
      max_tokens: 1024,
      tools: [MyTool.new],
      messages: [{role: "user", content: "Run my_tool with the query 'hello'."}]
    )

    loop do
      message = runner.next_message
      break unless message

      # By the time next_message returns, the runner has run this turn's tools and
      # appended their results as the last (user-role) message. Inspect them here,
      # before the next request sends them to Claude.
      tool_results = runner.params[:messages].last

      if tool_results && tool_results[:role] == :user && tool_results[:content].is_a?(Array)
        tool_results[:content].each do |block|
          if block[:type] == :tool_result && block[:is_error]
            # Option 1: Raise an exception to stop the loop
            raise "Tool failed: #{block[:content]}"

            # Option 2: Log and continue (let Claude handle it)
            # logger.error("Tool error: #{block[:content]}")
          end
        end
      end

      puts message.content
      break if message.stop_reason != :tool_use
    end
    ```

    <Note>
      The Ruby tool runner has no hook that returns the tool results. Once `runner.next_message` returns, they are the last entry in `runner.params[:messages]`, so check them there before the next request sends them to Claude.
    </Note>
  </Tab>

  <Tab title="Rust">
    The Rust SDK doesn’t have a tool runner. Use the [manual loop](https://platform.claude.com/docs/en/agents-and-tools/tool-use/handle-tool-calls) instead.
  </Tab>
</Tabs>
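
For SDKs without an interception hook, such as Go and Java, the workaround is to catch the error inside the tool and return your own content. The following minimal sketch shows the pattern in Python for brevity. `fetch_weather` and `get_weather` are hypothetical.

```python
def fetch_weather(location):
    # Hypothetical external call that fails.
    raise ConnectionError("connection timed out")


def get_weather(location, fetch=fetch_weather):
    """Hypothetical tool: replace an expected failure with content you control."""
    try:
        return fetch(location)
    except ConnectionError as exc:
        # Catch only the failure you expect. Other exceptions reach the runner.
        return f"Weather service unavailable for {location}: {exc}"


print(get_weather("Boston"))
# Weather service unavailable for Boston: connection timed out
```

Because the tool returns normally, the runner has no exception to convert, so the result likely won’t carry `is_error: true`. State the failure clearly in the text you return.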

### Modifying tool results

You can modify tool results before they’re sent back to Claude. This is useful for adding metadata such as `cache_control` to enable [prompt caching](https://platform.claude.com/docs/en/build-with-claude/prompt-caching) on tool results, or for transforming the tool output.

<Tabs exclude="shell">
  <Tab title="Python">
    ```python
    import anthropic

    client = anthropic.Anthropic()
    # ...
    runner = client.beta.messages.tool_runner(
        model="claude-opus-5-6",
        max_tokens=1024,
        tools=[search_documents],
        messages=[
            {
                "role": "user",
                "content": "Search for information about the climate of San Francisco",
            }
        ],
    )

    for message in runner:
        tool_response = None
        if message.stop_reason == "tool_use":
            tool_response = runner.generate_tool_call_response()

        if tool_response is not None:
            # tool_response is a dict: {"role": "user", "content": [...]}
            # Modify the tool result to add cache control
            for block in tool_response["content"]:
                if block["type"] == "tool_result":
                    # Add cache_control to cache this tool result
                    block["cache_control"] = {"type": "ephemeral"}

            # Append the modified response (this prevents auto-append of the original)
            runner.append_messages(message, tool_response)

        print(message.content)
    ```

    <Note>
      Call `runner.generate_tool_call_response()` to get the tool result, modify it, and pass it to `runner.append_messages()` so the runner does not append the original.
    </Note>
  </Tab>

  <Tab title="TypeScript">
    ```typescript
    import Anthropic from "@anthropic-ai/sdk";

    const client = new Anthropic();
    // ...
    const runner = client.beta.messages.toolRunner({
      model: "claude-opus-5-6",
      max_tokens: 1024,
      tools: [searchDocuments],
      messages: [
        { role: "user", content: "Search for information about the climate of San Francisco" }
      ]
    });

    for await (const message of runner) {
      const toolResultMessage =
        message.stop_reason === "tool_use" ? await runner.generateToolResponse() : null;

      if (toolResultMessage && typeof toolResultMessage.content !== "string") {
        // Modify the tool result to add cache control
        for (const block of toolResultMessage.content) {
          if (block.type === "tool_result") {
            // Add cache_control to cache this tool result
            block.cache_control = { type: "ephemeral" };
          }
        }
        // No pushMessages call needed: the runner auto-appends both the assistant
        // message and the (now-mutated) cached tool response.
      }

      console.log(message.content);
    }
    ```

    <Note>
      Call `runner.generateToolResponse()` to get the tool result, then modify it in place. The runner appends the modified result for you.
    </Note>
  </Tab>

  <Tab title="C#">
    Modifying tool results before they’re appended (for example, to add `cache_control`) is not currently supported in the C# SDK. The runner constructs the `tool_result` block internally and provides no hook to alter it.
  </Tab>

  <Tab title="Go">
    The Go runner does not expose a hook to modify the outer `tool_result` block. You can, however, set `cache_control` on the inner content blocks your handler returns.

    ```go
    client := anthropic.NewClient()
    ctx := context.Background()

    searchDocuments, err := toolrunner.NewBetaToolFromJSONSchema(
    	"search_documents",
    	"Search documents for relevant information.",
    	func(ctx context.Context, input SearchDocumentsInput) (anthropic.BetaToolResultBlockParamContentUnion, error) {
    		return anthropic.BetaToolResultBlockParamContentUnion{
    			OfText: &anthropic.BetaTextBlockParam{
    				Text: fmt.Sprintf("Found 3 documents matching: %s", input.Query),
    				// Set cache_control on the inner content block. The outer
    				// tool_result block's cache_control is not currently
    				// settable through the Go runner.
    				CacheControl: anthropic.NewBetaCacheControlEphemeralParam(),
    			},
    		}, nil
    	},
    )
    if err != nil {
    	log.Fatal(err)
    }

    runner := client.Beta.Messages.NewToolRunner(
    	[]anthropic.BetaTool{searchDocuments},
    	anthropic.BetaToolRunnerParams{
    		BetaMessageNewParams: anthropic.BetaMessageNewParams{
    			Model:     anthropic.ModelClaudeOpus5_6,
    			MaxTokens: 1024,
    			Messages: []anthropic.BetaMessageParam{
    				anthropic.NewBetaUserMessage(anthropic.NewBetaTextBlock(
    					"Search for information about the climate of San Francisco",
    				)),
    			},
    		},
    	},
    )

    finalMessage, err := runner.RunToCompletion(ctx)
    if err != nil {
    	log.Fatal(err)
    }
    fmt.Println(finalMessage)
    ```
  </Tab>

  <Tab title="Java">
    To set `cache_control` on a tool result, build the returned `BetaToolResultBlockParam.Content` with `ofBlocks()` instead of `ofString()` and set `cacheControl` on the inner text block. The runner does not currently support setting `cache_control` on the outer `tool_result` block.

    ```java
    @JsonClassDescription("Search documents for relevant information")
    static class SearchDocuments {
        @JsonPropertyDescription("Search query")
        public String query;
    }

    BetaRunnableTool searchDocuments = BetaRunnableTool.of(SearchDocuments.class, input -> {
        String largeResult = "..."; // a long document worth caching
        return BetaToolResultBlockParam.Content.ofBlocks(List.of(
            BetaToolResultBlockParam.Content.Block.ofText(
                BetaTextBlockParam.builder()
                    .text(largeResult)
                    .cacheControl(BetaCacheControlEphemeral.builder().build())
                    .build())));
    });

    void main() {
        AnthropicClient client = AnthropicOkHttpClient.fromEnv();

        BetaToolRunner runner = client.beta()
            .messages()
            .toolRunner(MessageCreateParams.builder()
                .model(Model.CLAUDE_OPUS_5_6)
                .maxTokens(1024)
                .addUserMessage("Search for information about the climate of San Francisco")
                .addTool(searchDocuments)
                .build());

        for (BetaMessage message : runner) {
            IO.println(message);
        }
    }
    ```
  </Tab>

  <Tab title="PHP">
    The PHP tool runner has no callback to mutate the auto-generated `tool_result` block. To add fields such as `cache_control`, build the tool result yourself and push it with `pushMessages()`. That call skips the runner’s auto-append for the turn, so push both the assistant message and the tool results.

    ```php
    $client = new Client();
    // ...
    $runner = $client->beta->messages->toolRunner(
        maxTokens: 1024,
        messages: [
            ['role' => 'user', 'content' => 'Search for information about the climate of San Francisco.'],
        ],
        model: Model::CLAUDE_OPUS_5_6,
        tools: [$searchDocuments],
    );

    foreach ($runner as $message) {
        $toolResults = [];
        foreach ($message->content as $block) {
            if ($block instanceof \Anthropic\Beta\Messages\BetaToolUseBlock) {
                $toolResults[] = [
                    'type' => 'tool_result',
                    'tool_use_id' => $block->id,
                    'content' => $searchDocuments->run($block->input),
                    // Add cache_control to cache this tool result
                    'cache_control' => ['type' => 'ephemeral'],
                ];
            }
        }

        if ($toolResults !== []) {
            // pushMessages() flags state as mutated, so the runner skips its
            // automatic append. Push the assistant message and tool results.
            $runner->pushMessages(
                ['role' => 'assistant', 'content' => $message->content],
                ['role' => 'user', 'content' => $toolResults],
            );
        }
        // No tool call: leave state untouched so the loop exits.
    }
    ```
  </Tab>

  <Tab title="Ruby">
    ```ruby
    require "anthropic"

    client = Anthropic::Client.new
    # ...
    runner = client.beta.messages.tool_runner(
      model: Anthropic::Model::CLAUDE_OPUS_5_6,
      max_tokens: 1024,
      tools: [SearchDocuments.new],
      messages: [{role: "user", content: "Search for information about the climate of San Francisco"}]
    )

    loop do
      message = runner.next_message
      break unless message

      # After a tool call, the runner appends the tool results as the last
      # entry in the messages array. Modify them here before the next request.
      tool_results_message = runner.params[:messages].last

      if tool_results_message && tool_results_message[:role] == :user && tool_results_message[:content].is_a?(Array)
        tool_results_message[:content].each do |block|
          if block[:type] == :tool_result
            # Modify the tool result to add cache control
            block[:cache_control] = {type: "ephemeral"}
          end
        end
      end

      puts message.content
      break if message.stop_reason != :tool_use
    end
    ```

    <Note>
      The Ruby tool runner has no hook that returns the tool results. Once `runner.next_message` returns, the last entry in `runner.params[:messages]` is the user message that holds them, so modify them there before the next request sends them to Claude.
    </Note>
  </Tab>

  <Tab title="Rust">
    The Rust SDK doesn’t have a tool runner. Use the [manual loop](https://platform.claude.com/docs/en/agents-and-tools/tool-use/handle-tool-calls) instead.
  </Tab>
</Tabs>
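
The SDK examples place `cache_control` at two different levels: Java sets it on the text block inside the result, while PHP and Ruby set it on the outer `tool_result` block. The following minimal Python sketch builds both shapes as plain dictionaries so you can compare them. The helper names and the `toolu_example` ID are hypothetical and aren’t part of any SDK.

```python
import json


def result_cached_on_outer_block(tool_use_id: str, text: str) -> dict:
    """Hypothetical helper: cache_control on the tool_result block (PHP, Ruby)."""
    return {
        "type": "tool_result",
        "tool_use_id": tool_use_id,
        "content": text,
        "cache_control": {"type": "ephemeral"},
    }


def result_cached_on_inner_block(tool_use_id: str, text: str) -> dict:
    """Hypothetical helper: cache_control on the inner text block (Java)."""
    return {
        "type": "tool_result",
        "tool_use_id": tool_use_id,
        # Content must be a list of blocks so the text block can carry the field
        "content": [
            {"type": "text", "text": text, "cache_control": {"type": "ephemeral"}}
        ],
    }


# "toolu_example" is a placeholder for the id of the matching tool_use block
outer = result_cached_on_outer_block("toolu_example", "long search result")
inner = result_cached_on_inner_block("toolu_example", "long search result")

# Tool results are sent back to Claude inside a user message
for block in (outer, inner):
    print(json.dumps({"role": "user", "content": [block]}, indent=2))
```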

<Tip>
  Adding `cache_control` to tool results is particularly useful when tools return large amounts of data (such as document search results) that you want to cache for subsequent API calls. See [Prompt caching](https://platform.claude.com/docs/en/build-with-claude/prompt-caching) for more details on caching strategies.
</Tip>
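
A request can define at most four cache breakpoints, so marking every tool result can exceed the limit in a long loop. One way to stay under it is to keep the marker on only the newest result. This sketch assumes the history is a list of plain dictionaries with `cache_control` on the outer `tool_result` block. The `move_cache_breakpoint` helper and the sample IDs are hypothetical.

```python
def move_cache_breakpoint(messages: list[dict]) -> None:
    """Hypothetical helper: keep cache_control on the newest tool_result only."""
    latest = None
    for message in messages:
        content = message["content"]
        # Tool results live in user messages whose content is a list of blocks
        if message["role"] != "user" or not isinstance(content, list):
            continue
        for block in content:
            if isinstance(block, dict) and block.get("type") == "tool_result":
                block.pop("cache_control", None)  # clear older breakpoints
                latest = block
    if latest is not None:
        latest["cache_control"] = {"type": "ephemeral"}


# Placeholder history; assistant turns are omitted for brevity
first = {
    "type": "tool_result",
    "tool_use_id": "toolu_1",
    "content": "first result",
    "cache_control": {"type": "ephemeral"},
}
second = {"type": "tool_result", "tool_use_id": "toolu_2", "content": "second result"}
history = [
    {"role": "user", "content": "Search for the climate of San Francisco"},
    {"role": "user", "content": [first]},
    {"role": "user", "content": [second]},
]

move_cache_breakpoint(history)
print("cache_control" in first, "cache_control" in second)  # False True
```

A breakpoint covers the prompt prefix up to and including the marked block, so earlier tool results remain part of the cached prefix after the marker moves.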

## Streaming

Enable streaming to process each turn’s response incrementally. Each iteration of the runner yields a stream object for one API call, and you iterate that stream to receive its events.
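
The result is a nested loop: an outer loop over turns and an inner loop over events. As a minimal sketch, the following code collects the text of each turn. It uses hand-built stand-in events instead of a live runner, and assumes they mirror the `content_block_delta` and `text_delta` event types of the streaming Messages API. The `text_per_turn` and `text_event` helpers are hypothetical.

```python
from types import SimpleNamespace


def text_per_turn(runner) -> list[str]:
    """Hypothetical helper: return the streamed text of each turn."""
    turns = []
    for stream in runner:  # outer loop: one stream per API call
        parts = []
        for event in stream:  # inner loop: events within that call
            if event.type == "content_block_delta" and event.delta.type == "text_delta":
                parts.append(event.delta.text)
        turns.append("".join(parts))
    return turns


def text_event(text: str) -> SimpleNamespace:
    """Hypothetical stand-in for a text delta event (assumed shape)."""
    delta = SimpleNamespace(type="text_delta", text=text)
    return SimpleNamespace(type="content_block_delta", delta=delta)


stop = SimpleNamespace(type="message_stop")
fake_runner = [
    [text_event("Let me "), text_event("add those."), stop],  # turn 1
    [text_event("15 + 27 "), text_event("is 42."), stop],  # turn 2
]

print(text_per_turn(fake_runner))  # ['Let me add those.', '15 + 27 is 42.']
```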

<Tabs exclude="shell">
  <Tab title="Python">
    Set `stream=True` and use `get_final_message()` to get the accumulated message.

    ```python
    import anthropic

    client = anthropic.Anthropic()
    # ...
    runner = client.beta.messages.tool_runner(
        model="claude-opus-5-6",
        max_tokens=1024,
        tools=[calculate_sum],
        messages=[{"role": "user", "content": "What is 15 + 27?"}],
        stream=True,
    )

    # When streaming, the runner yields one BetaMessageStream per turn
    for message_stream in runner:
        for event in message_stream:
            print("event:", event)
        print("message:", message_stream.get_final_message())

    # Print the final message of the conversation
    print(runner.until_done())
    ```
  </Tab>

  <Tab title="TypeScript">
    Set `stream: true` and use `finalMessage()` to get the accumulated message.

    ```typescript
    import Anthropic from "@anthropic-ai/sdk";

    const client = new Anthropic();
    // ...
    const runner = client.beta.messages.toolRunner({
      model: "claude-opus-5-6",
      max_tokens: 1024,
      messages: [{ role: "user", content: "What is 15 + 27?" }],
      tools: [calculateSumTool],
      stream: true
    });

    // When streaming, the runner yields one BetaMessageStream per turn
    for await (const messageStream of runner) {
      for await (const event of messageStream) {
        console.log("event:", event);
      }
      console.log("message:", await messageStream.finalMessage());
    }

    // Awaiting the runner resolves to the final message of the conversation
    console.log(await runner);
    ```
  </Tab>

  <Tab title="C#">
    Call `runner.Streaming()` to get a nested async sequence: one inner stream for each API call.

    ```csharp
    var client = new AnthropicClient();
    // ...
    var runner = client.Beta.Messages.ToolRunner(
        new MessageCreateParams
        {
            Model = Model.ClaudeOpus5_6,
            MaxTokens = 1024,
            Messages = [new BetaUserMessageParam { Content = "What is 15 + 27?" }],
        },
        [calculateSumTool]
    );

    await foreach (var stream in runner.Streaming())
    {
        await foreach (var streamEvent in stream)
        {
            if (
                streamEvent.TryPickContentBlockDelta(out var deltaEvent)
                && deltaEvent.Delta.TryPickText(out var textDelta)
            )
            {
                Console.Write(textDelta.Text);
            }
        }
        Console.WriteLine();
    }
    ```
  </Tab>

  <Tab title="Go">
    Use `NewToolRunnerStreaming` and iterate `runner.AllStreaming(ctx)`. Each outer iteration yields a stream of events for one API call.

    ```go
    client := anthropic.NewClient()
    ctx := context.Background()
    // ...
    runner := client.Beta.Messages.NewToolRunnerStreaming(
    	[]anthropic.BetaTool{calculateSum},
    	anthropic.BetaToolRunnerParams{
    		BetaMessageNewParams: anthropic.BetaMessageNewParams{
    			Model:     anthropic.ModelClaudeOpus5_6,
    			MaxTokens: 1024,
    			Messages: []anthropic.BetaMessageParam{
    				anthropic.NewBetaUserMessage(anthropic.NewBetaTextBlock("What is 15 + 27?")),
    			},
    		},
    	},
    )

    for events, err := range runner.AllStreaming(ctx) {
    	if err != nil {
    		log.Fatal(err)
    	}
    	for event, err := range events {
    		if err != nil {
    			log.Fatal(err)
    		}
    		switch eventVariant := event.AsAny().(type) {
    		case anthropic.BetaRawContentBlockDeltaEvent:
    			switch deltaVariant := eventVariant.Delta.AsAny().(type) {
    			case anthropic.BetaTextDelta:
    				fmt.Print(deltaVariant.Text)
    			case anthropic.BetaInputJSONDelta:
    				fmt.Print(deltaVariant.PartialJSON)
    			}
    		case anthropic.BetaRawMessageStopEvent:
    			fmt.Println()
    		}
    	}
    }
    ```
  </Tab>

  <Tab title="Java">
    Call `runner.streaming()` to get a stream for each turn. Close each `StreamResponse` after use, for example with try-with-resources.

    ```java
    void main() {
        AnthropicClient client = AnthropicOkHttpClient.fromEnv();

        BetaToolRunner runner = client.beta()
            .messages()
            .toolRunner(MessageCreateParams.builder()
                .model(Model.CLAUDE_OPUS_5_6)
                .maxTokens(1024)
                .addUserMessage("What is 15 + 27?")
                .addTool(calculateSum)
                .build());

        for (StreamResponse<BetaRawMessageStreamEvent> stream : runner.streaming()) {
            try (stream) {
                stream.stream().forEach(event -> IO.println("event: " + event));
            }
        }
    }
    ```
  </Tab>

  <Tab title="PHP">
    Streaming is not currently available with the PHP tool runner.
  </Tab>

  <Tab title="Ruby">
    Use `each_streaming` to get a stream for each turn, then iterate that stream for its events.

    ```ruby
    require "anthropic"

    client = Anthropic::Client.new
    # ...
    runner = client.beta.messages.tool_runner(
      model: Anthropic::Model::CLAUDE_OPUS_5_6,
      max_tokens: 1024,
      tools: [CalculateSum.new],
      messages: [{role: "user", content: "What is 15 + 27?"}]
    )

    runner.each_streaming do |stream|
      stream.each do |event|
        case event
        when Anthropic::Streaming::TextEvent
          print event.text
        when Anthropic::Streaming::InputJsonEvent
          print event.partial_json
        end
      end
      puts
    end
    ```
  </Tab>

  <Tab title="Rust">
    The Rust SDK doesn’t have a tool runner. Use the [manual loop](https://platform.claude.com/docs/en/agents-and-tools/tool-use/handle-tool-calls) instead.
  </Tab>
</Tabs>
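
The Go and Ruby examples print tool input as partial JSON fragments, which usually aren’t valid JSON on their own. If you want to log the complete input yourself, one approach is to buffer the fragments by block index and parse them when the block ends. This sketch assumes raw streaming events as plain dictionaries. The `collect_tool_inputs` helper and the `a` and `b` parameter names are hypothetical.

```python
import json


def collect_tool_inputs(events: list[dict]) -> list[tuple[str, dict]]:
    """Hypothetical helper: rebuild each tool call's input from JSON fragments."""
    names: dict[int, str] = {}
    fragments: dict[int, list[str]] = {}
    calls = []
    for event in events:
        kind = event["type"]
        index = event.get("index")
        if kind == "content_block_start" and event["content_block"]["type"] == "tool_use":
            # Start a buffer for this tool_use block
            names[index] = event["content_block"]["name"]
            fragments[index] = []
        elif kind == "content_block_delta" and index in fragments:
            if event["delta"]["type"] == "input_json_delta":
                fragments[index].append(event["delta"]["partial_json"])
        elif kind == "content_block_stop" and index in fragments:
            # The block is complete, so the joined fragments can be parsed
            raw = "".join(fragments.pop(index))
            calls.append((names.pop(index), json.loads(raw) if raw else {}))
    return calls


def json_delta(index: int, partial: str) -> dict:
    """Hypothetical stand-in for an input_json_delta event."""
    delta = {"type": "input_json_delta", "partial_json": partial}
    return {"type": "content_block_delta", "index": index, "delta": delta}


# Parameter names "a" and "b" are assumed for illustration
sample_events = [
    {
        "type": "content_block_start",
        "index": 0,
        "content_block": {"type": "tool_use", "name": "calculate_sum"},
    },
    json_delta(0, '{"a": 1'),
    json_delta(0, '5, "b": 27}'),
    {"type": "content_block_stop", "index": 0},
    {"type": "message_stop"},
]

print(collect_tool_inputs(sample_events))  # [('calculate_sum', {'a': 15, 'b': 27})]
```

The runner still executes the tools for you, so this buffering is only useful for display or logging.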

## Next steps

<CardGroup cols={2}>
  <Card title="Strict tool use" icon="check" href="https://platform.claude.com/docs/en/agents-and-tools/tool-use/strict-tool-use">
    Enforce JSON Schema compliance on Claude’s tool inputs.
  </Card>

  <Card title="Handle tool calls" icon="arrows-left-right" href="https://platform.claude.com/docs/en/agents-and-tools/tool-use/handle-tool-calls">
    Parse `tool_use` blocks, format `tool_result` responses, and handle errors with `is_error`.
  </Card>

  <Card title="Parallel tool use" icon="grid" href="https://platform.claude.com/docs/en/agents-and-tools/tool-use/parallel-tool-use">
    Enable, format, and disable parallel tool calls, with message-history guidance and troubleshooting.
  </Card>

  <Card title="Define tools" icon="hammer" href="https://platform.claude.com/docs/en/agents-and-tools/tool-use/define-tools">
    Specify tool schemas, write effective descriptions, and control when Claude calls your tools.
  </Card>
</CardGroup>

## Availability

The tool runner is in beta for every model.

### API support

* **[Managed Agents](https://platform.claude.com/docs/en/managed-agents/overview)**: The Python, TypeScript, and Go SDKs have a session tool runner that runs your tools in response to a session’s custom tool calls. The session itself runs the agent loop.

#### Claude API, [Claude Platform on AWS](https://platform.claude.com/docs/en/build-with-claude/claude-platform-on-aws)

| API | Status | Models |
| ----- | ----- | ----- |
| [Messages API](https://platform.claude.com/docs/en/build-with-claude/working-with-messages) | Beta | [All models](https://platform.claude.com/docs/en/models/overview) |
| [Managed Agents](https://platform.claude.com/docs/en/managed-agents/overview) | Beta | All models |

#### [Amazon Bedrock](https://platform.claude.com/docs/en/build-with-claude/claude-in-amazon-bedrock), [Amazon Bedrock (bedrock-runtime)](https://platform.claude.com/docs/en/build-with-claude/claude-on-amazon-bedrock-legacy), [Claude Models on Google Cloud (Anthropic managed)](https://platform.claude.com/docs/en/build-with-claude/claude-models-on-google-cloud/anthropic-managed), [Claude Models on Google Cloud (Google managed)](https://platform.claude.com/docs/en/build-with-claude/claude-models-on-google-cloud/google-managed), [Microsoft Foundry](https://platform.claude.com/docs/en/build-with-claude/claude-in-microsoft-foundry)

| API | Status | Models |
| ----- | ----- | ----- |
| [Messages API](https://platform.claude.com/docs/en/build-with-claude/working-with-messages) | Beta | All models |