---
title: Tool search tool
url: https://platform.claude.com/docs/en/agents-and-tools/tool-use/tool-search-tool
description: Scale to hundreds or thousands of tools by letting Claude search your tool catalog and load only the tools it needs.
featureMetadata:
  status: stable
  zdr:
    eligibility: eligible
    note: Restrictions apply to [Covered Models](https://platform.claude.com/docs/en/manage-claude/api-and-data-retention#model-specific-data-retention-requirements). Server-side tool run by Anthropic; the tool definitions in the request are searched in memory per call and nothing is stored after the response.
  supportedModels:
    - claude-fable-5-2
    - claude-mythos-5-2
    - claude-fable-5-1
    - claude-mythos-5-1
    - claude-fable-5
    - claude-mythos-5
    - claude-mythos-preview
    - claude-opus-5-6
    - claude-opus-5-5
    - claude-opus-5
    - claude-sonnet-5-6
    - claude-sonnet-5-5
    - claude-sonnet-5
    - claude-haiku-5-5
    - claude-haiku-4-5-20251001
    - claude-opus-4-8
    - claude-opus-4-7
    - claude-opus-4-6
    - claude-sonnet-4-6
    - claude-opus-4-5-20251101
  supportedPlatforms:
    Claude API: stable
    Amazon Bedrock: stable
    Amazon Bedrock (bedrock-runtime):
      availability: stable
      note: Available through the InvokeModel API, not the Converse API.
    Claude Platform on AWS: stable
    Claude Models on Google Cloud (Anthropic managed): stable
    Claude Models on Google Cloud (Google managed): stable
    Microsoft Foundry: stable
---

The tool search tool lets Claude work with hundreds or thousands of tools by discovering and loading them on demand. Instead of loading all tool definitions into the context window up front, Claude searches your tool catalog (including tool names, descriptions, argument names, and argument descriptions) and loads only the tools it needs.

Loading every tool definition up front causes two problems as a tool library grows:

* **Context bloat:** A typical multiserver setup (GitHub, Slack, Sentry, Grafana, and Splunk) can consume \~55k tokens in definitions before Claude does any work. Tool search typically reduces this by over 85 percent, loading only the 3–5 tools Claude needs for a given request.
* **Tool selection accuracy:** Claude’s ability to pick the right tool degrades once you exceed 30–50 available tools. Because tool search loads only a focused set of relevant tools on demand, selection accuracy stays high even across thousands of tools.

For the models that support tool search, see [Model compatibility](https://platform.claude.com/docs/en/agents-and-tools/tool-use/tool-search-tool#model-compatibility). For the platforms that support it, see [Availability](https://platform.claude.com/docs/en/agents-and-tools/tool-use/tool-search-tool#feature-availability).

<Tip>
  For background on the scaling challenges that tool search solves, see [Advanced tool use](https://www.anthropic.com/engineering/advanced-tool-use). Tool search’s on-demand loading is also an instance of the broader just-in-time retrieval principle described in [Effective context engineering](https://www.anthropic.com/engineering/effective-context-engineering-for-ai-agents).
</Tip>

Tool search runs as a server-side tool, but you can also implement your own client-side tool search. See [Custom tool search implementation](https://platform.claude.com/docs/en/agents-and-tools/tool-use/tool-search-tool#custom-tool-search-implementation) for details.

<Note>
  Share feedback on this feature through the [feedback form](https://forms.gle/MhcGFFwLxuwnWTkYA).
</Note>

## Model compatibility

Both tool search variants are available on Claude 4.5 and later models.

## How tool search works

There are two tool search variants:

* **Regex** (`tool_search_tool_regex_20251119`): Claude constructs regex patterns to search for tools.
* **BM25** (`tool_search_tool_bm25_20251119`): Claude uses natural language queries to search for tools.

When you enable the tool search tool:

1. You include a tool search tool (for example, `tool_search_tool_regex_20251119` or `tool_search_tool_bm25_20251119`) in your `tools` list.
2. You provide every tool definition in the `tools` array and set `defer_loading: true` on the tools that shouldn’t load up front. At least one tool, normally the tool search tool itself, must stay non-deferred.
3. Initially, Claude’s context contains only the tool search tool and any non-deferred tools.
4. When Claude needs additional tools, it searches using a tool search tool.
5. The API runs the search and returns the matching tools as `tool_reference` blocks (up to 5 by default, although Claude can set a `limit` in its search input).
6. The API automatically expands these references into full tool definitions.
7. Claude selects from the discovered tools and calls them.
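
The following minimal sketch models which definitions are in Claude’s context before and after a search. The API does this work server-side, so the `tools_in_context` helper and the trimmed catalog are hypothetical and only illustrate steps 3 through 6.

```python
def tools_in_context(tools: list[dict], discovered: set[str]) -> list[str]:
    """Hypothetical helper: names of the tools Claude can currently see."""
    return [
        tool["name"]
        for tool in tools
        # Non-deferred tools are always visible; deferred tools appear once discovered.
        if not tool.get("defer_loading", False) or tool["name"] in discovered
    ]


# Definitions are trimmed to the fields this model reads.
catalog = [
    {"type": "tool_search_tool_regex_20251119", "name": "tool_search_tool_regex"},
    {"name": "get_weather", "defer_loading": True},
    {"name": "search_files", "defer_loading": True},
]

before_search = tools_in_context(catalog, discovered=set())
after_search = tools_in_context(catalog, discovered={"get_weather"})

print(before_search)  # ['tool_search_tool_regex']
print(after_search)  # ['tool_search_tool_regex', 'get_weather']
```

`search_files` stays out of context because no search has returned a reference to it.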

## Quick start

The following example includes the tool search tool and two deferred tools:

<CodeGroup>
  ```bash cURL
  curl https://api.anthropic.com/v1/messages \
    -H "x-api-key: $ANTHROPIC_API_KEY" \
    -H "anthropic-version: 2026-10-21" \
    -H "content-type: application/json" \
    -d '{
      "model": "claude-opus-5-6",
      "max_tokens": 2048,
      "messages": [
        {
          "role": "user",
          "content": "What is the weather in San Francisco?"
        }
      ],
      "tools": [
        {
          "type": "tool_search_tool_regex_20251119",
          "name": "tool_search_tool_regex"
        },
        {
          "name": "get_weather",
          "description": "Get the weather at a specific location",
          "input_schema": {
            "type": "object",
            "properties": {
              "location": {"type": "string"},
              "unit": {
                "type": "string",
                "enum": ["celsius", "fahrenheit"]
              }
            },
            "required": ["location"]
          },
          "defer_loading": true
        },
        {
          "name": "search_files",
          "description": "Search through files in the workspace",
          "input_schema": {
            "type": "object",
            "properties": {
              "query": {"type": "string"},
              "file_types": {
                "type": "array",
                "items": {"type": "string"}
              }
            },
            "required": ["query"]
          },
          "defer_loading": true
        }
      ]
    }'
  ```

  ```bash CLI
  ant messages create <<'YAML'
  model: claude-opus-5-6
  max_tokens: 2048
  messages:
    - role: user
      content: What is the weather in San Francisco?
  tools:
    - type: tool_search_tool_regex_20251119
      name: tool_search_tool_regex
    - name: get_weather
      description: Get the weather at a specific location
      input_schema:
        type: object
        properties:
          location:
            type: string
          unit:
            type: string
            enum: [celsius, fahrenheit]
        required: [location]
      defer_loading: true
    - name: search_files
      description: Search through files in the workspace
      input_schema:
        type: object
        properties:
          query:
            type: string
          file_types:
            type: array
            items:
              type: string
        required: [query]
      defer_loading: true
  YAML
  ```

  ```python Python
  import anthropic

  client = anthropic.Anthropic()

  response = client.messages.create(
      model="claude-opus-5-6",
      max_tokens=2048,
      messages=[{"role": "user", "content": "What is the weather in San Francisco?"}],
      tools=[
          {"type": "tool_search_tool_regex_20251119", "name": "tool_search_tool_regex"},
          {
              "name": "get_weather",
              "description": "Get the weather at a specific location",
              "input_schema": {
                  "type": "object",
                  "properties": {
                      "location": {"type": "string"},
                      "unit": {"type": "string", "enum": ["celsius", "fahrenheit"]},
                  },
                  "required": ["location"],
              },
              "defer_loading": True,
          },
          {
              "name": "search_files",
              "description": "Search through files in the workspace",
              "input_schema": {
                  "type": "object",
                  "properties": {
                      "query": {"type": "string"},
                      "file_types": {"type": "array", "items": {"type": "string"}},
                  },
                  "required": ["query"],
              },
              "defer_loading": True,
          },
      ],
  )

  print(response)
  ```

  ```typescript TypeScript
  import Anthropic from "@anthropic-ai/sdk";

  const client = new Anthropic();

  const response = await client.messages.create({
    model: "claude-opus-5-6",
    max_tokens: 2048,
    messages: [
      {
        role: "user",
        content: "What is the weather in San Francisco?"
      }
    ],
    tools: [
      {
        type: "tool_search_tool_regex_20251119",
        name: "tool_search_tool_regex"
      },
      {
        name: "get_weather",
        description: "Get the weather at a specific location",
        input_schema: {
          type: "object" as const,
          properties: {
            location: { type: "string" },
            unit: {
              type: "string",
              enum: ["celsius", "fahrenheit"]
            }
          },
          required: ["location"]
        },
        defer_loading: true
      },
      {
        name: "search_files",
        description: "Search through files in the workspace",
        input_schema: {
          type: "object" as const,
          properties: {
            query: { type: "string" },
            file_types: {
              type: "array",
              items: { type: "string" }
            }
          },
          required: ["query"]
        },
        defer_loading: true
      }
    ]
  });

  console.log(response);
  ```

  ```csharp C#
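  using System;
  using System.Collections.Generic;
  using System.Text.Json;
  using Anthropic;
  using Anthropic.Models.Messages;

  AnthropicClient client = new();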

  var parameters = new MessageCreateParams
  {
      Model = Model.ClaudeOpus5_6,
      MaxTokens = 2048,
      Messages = [new UserMessageParam { Content = "What is the weather in San Francisco?" }],
      Tools = [
          new ToolUnion(new ToolSearchToolRegex20251119
          {
              Type = ToolSearchToolRegex20251119Type.ToolSearchToolRegex20251119
          }),
          new ToolUnion(new Tool()
          {
              Name = "get_weather",
              Description = "Get the weather at a specific location",
              InputSchema = new InputSchema()
              {
                  Properties = new Dictionary<string, JsonElement>
                  {
                      ["location"] = JsonSerializer.SerializeToElement(new { type = "string" }),
                      ["unit"] = JsonSerializer.SerializeToElement(new { type = "string", @enum = new[] { "celsius", "fahrenheit" } }),
                  },
                  Required = ["location"],
              },
              DeferLoading = true,
          }),
          new ToolUnion(new Tool()
          {
              Name = "search_files",
              Description = "Search through files in the workspace",
              InputSchema = new InputSchema()
              {
                  Properties = new Dictionary<string, JsonElement>
                  {
                      ["query"] = JsonSerializer.SerializeToElement(new { type = "string" }),
                      ["file_types"] = JsonSerializer.SerializeToElement(new { type = "array", items = new { type = "string" } }),
                  },
                  Required = ["query"],
              },
              DeferLoading = true,
          }),
      ]
  };

  var message = await client.Messages.Create(parameters);
  Console.WriteLine(message);
  ```

  ```go Go
  package main

  import (
  	"context"
  	"fmt"
  	"log"

  	"github.com/anthropics/anthropic-sdk-go/v2"
  )

  func main() {
  	client := anthropic.NewClient()

  	response, err := client.Messages.New(context.TODO(), anthropic.MessageNewParams{
  		Model:     anthropic.ModelClaudeOpus5_6,
  		MaxTokens: 2048,
  		Messages: []anthropic.MessageParam{
  			anthropic.NewUserMessage(anthropic.NewTextBlock("What is the weather in San Francisco?")),
  		},
  		Tools: []anthropic.ToolUnionParam{
  			{OfToolSearchToolRegex20251119: &anthropic.ToolSearchToolRegex20251119Param{
  				Type: anthropic.ToolSearchToolRegex20251119TypeToolSearchToolRegex20251119,
  			}},
  			{OfTool: &anthropic.ToolParam{
  				Name:        "get_weather",
  				Description: anthropic.String("Get the weather at a specific location"),
  				InputSchema: anthropic.ToolInputSchemaParam{
  					Properties: map[string]any{
  						"location": map[string]any{"type": "string"},
  						"unit": map[string]any{
  							"type": "string",
  							"enum": []string{"celsius", "fahrenheit"},
  						},
  					},
  					Required: []string{"location"},
  				},
  				DeferLoading: anthropic.Bool(true),
  			}},
  			{OfTool: &anthropic.ToolParam{
  				Name:        "search_files",
  				Description: anthropic.String("Search through files in the workspace"),
  				InputSchema: anthropic.ToolInputSchemaParam{
  					Properties: map[string]any{
  						"query":      map[string]any{"type": "string"},
  						"file_types": map[string]any{"type": "array", "items": map[string]any{"type": "string"}},
  					},
  					Required: []string{"query"},
  				},
  				DeferLoading: anthropic.Bool(true),
  			}},
  		},
  	})
  	if err != nil {
  		log.Fatal(err)
  	}
  	fmt.Println(response.RawJSON())
  }
  ```

  ```java Java
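  import com.anthropic.client.AnthropicClient;
  import com.anthropic.client.okhttp.AnthropicOkHttpClient;
  import com.anthropic.core.JsonValue;
  import com.anthropic.models.messages.Message;
  import com.anthropic.models.messages.MessageCreateParams;
  import com.anthropic.models.messages.Model;
  import com.anthropic.models.messages.Tool;
  import com.anthropic.models.messages.Tool.InputSchema;
  import com.anthropic.models.messages.ToolSearchToolRegex20251119;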

  void main() {
      AnthropicClient client = AnthropicOkHttpClient.fromEnv();

      InputSchema weatherSchema = InputSchema.builder()
          .properties(JsonValue.from(Map.of(
              "location", Map.of("type", "string"),
              "unit", Map.of(
                  "type", "string",
                  "enum", List.of("celsius", "fahrenheit")
              )
          )))
          .putAdditionalProperty("required", JsonValue.from(List.of("location")))
          .build();

      InputSchema searchSchema = InputSchema.builder()
          .properties(JsonValue.from(Map.of(
              "query", Map.of("type", "string"),
              "file_types", Map.of(
                  "type", "array",
                  "items", Map.of("type", "string")
              )
          )))
          .putAdditionalProperty("required", JsonValue.from(List.of("query")))
          .build();

      MessageCreateParams params = MessageCreateParams.builder()
          .model(Model.CLAUDE_OPUS_5_6)
          .maxTokens(2048L)
          .addUserMessage("What is the weather in San Francisco?")
          .addTool(ToolSearchToolRegex20251119.builder()
              .type(ToolSearchToolRegex20251119.Type.TOOL_SEARCH_TOOL_REGEX_20251119)
              .build())
          .addTool(Tool.builder()
              .name("get_weather")
              .description("Get the weather at a specific location")
              .inputSchema(weatherSchema)
              .deferLoading(true)
              .build())
          .addTool(Tool.builder()
              .name("search_files")
              .description("Search through files in the workspace")
              .inputSchema(searchSchema)
              .deferLoading(true)
              .build())
          .build();

      Message response = client.messages().create(params);
      IO.println(response);
  }
  ```

  ```php PHP
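  <?php

  require_once __DIR__ . '/vendor/autoload.php';

  use Anthropic\Client;
  use Anthropic\Messages\Model;

  $client = new Client();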

  $message = $client->messages->create(
      maxTokens: 2048,
      messages: [
          ['role' => 'user', 'content' => 'What is the weather in San Francisco?'],
      ],
      model: Model::CLAUDE_OPUS_5_6,
      tools: [
          [
              'type' => 'tool_search_tool_regex_20251119',
              'name' => 'tool_search_tool_regex',
          ],
          [
              'name' => 'get_weather',
              'description' => 'Get the weather at a specific location',
              'input_schema' => [
                  'type' => 'object',
                  'properties' => [
                      'location' => ['type' => 'string'],
                      'unit' => [
                          'type' => 'string',
                          'enum' => ['celsius', 'fahrenheit'],
                      ],
                  ],
                  'required' => ['location'],
              ],
              'defer_loading' => true,
          ],
          [
              'name' => 'search_files',
              'description' => 'Search through files in the workspace',
              'input_schema' => [
                  'type' => 'object',
                  'properties' => [
                      'query' => ['type' => 'string'],
                      'file_types' => [
                          'type' => 'array',
                          'items' => ['type' => 'string'],
                      ],
                  ],
                  'required' => ['query'],
              ],
              'defer_loading' => true,
          ],
      ],
  );

  echo $message;
  ```

  ```ruby Ruby
  require "anthropic"

  client = Anthropic::Client.new

  message = client.messages.create(
    model: Anthropic::Model::CLAUDE_OPUS_5_6,
    max_tokens: 2048,
    messages: [
      { role: "user", content: "What is the weather in San Francisco?" }
    ],
    tools: [
      {
        type: "tool_search_tool_regex_20251119",
        name: "tool_search_tool_regex"
      },
      {
        name: "get_weather",
        description: "Get the weather at a specific location",
        input_schema: {
          type: "object",
          properties: {
            location: { type: "string" },
            unit: {
              type: "string",
              enum: ["celsius", "fahrenheit"]
            }
          },
          required: ["location"]
        },
        defer_loading: true
      },
      {
        name: "search_files",
        description: "Search through files in the workspace",
        input_schema: {
          type: "object",
          properties: {
            query: { type: "string" },
            file_types: {
              type: "array",
              items: { type: "string" }
            }
          },
          required: ["query"]
        },
        defer_loading: true
      }
    ]
  )

  puts message
  ```

  ```rust Rust
  // cargo add anthropic schemars --features anthropic/schemars
  // cargo add tokio --features macros,rt-multi-thread
  use schemars::JsonSchema;

  #[derive(JsonSchema)]
  struct GetWeather {
      location: String,
      unit: Option<Unit>,
  }

  #[derive(JsonSchema)]
  #[serde(rename_all = "lowercase")]
  enum Unit {
      Celsius,
      Fahrenheit,
  }

  #[derive(JsonSchema)]
  struct SearchFiles {
      query: String,
      file_types: Option<Vec<String>>,
  }

  #[tokio::main]
  async fn main() -> anthropic::Result<()> {
      let client = Client::from_env()?;

      let tool_search = ToolSearchToolRegex20251119::new(
          ToolSearchToolRegex20251119Type::ToolSearchToolRegex20251119,
      );

      let get_weather = Tool::for_type::<GetWeather>("get_weather")
          .description("Get the weather at a specific location")
          .defer_loading(true);

      let search_files = Tool::for_type::<SearchFiles>("search_files")
          .description("Search through files in the workspace")
          .defer_loading(true);

      let question = MessageParam::user("What is the weather in San Francisco?");
      let params = MessageCreateParams::builder()
          .model(Model::ClaudeOpus5_6)
          .max_tokens(2048)
          .messages([question])
          .add_tool(tool_search)
          .add_tool(get_weather)
          .add_tool(search_files)
          .build();
      let response = client.messages().create(params).await?;
      println!("{response:#?}");
      Ok(())
  }
  ```
</CodeGroup>

Claude searches the catalog, discovers `get_weather`, and calls it. The response ends with `stop_reason: "tool_use"`. Run the discovered tool and return a `tool_result` as in [Handle tool calls](https://platform.claude.com/docs/en/agents-and-tools/tool-use/handle-tool-calls). [Response format](https://platform.claude.com/docs/en/agents-and-tools/tool-use/tool-search-tool#response-format) shows the blocks you get back and what to send next.

## Tool definition

The tool search tool has two variants:

```json JSON
{
  "type": "tool_search_tool_regex_20251119",
  "name": "tool_search_tool_regex"
}
```

```json JSON
{
  "type": "tool_search_tool_bm25_20251119",
  "name": "tool_search_tool_bm25"
}
```

<Warning>
  **Regex variant query format: Python regex, not natural language**

  With `tool_search_tool_regex_20251119`, Claude writes Python `re.search()` patterns, not natural language queries. Matching is case-insensitive. Common patterns include the following:

  * `"weather"`: matches tool names and descriptions containing “weather”
  * `"get_.*_data"`: matches tools such as `get_user_data` and `get_weather_data`
  * `"database.*query|query.*database"`: matches either word order

  Maximum pattern length: 200 characters.
</Warning>
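
You can approximate this matching locally with Python’s `re` module. This sketch runs the three patterns against made-up tool names and descriptions; the `matching` helper is hypothetical and doesn’t reproduce how the server ranks or limits results.

```python
import re

MAX_PATTERN_LENGTH = 200  # Documented limit for regex patterns.


def matching(pattern: str, texts: list[str]) -> list[str]:
    """Hypothetical helper: texts that the pattern matches, ignoring case."""
    if len(pattern) > MAX_PATTERN_LENGTH:
        raise ValueError("pattern exceeds 200 characters")
    regex = re.compile(pattern, re.IGNORECASE)
    return [text for text in texts if regex.search(text)]


# Made-up names and descriptions.
samples = [
    "get_user_data",
    "get_weather_data",
    "Weather alerts for a region",
    "Run a database query",
    "Query the analytics database",
]

print(matching("weather", samples))
# ['get_weather_data', 'Weather alerts for a region']
print(matching("get_.*_data", samples))
# ['get_user_data', 'get_weather_data']
print(matching("database.*query|query.*database", samples))
# ['Run a database query', 'Query the analytics database']
```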

<Note>
  **BM25 variant query format: natural language**

  With `tool_search_tool_bm25_20251119`, Claude searches with natural language queries. Maximum query length: 500 characters.
</Note>
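
BM25 ranks documents by how often the query’s terms appear in them, weighting rare terms more heavily. The following sketch applies the standard Okapi BM25 formula to show why the wording of tool descriptions matters. The tokenizer, the `K1` and `B` values, and the IDF variant are assumptions, not the settings the API uses.

```python
import math
import re
from collections import Counter

K1, B = 1.5, 0.75  # Assumed common defaults, not the API's settings.


def tokenize(text: str) -> list[str]:
    """Assumed tokenizer: lowercase alphanumeric runs, so get_weather splits in two."""
    return re.findall(r"[a-z0-9]+", text.lower())


def bm25_rank(query: str, docs: dict[str, str], limit: int = 5) -> list[str]:
    """Return up to `limit` tool names with a positive score, best first."""
    tokens = {name: tokenize(text) for name, text in docs.items()}
    count = len(tokens)
    avg_len = sum(len(terms) for terms in tokens.values()) / count
    # Number of documents that contain each term.
    doc_freq = Counter(term for terms in tokens.values() for term in set(terms))

    scores: dict[str, float] = {}
    for name, terms in tokens.items():
        term_freq = Counter(terms)
        # Longer-than-average documents get a larger denominator.
        length_norm = K1 * (1 - B + B * len(terms) / avg_len)
        score = 0.0
        for term in tokenize(query):
            tf = term_freq[term]
            if tf == 0:
                continue
            df = doc_freq[term]
            idf = math.log(1 + (count - df + 0.5) / (df + 0.5))
            score += idf * tf * (K1 + 1) / (tf + length_norm)
        if score > 0:
            scores[name] = score
    return sorted(scores, key=lambda name: scores[name], reverse=True)[:limit]


# Each value joins a tool's name, description, and argument names.
docs = {
    "get_weather": "get_weather Get the weather at a specific location location unit",
    "search_files": "search_files Search through files in the workspace query file_types",
}

print(bm25_rank("current weather for a city", docs))  # ['get_weather']
```

In this sketch, a tool that shares no terms with the query scores zero and is never returned.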

### Deferred tool loading

Mark tools for on-demand loading by adding `defer_loading: true`:

```json JSON
{
  "name": "get_weather",
  "description": "Get current weather for a location",
  "input_schema": {
    "type": "object",
    "properties": {
      "location": { "type": "string" },
      "unit": { "type": "string", "enum": ["celsius", "fahrenheit"] }
    },
    "required": ["location"]
  },
  "defer_loading": true
}
```

`defer_loading` controls what enters the context window, not what you send in the request:

* You still send every tool’s full definition in the `tools` array on every request, including the deferred ones. The API needs them server-side to run the search and expand `tool_reference` blocks.
* Tools without `defer_loading` load into context immediately.
* Tools with `defer_loading: true` load only when Claude discovers them through search.
* Never set `defer_loading: true` on the tool search tool itself.
* Keep your 3–5 most frequently used tools non-deferred so Claude can call them without searching first.
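
One way to apply these rules is to set the flag programmatically. This sketch assumes plain tool definitions that each have a `name`; the `defer_except` helper and the `send_message` tool are hypothetical.

```python
def defer_except(tools: list[dict], always_loaded: set[str]) -> list[dict]:
    """Hypothetical helper: defer every tool except the search tool and `always_loaded`."""
    result = []
    for tool in tools:
        is_search_tool = tool.get("type", "").startswith("tool_search_tool_")
        if is_search_tool or tool["name"] in always_loaded:
            # Drop any existing flag so the tool loads into context immediately.
            result.append({k: v for k, v in tool.items() if k != "defer_loading"})
        else:
            result.append({**tool, "defer_loading": True})
    return result


schema = {"type": "object"}
catalog = [
    {"type": "tool_search_tool_bm25_20251119", "name": "tool_search_tool_bm25"},
    {"name": "send_message", "input_schema": schema},  # Hypothetical frequent tool.
    {"name": "get_weather", "input_schema": schema},
]

tools = defer_except(catalog, always_loaded={"send_message"})
print([tool["name"] for tool in tools if tool.get("defer_loading")])  # ['get_weather']
```

The returned list still contains every definition, so you send all of it as the `tools` array.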

The computer use and browser use toolsets (`computer_toolset_20260801` and `browser_toolset_20260801`) take `defer_loading` for each member tool inside the entry’s `configs` object, not on the entry itself. The API rejects a request that sets it at the entry level. A toolset defers and expands as a unit: `defer_loading` must resolve to the same value on every enabled member, and when Claude discovers the toolset through search, every enabled member loads at once. See [Client toolsets](https://platform.claude.com/docs/en/agents-and-tools/tool-use/tool-reference#client-toolsets) for the `configs` format.

Both tool search variants (`regex` and `bm25`) search tool names, descriptions, argument names, and argument descriptions.

Internally, the API excludes deferred tools from the system-prompt prefix. When Claude discovers a deferred tool through tool search, the API appends a `tool_reference` block inline in the conversation, then expands it into the full tool definition before passing it to Claude.

On [Claude 5.5 and earlier models](https://platform.claude.com/docs/en/build-with-claude/structured-outputs/earlier-models#grammar-compilation-and-caching), the grammar for [strict mode](https://platform.claude.com/docs/en/agents-and-tools/tool-use/strict-tool-use) builds from the full list of tools, so using `defer_loading` with strict mode doesn’t make the API recompile the grammar.

## Response format

When Claude uses the tool search tool, the response contains the search call, the search result, and any call to a discovered tool, as in this example:

```json JSON
{
  "role": "assistant",
  "content": [
    {
      "type": "text",
      "text": "I'll search for tools to help with the weather information."
    },
    {
      "type": "server_tool_use",
      "id": "srvtoolu_01ABC123",
      "name": "tool_search_tool_regex",
      "input": {
        "pattern": "weather",
        "limit": 10
      }
    },
    {
      "type": "tool_search_tool_result",
      "tool_use_id": "srvtoolu_01ABC123",
      "content": {
        "type": "tool_search_tool_search_result",
        "tool_references": [{ "type": "tool_reference", "tool_name": "get_weather" }]
      }
    },
    {
      "type": "text",
      "text": "I found a weather tool. Let me get the weather for San Francisco."
    },
    {
      "type": "tool_use",
      "id": "toolu_01XYZ789",
      "name": "get_weather",
      "input": { "location": "San Francisco", "unit": "fahrenheit" }
    }
  ],
  "stop_reason": "tool_use"
}
```

### Understanding the response

* **`server_tool_use`:** Claude’s call to the tool search tool. The search runs on Anthropic’s servers. Never return a `tool_result` for its `srvtoolu_...` ID. The `input` holds the search (`pattern` for the regex variant, `query` for BM25) and might include an optional `limit`, an integer from 1 to 10,000 that caps how many matching tools the search returns (default: 5).
* **`tool_search_tool_result`:** the search results, in a nested `tool_search_tool_search_result` object. Keep it in the message history as is.
* **`tool_references`:** an array of `tool_reference` objects pointing to discovered tools. The API expands these for Claude. You never expand them yourself.
* **`tool_use`:** Claude’s call to a discovered tool. Run it and return a `tool_result` exactly as in standard tool use.

The API expands `tool_reference` blocks into full tool definitions before showing them to Claude, provided that the `tools` parameter contains a definition for every referenced tool.
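
The following sketch separates the blocks you must act on from the ones you only keep. It assumes the response content is available as plain dictionaries, and the `summarize` helper is hypothetical.

```python
def summarize(content: list[dict]) -> tuple[list[str], list[dict]]:
    """Hypothetical helper: return (discovered tool names, calls to run yourself)."""
    discovered, calls = [], []
    for block in content:
        if block["type"] == "tool_search_tool_result":
            # Error results carry no tool_references, so default to an empty list.
            references = block["content"].get("tool_references", [])
            discovered.extend(ref["tool_name"] for ref in references)
        elif block["type"] == "tool_use":
            calls.append(block)
        # text and server_tool_use blocks need no tool_result.
    return discovered, calls


content = [
    {
        "type": "server_tool_use",
        "id": "srvtoolu_01ABC123",
        "name": "tool_search_tool_regex",
        "input": {"pattern": "weather", "limit": 10},
    },
    {
        "type": "tool_search_tool_result",
        "tool_use_id": "srvtoolu_01ABC123",
        "content": {
            "type": "tool_search_tool_search_result",
            "tool_references": [{"type": "tool_reference", "tool_name": "get_weather"}],
        },
    },
    {
        "type": "tool_use",
        "id": "toolu_01XYZ789",
        "name": "get_weather",
        "input": {"location": "San Francisco", "unit": "fahrenheit"},
    },
]

discovered, calls = summarize(content)
print(discovered)  # ['get_weather']
print([call["id"] for call in calls])  # ['toolu_01XYZ789']
```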

### Continuing the conversation

On the next request:

* Pass the assistant’s content back unchanged, including the `server_tool_use` and `tool_search_tool_result` blocks.
* Add your `tool_result` for the discovered tool in a user message.
* Send the same `tools` array: the search tool plus every deferred definition.
* Don’t return a `tool_result` for the `srvtoolu_...` ID: the API rejects the request.

The API expands `tool_reference` blocks throughout the conversation history, so Claude can reuse discovered tools in later turns without re-searching. A search that matches nothing returns a `tool_search_tool_search_result` with an empty `tool_references` array, not an error.
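
A minimal sketch of building that follow-up request, assuming request bodies and response content are plain dictionaries. The `next_request` helper and the `fake_tool` runner, including its output, are hypothetical.

```python
from collections.abc import Callable


def next_request(
    request: dict,
    assistant_content: list[dict],
    run_tool: Callable[[str, dict], str],
) -> dict:
    """Hypothetical helper: append the assistant turn and the client-side tool results."""
    results = [
        {
            "type": "tool_result",
            "tool_use_id": block["id"],
            "content": run_tool(block["name"], block["input"]),
        }
        for block in assistant_content
        if block["type"] == "tool_use"  # Skips server_tool_use (srvtoolu_...) blocks.
    ]
    return {
        **request,  # Keeps the same model, max_tokens, and tools array.
        "messages": [
            *request["messages"],
            {"role": "assistant", "content": assistant_content},  # Passed back unchanged.
            {"role": "user", "content": results},
        ],
    }


def fake_tool(name: str, tool_input: dict) -> str:
    """Hypothetical stand-in for your tool dispatcher."""
    return f"{name} result for {tool_input['location']}"


request = {
    "model": "claude-opus-5-6",
    "max_tokens": 2048,
    "tools": [],  # Placeholder: use the full tools array from the first request.
    "messages": [{"role": "user", "content": "What is the weather in San Francisco?"}],
}
# Trimmed content: a real response also has the tool_search_tool_result block.
assistant_content = [
    {
        "type": "server_tool_use",
        "id": "srvtoolu_01ABC123",
        "name": "tool_search_tool_regex",
        "input": {"pattern": "weather"},
    },
    {
        "type": "tool_use",
        "id": "toolu_01XYZ789",
        "name": "get_weather",
        "input": {"location": "San Francisco"},
    },
]

follow_up = next_request(request, assistant_content, fake_tool)
print([r["tool_use_id"] for r in follow_up["messages"][-1]["content"]])
# ['toolu_01XYZ789']
```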

## MCP integration

If your tools come from MCP servers through the [MCP connector](https://platform.claude.com/docs/en/agents-and-tools/mcp-connector), you don’t set `defer_loading` on individual tool definitions. Instead, set it once on the `mcp_toolset` entry’s `default_config` for the whole server, or per tool in its `configs`. See [MCP toolset configuration](https://platform.claude.com/docs/en/agents-and-tools/mcp-connector#mcp-toolset-configuration).
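
As a sketch, the following `tools` array defers a whole server and keeps one of its tools loaded. The server name and tool name are hypothetical.

```python
tools = [
    # The search tool stays non-deferred.
    {"type": "tool_search_tool_regex_20251119", "name": "tool_search_tool_regex"},
    {
        "type": "mcp_toolset",
        "mcp_server_name": "example-server",  # Hypothetical name.
        "default_config": {"defer_loading": True},  # Applies to the whole server.
        "configs": {
            # Per-tool overrides keyed by a (hypothetical) tool name.
            "list_issues": {"defer_loading": False},
        },
    },
]
```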

## Custom tool search implementation

You can implement your own tool search logic (for example, using embeddings or semantic search) by returning `tool_reference` blocks from a custom tool. When Claude calls your custom search tool, return a standard `tool_result` with `tool_reference` blocks in the content array:

```json JSON
{
  "type": "tool_result",
  "tool_use_id": "toolu_your_tool_id",
  "content": [{ "type": "tool_reference", "tool_name": "discovered_tool_name" }]
}
```

Every referenced tool must have a definition in the top-level `tools` parameter, normally with `defer_loading: true`. The API expands the returned `tool_reference` blocks the same way it does for the built-in variants, so you can use search methods those variants don’t provide, such as embedding-based retrieval.
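
The following sketch shows a handler for such a tool. Plain keyword overlap stands in for embeddings to keep it short. The `find_tools` tool, the `handle_find_tools` function, and the text fallback for empty results are assumptions.

```python
import re

# Hypothetical custom search tool; leave it non-deferred in the tools array.
find_tools = {
    "name": "find_tools",
    "description": "Find tools that can help with a task",
    "input_schema": {
        "type": "object",
        "properties": {"query": {"type": "string"}},
        "required": ["query"],
    },
}


def words(text: str) -> set[str]:
    return set(re.findall(r"[a-z0-9]+", text.lower()))


def handle_find_tools(tool_use: dict, deferred: list[dict], limit: int = 5) -> dict:
    """Hypothetical handler: rank deferred tools by keyword overlap with the query."""
    query = words(tool_use["input"]["query"])
    scored = [
        (len(query & words(f"{tool['name']} {tool['description']}")), tool["name"])
        for tool in deferred
    ]
    # Highest overlap first; drop tools that share no words with the query.
    scored.sort(key=lambda pair: pair[0], reverse=True)
    names = [name for score, name in scored if score > 0][:limit]

    content = [{"type": "tool_reference", "tool_name": name} for name in names]
    if not content:
        # Assumed fallback: tell Claude in plain text that nothing matched.
        content = [{"type": "text", "text": "No matching tools found."}]
    return {"type": "tool_result", "tool_use_id": tool_use["id"], "content": content}


deferred = [
    {"name": "get_weather", "description": "Get the weather at a specific location"},
    {"name": "search_files", "description": "Search through files in the workspace"},
]
call = {"id": "toolu_your_tool_id", "input": {"query": "weather forecast"}}

result = handle_find_tools(call, deferred)
print(result["content"])  # [{'type': 'tool_reference', 'tool_name': 'get_weather'}]
```

Because the handler only returns names taken from `deferred`, every reference resolves as long as you send those same definitions in `tools`.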

<Note>
  The `tool_search_tool_result` format shown in the [Response format](https://platform.claude.com/docs/en/agents-and-tools/tool-use/tool-search-tool#response-format) section is the server-side format used internally by Anthropic’s built-in tool search. For custom client-side implementations, always use the standard `tool_result` format with `tool_reference` content blocks as shown in the preceding example.
</Note>

For a complete example using embeddings, see the [tool search with embeddings](https://platform.claude.com/cookbook/tool-use-tool-search-with-embeddings) recipe.

## Error handling

<Note>
  [Tool use examples](https://platform.claude.com/docs/en/agents-and-tools/tool-use/define-tools#providing-tool-use-examples) work with tool search: when Claude discovers a deferred tool, the API expands its `input_examples` along with its definition.
</Note>

### HTTP errors (400 status)

These errors prevent the API from processing the request:

**All tools deferred:**

```json
{
  "type": "error",
  "error": {
    "type": "invalid_request_error",
    "message": "At least one tool must have defer_loading=false. All tools cannot be deferred."
  }
}
```

**Missing tool definition:**

```json
{
  "type": "error",
  "error": {
    "type": "invalid_request_error",
    "message": "Tool reference 'unknown_tool' not found in available tools"
  }
}
```
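
You can catch both conditions before sending a request. This sketch assumes plain-dictionary requests whose tools each have a `name`; the `preflight` and `referenced_names` helpers and their messages are hypothetical.

```python
from collections.abc import Iterator


def referenced_names(value: object) -> Iterator[str]:
    """Yield the tool_name of every tool_reference block nested in `value`."""
    if isinstance(value, dict):
        if value.get("type") == "tool_reference":
            yield value["tool_name"]
        for child in value.values():
            yield from referenced_names(child)
    elif isinstance(value, list):
        for child in value:
            yield from referenced_names(child)


def preflight(tools: list[dict], messages: list[dict]) -> list[str]:
    """Hypothetical check for the two 400 errors; returns a list of problems."""
    problems = []
    if tools and all(tool.get("defer_loading", False) for tool in tools):
        problems.append("all tools are deferred")
    defined = {tool["name"] for tool in tools}
    for name in sorted(set(referenced_names(messages)) - defined):
        problems.append(f"missing definition: {name}")
    return problems


tools = [{"name": "get_weather", "defer_loading": True}]
messages = [
    {
        "role": "user",
        "content": [
            {
                "type": "tool_result",
                "tool_use_id": "toolu_your_tool_id",
                "content": [{"type": "tool_reference", "tool_name": "unknown_tool"}],
            }
        ],
    }
]

print(preflight(tools, messages))
# ['all tools are deferred', 'missing definition: unknown_tool']
```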

### Tool result errors (200 status)

When a tool search operation fails during execution, the API returns a 200 response with the error in the body:

```json JSON
{
  "type": "tool_search_tool_result",
  "tool_use_id": "srvtoolu_01ABC123",
  "content": {
    "type": "tool_search_tool_result_error",
    "error_code": "invalid_tool_input",
    "error_message": "Invalid regular expression pattern: missing ) at position 1"
  }
}
```

The API defines these `error_code` values:

* `invalid_tool_input`: the search input was invalid, for example a malformed regex pattern or a pattern over the 200-character limit
* `unavailable`: the search couldn’t run, for example because it timed out or the service was unavailable
* `too_many_requests`: rate limit exceeded for tool search operations
* `execution_time_exceeded`: not returned by tool search, which reports a timeout as `unavailable`
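
Because these failures arrive with a 200 status, your code has to inspect the content to see them. The following sketch extracts them; the `search_errors` helper is hypothetical, and treating `unavailable` and `too_many_requests` as transient is an assumed policy.

```python
# Assumed policy: these codes describe conditions that may clear on their own.
TRANSIENT_CODES = {"unavailable", "too_many_requests"}


def search_errors(content: list[dict]) -> list[tuple[str, bool]]:
    """Hypothetical helper: (error_code, is_transient) for each failed search."""
    errors = []
    for block in content:
        if block["type"] != "tool_search_tool_result":
            continue
        inner = block["content"]
        if inner["type"] == "tool_search_tool_result_error":
            code = inner["error_code"]
            errors.append((code, code in TRANSIENT_CODES))
    return errors


content = [
    {
        "type": "tool_search_tool_result",
        "tool_use_id": "srvtoolu_01ABC123",
        "content": {
            "type": "tool_search_tool_result_error",
            "error_code": "invalid_tool_input",
            "error_message": "Invalid regular expression pattern: missing ) at position 1",
        },
    }
]

print(search_errors(content))  # [('invalid_tool_input', False)]
```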

### Common mistakes

<Accordion title="400 error: all tools are deferred">
  **Cause:** You set `defer_loading: true` on every tool, including the tool search tool.

  **Fix:** Remove `defer_loading` from the tool search tool:

  ```json
  {
    "type": "tool_search_tool_regex_20251119",
    "name": "tool_search_tool_regex"
  }
  ```
</Accordion>

<Accordion title="400 error: missing tool definition">
  **Cause:** A `tool_reference` points to a tool not in your `tools` array.

  **Fix:** Ensure every tool that could be discovered has a complete definition:

  ```json
  {
    "name": "my_tool",
    "description": "Full description here",
    "input_schema": {
      "type": "object"
    },
    "defer_loading": true
  }
  ```
</Accordion>

<Accordion title="Claude doesn’t find expected tools">
  **Cause:** The regex pattern doesn’t match the tool’s name, description, argument names, or argument descriptions.

  **Debugging steps:**

  1. Check the tool’s name, description, argument names, and argument descriptions. Claude searches all of these fields.
  2. Test the pattern: `import re; print(re.search(r"your_pattern", "tool_name", re.IGNORECASE))`. A result of `None` means no match.
  3. Rule out casing: matching is case-insensitive, so casing differences aren’t the problem.
  4. Expect broad patterns: Claude uses patterns such as `".*weather.*"`, not exact matches.

  **Tip:** Add common keywords to tool descriptions to improve discoverability.
</Accordion>
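
To debug a missing tool, it helps to see which searchable fields a pattern hits. This sketch tests each field separately; the `matching_fields` helper and the `get_forecast` tool are hypothetical.

```python
import re


def matching_fields(pattern: str, tool: dict) -> list[str]:
    """Hypothetical helper: labels of the searchable fields the pattern matches."""
    fields = {"name": tool["name"], "description": tool.get("description", "")}
    properties = tool.get("input_schema", {}).get("properties", {})
    for argument, schema in properties.items():
        fields[f"argument name: {argument}"] = argument
        fields[f"argument description: {argument}"] = schema.get("description", "")
    return [
        label for label, text in fields.items() if re.search(pattern, text, re.IGNORECASE)
    ]


# Hypothetical tool that never mentions the word "weather".
tool = {
    "name": "get_forecast",
    "description": "Return conditions for a city",
    "input_schema": {
        "type": "object",
        "properties": {"city": {"type": "string", "description": "City name"}},
    },
}

print(matching_fields(".*weather.*", tool))  # []
print(matching_fields("city", tool))
# ['description', 'argument name: city', 'argument description: city']
```

An empty result for a likely pattern suggests adding that keyword, here “weather”, to the description.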

## Prompt caching

To learn how `defer_loading` preserves prompt caching, see [Tool use with prompt caching](https://platform.claude.com/docs/en/agents-and-tools/tool-use/tool-use-with-prompt-caching).

A tool with `defer_loading: true` can’t also carry `cache_control`: the API returns a 400 error. Put the cache breakpoint on a non-deferred tool instead.
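
As a sketch, the following hypothetical `add_cache_breakpoint` helper places an `ephemeral` breakpoint on the last non-deferred tool. Choosing the last one is an assumed convention, and `send_message` is a made-up tool.

```python
def add_cache_breakpoint(tools: list[dict]) -> list[dict]:
    """Hypothetical helper: return a copy with cache_control on a non-deferred tool."""
    loaded = [i for i, tool in enumerate(tools) if not tool.get("defer_loading", False)]
    if not loaded:
        raise ValueError("at least one tool must be non-deferred")
    target = loaded[-1]  # Assumed convention: the last non-deferred tool.
    result = [dict(tool) for tool in tools]  # Shallow copies leave the input unchanged.
    result[target]["cache_control"] = {"type": "ephemeral"}
    return result


tools = [
    {"type": "tool_search_tool_regex_20251119", "name": "tool_search_tool_regex"},
    {"name": "send_message", "input_schema": {"type": "object"}},  # Hypothetical.
    {"name": "get_weather", "input_schema": {"type": "object"}, "defer_loading": True},
]

cached = add_cache_breakpoint(tools)
print([tool["name"] for tool in cached if "cache_control" in tool])  # ['send_message']
```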

## Streaming

With streaming enabled, you receive tool search events as part of the stream:

```sse
event: content_block_start
data: {"type": "content_block_start", "index": 1, "content_block": {"type": "server_tool_use", "id": "srvtoolu_xyz789", "name": "tool_search_tool_regex"}}

: Search pattern streamed
event: content_block_delta
data: {"type": "content_block_delta", "index": 1, "delta": {"type": "input_json_delta", "partial_json": "{\"pattern\":\"weather\"}"}}

: Pause while search runs

: Search results streamed
event: content_block_start
data: {"type": "content_block_start", "index": 2, "content_block": {"type": "tool_search_tool_result", "tool_use_id": "srvtoolu_xyz789", "content": {"type": "tool_search_tool_search_result", "tool_references": [{"type": "tool_reference", "tool_name": "get_weather"}]}}}

: Claude continues with discovered tools
```
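
The following sketch shows one way to pull the search input and the discovered tool names out of these events. It assumes you have already decoded each `data:` payload into a dictionary, and it splits the pattern across two deltas to illustrate why fragments are joined before parsing. The `summarize_search` helper is hypothetical.

```python
import json


def summarize_search(events: list[dict]) -> tuple[list[dict], list[str]]:
    """Hypothetical helper: return (search inputs, discovered tool names)."""
    inputs: dict[int, str] = {}  # Content block index -> accumulated JSON text
    discovered: list[str] = []
    for event in events:
        if event["type"] == "content_block_start":
            block = event["content_block"]
            if block["type"] == "server_tool_use" and block["name"].startswith(
                "tool_search_tool"
            ):
                inputs[event["index"]] = ""
            elif block["type"] == "tool_search_tool_result":
                refs = block["content"].get("tool_references", [])
                discovered.extend(ref["tool_name"] for ref in refs)
        elif event["type"] == "content_block_delta" and event["index"] in inputs:
            # A single fragment might not be valid JSON, so parse only at the end.
            inputs[event["index"]] += event["delta"]["partial_json"]
    return [json.loads(text or "{}") for text in inputs.values()], discovered


# Events modeled on the stream above; the two-part split is an assumption.
events = [
    {"type": "content_block_start", "index": 1, "content_block": {
        "type": "server_tool_use", "id": "srvtoolu_xyz789",
        "name": "tool_search_tool_regex"}},
    {"type": "content_block_delta", "index": 1,
     "delta": {"type": "input_json_delta", "partial_json": '{"pattern":'}},
    {"type": "content_block_delta", "index": 1,
     "delta": {"type": "input_json_delta", "partial_json": '"weather"}'}},
    {"type": "content_block_start", "index": 2, "content_block": {
        "type": "tool_search_tool_result", "tool_use_id": "srvtoolu_xyz789",
        "content": {"type": "tool_search_tool_search_result", "tool_references": [
            {"type": "tool_reference", "tool_name": "get_weather"}]}}},
]

print(summarize_search(events))  # ([{'pattern': 'weather'}], ['get_weather'])
```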

## Batch requests

You can include the tool search tool in the [Message Batches API](https://platform.claude.com/docs/en/build-with-claude/batch-processing).
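
Each batch entry pairs a `custom_id` with the same `params` you would send to the Messages API, so the tool list goes inside `params`. This sketch only builds the request body and doesn’t send it. The `build_batch` helper, the `get_weather` definition, the prompts, the IDs, and the `max_tokens` value are assumptions for illustration.

```python
# Hypothetical catalog: the search tool plus one deferred tool.
TOOLS = [
    {"type": "tool_search_tool_regex_20251119", "name": "tool_search_tool_regex"},
    {
        "name": "get_weather",
        "description": "Get the weather for a city",
        "input_schema": {"type": "object", "properties": {"city": {"type": "string"}}},
        "defer_loading": True,
    },
]


def build_batch(prompts: list[str]) -> dict:
    """Hypothetical helper: build one batch entry per prompt."""
    return {
        "requests": [
            {
                "custom_id": f"request-{i}",  # Must be unique within the batch
                "params": {
                    "model": "claude-opus-4-6",
                    "max_tokens": 1024,  # Assumed value
                    "tools": TOOLS,
                    "messages": [{"role": "user", "content": prompt}],
                },
            }
            for i, prompt in enumerate(prompts)
        ]
    }


batch = build_batch(["Weather in Paris?", "Weather in Tokyo?"])
print([entry["custom_id"] for entry in batch["requests"]])  # ['request-0', 'request-1']
```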

## Limits and best practices

### Limits

* **Maximum deferred tools:** 10,000 tools with `defer_loading: true` per request
* **Search results:** each search returns up to 5 matching tools by default; Claude can set `limit` in its search input to any integer from 1 to 10,000
* **Pattern and query length:** maximum 200 characters for regex patterns and 500 characters for BM25 queries
* **Model support:** see [Model compatibility](https://platform.claude.com/docs/en/agents-and-tools/tool-use/tool-search-tool#model-compatibility)
* **Platform support:** see [Availability](https://platform.claude.com/docs/en/agents-and-tools/tool-use/tool-search-tool#feature-availability)
* **[Amazon Bedrock (`bedrock-runtime`)](https://platform.claude.com/docs/en/build-with-claude/claude-on-amazon-bedrock-legacy):** tool search works through the InvokeModel API, not the Converse API
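
The numeric limits above can be checked locally. Claude writes the search input itself, so the length checks in this sketch are mainly useful for candidate patterns and queries you try while debugging. The `limit_violations` helper and its messages are hypothetical.

```python
# Limits listed above.
MAX_DEFERRED_TOOLS = 10_000
MAX_REGEX_CHARS = 200
MAX_BM25_CHARS = 500


def limit_violations(
    tools: list[dict], regex_pattern: str = "", bm25_query: str = ""
) -> list[str]:
    """Hypothetical helper: list each documented limit that the inputs exceed."""
    violations = []
    deferred = sum(1 for tool in tools if tool.get("defer_loading"))
    if deferred > MAX_DEFERRED_TOOLS:
        violations.append("too many deferred tools")
    if len(regex_pattern) > MAX_REGEX_CHARS:
        violations.append("regex pattern too long")
    if len(bm25_query) > MAX_BM25_CHARS:
        violations.append("BM25 query too long")
    return violations


print(limit_violations([], regex_pattern="a" * 201))  # ['regex pattern too long']
```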

### When to use tool search

Use tool search when any of the following apply:

* You have 10 or more tools available.
* Your tool definitions consume more than 10k tokens.
* Tool selection accuracy drops as you add more tools.
* You aggregate multiple MCP servers (200+ tools).
* Your tool library grows over time.

Standard tool calling, without tool search, is a better fit when you have fewer than 10 tools, every request uses every tool, or your tool definitions are very small (fewer than 100 tokens in total).
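
The measurable criteria above can be combined into a rough rule of thumb. The two sets of guidelines can overlap, so the precedence in this sketch is an assumption: always-used or tiny tool sets skip search, and definitions over 10k tokens favor search even with fewer than 10 tools. The function and the sample numbers are hypothetical.

```python
def should_use_tool_search(
    tool_count: int, definition_tokens: int, all_tools_always_used: bool = False
) -> bool:
    """Hypothetical heuristic built from the thresholds above."""
    # Assumed precedence: these cases favor standard tool calling first.
    if all_tools_always_used or definition_tokens < 100:
        return False
    return tool_count >= 10 or definition_tokens > 10_000


print(should_use_tool_search(40, 55_000))  # True
print(should_use_tool_search(6, 1_200))  # False
```

Selection accuracy and library growth aren’t captured here, so weigh those separately.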

### Optimization tips

* Keep your 3–5 most frequently used tools non-deferred.
* Write clear, descriptive tool names and descriptions.
* Use consistent namespacing in tool names: prefix by service or resource (for example, `github_`, `slack_`) so one search matches the whole group.
* Use keywords in descriptions that match how users describe tasks.
* Add a system prompt section describing available tool categories: “You can search for tools to interact with Slack, GitHub, and Jira.”
* Monitor which tools Claude discovers to refine your descriptions.
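
As a sketch of the first and third tips, the following code keeps the most frequently called tools loaded, defers the rest, and shows one prefix pattern matching a whole namespace. It assumes you log the name of each tool Claude calls. The helper, the tool names, and the log are hypothetical.

```python
import re
from collections import Counter


def defer_rare_tools(tools: list[dict], call_log: list[str], keep: int = 3) -> list[dict]:
    """Hypothetical helper: defer every tool outside the `keep` most called."""
    frequent = {name for name, _ in Counter(call_log).most_common(keep)}
    return [
        tool if tool["name"] in frequent else {**tool, "defer_loading": True}
        for tool in tools
    ]


# Hypothetical tools, prefixed by service.
names = ["github_create_issue", "github_list_prs", "slack_post_message",
         "slack_search", "jira_get_ticket"]
tools = [{"name": n, "description": n.replace("_", " "),
          "input_schema": {"type": "object"}} for n in names]

# Hypothetical log with one entry per tool call.
call_log = (["slack_post_message"] * 3 + ["github_create_issue"] * 2
            + ["jira_get_ticket"] * 2 + ["slack_search"])

configured = defer_rare_tools(tools, call_log)
print([t["name"] for t in configured if t.get("defer_loading")])
# ['github_list_prs', 'slack_search']
print([n for n in names if re.search(r"^github_", n)])
# ['github_create_issue', 'github_list_prs']
```

Add the tool search tool to the list after this step so that it stays non-deferred.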

## Usage

Tool search isn’t metered as a separate server tool. The response’s `usage.server_tool_use` object has no tool search field, and the tool definitions that search loads into context count as input tokens like any other tool definition.
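
Because loaded definitions appear only in the input token counts, one way to track their effect is to total those counts for each response. This sketch assumes you want cached and uncached input tokens summed together. The helper is hypothetical and the numbers are placeholders, not measurements.

```python
def total_input_tokens(usage: dict) -> int:
    """Hypothetical helper: sum uncached, cache-write, and cache-read input tokens."""
    fields = ("input_tokens", "cache_creation_input_tokens", "cache_read_input_tokens")
    # Missing or null fields count as zero.
    return sum(usage.get(field) or 0 for field in fields)


# Placeholder values for illustration only.
usage = {"input_tokens": 900, "cache_read_input_tokens": 2_000, "output_tokens": 150}
print(total_input_tokens(usage))  # 2900
```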

## Next steps

<CardGroup cols={2}>
  <Card title="Memory tool" icon="brain" href="https://platform.claude.com/docs/en/agents-and-tools/tool-use/memory-tool">
    Let Claude store and retrieve information across conversations by implementing the memory tool’s file operations in your application.
  </Card>

  <Card title="Tool reference" icon="book" href="https://platform.claude.com/docs/en/agents-and-tools/tool-use/tool-reference">
    Directory of Anthropic-provided tools and reference for optional tool definition properties.
  </Card>

  <Card title="MCP connector" icon="link" href="https://platform.claude.com/docs/en/agents-and-tools/mcp-connector">
    Configure MCP toolsets with deferred loading.
  </Card>

  <Card title="Tool use with prompt caching" icon="bolt" href="https://platform.claude.com/docs/en/agents-and-tools/tool-use/tool-use-with-prompt-caching">
    Cache tool definitions across turns and understand what invalidates your cache.
  </Card>

  <Card title="Define tools" icon="hammer" href="https://platform.claude.com/docs/en/agents-and-tools/tool-use/define-tools">
    Specify tool schemas, write effective descriptions, and control when Claude calls your tools.
  </Card>
</CardGroup>

## Availability

The tool search tool is available on every model and is eligible for zero data retention.

### API support

* **[Managed Agents](https://platform.claude.com/docs/en/managed-agents/overview)**: Not available.

#### Claude API, [Amazon Bedrock](https://platform.claude.com/docs/en/build-with-claude/claude-in-amazon-bedrock), [Claude Platform on AWS](https://platform.claude.com/docs/en/build-with-claude/claude-platform-on-aws), [Claude Models on Google Cloud (Anthropic managed)](https://platform.claude.com/docs/en/build-with-claude/claude-models-on-google-cloud/anthropic-managed), [Claude Models on Google Cloud (Google managed)](https://platform.claude.com/docs/en/build-with-claude/claude-models-on-google-cloud/google-managed), [Microsoft Foundry](https://platform.claude.com/docs/en/build-with-claude/claude-in-microsoft-foundry)

| API | Status | Models |
| ----- | ----- | ----- |
| [Messages API](https://platform.claude.com/docs/en/build-with-claude/working-with-messages) | Available | [All models](https://platform.claude.com/docs/en/models/overview) |

#### [Amazon Bedrock (bedrock-runtime)](https://platform.claude.com/docs/en/build-with-claude/claude-on-amazon-bedrock-legacy)

| API | Status | Models |
| ----- | ----- | ----- |
| [Messages API](https://platform.claude.com/docs/en/build-with-claude/working-with-messages) | Available<sup>1</sup> | All models |

1. Available through the InvokeModel API, not the Converse API.

### Data handling

[Data handling overview](https://platform.claude.com/docs/en/manage-claude/api-and-data-retention#feature-eligibility)

| Item | Zero data retention | HIPAA |
| ----- | ----- | ----- |
| Status | Eligible (restrictions apply to [Covered Models](https://platform.claude.com/docs/en/manage-claude/api-and-data-retention#model-specific-data-retention-requirements)) | Not eligible |
| Details | Server-side tool run by Anthropic; the tool definitions in the request are searched in memory per call and nothing is stored after the response. | — |

Applicable endpoints:

* `/v1/messages` with `tool_search` tool