---
title: Troubleshooting tool use
url: https://platform.claude.com/docs/en/agents-and-tools/tool-use/troubleshooting-tool-use
description: Fix the most common tool-use errors with symptom-to-fix diagnostic tables.
---

Find the symptom or error you see, and then apply the fix listed for it.

## Claude calls the wrong tool

| Symptom | Likely cause | Fix |
| ----- | ----- | ----- |
| Claude calls tool A when you wanted tool B | Description ambiguity | Sharpen descriptions. Differentiate tools by WHEN to use them, not only WHAT they do. See [Define tools](https://platform.claude.com/docs/en/agents-and-tools/tool-use/define-tools). |
| Claude never calls your tool | Tool name collision or overly generic schema | Check for duplicate names across your tool list. Add `input_examples` to make the intended use concrete. |
| Claude calls a tool with the wrong parameter types | Ambiguous schema | Add `strict: true` (if your schema is in the supported subset) or add `input_examples`. |
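
The following minimal sketch applies the first two fixes. Each description says when to use the tool and when to use the other one, `input_examples` shows a concrete input, and a small check finds name collisions. The tool names, parameters, example values, and the `duplicate_names` helper are hypothetical.

```python
from collections import Counter

# Hypothetical tools with overlapping purposes. Each description states
# when to use the tool and names the alternative.
tools = [
    {
        "name": "search_orders",
        "description": (
            "Search orders by customer email. Use this when you don't have "
            "an order ID. If the user gives an order ID, use get_order instead."
        ),
        "input_schema": {
            "type": "object",
            "properties": {"email": {"type": "string"}},
            "required": ["email"],
        },
        "input_examples": [{"email": "jane@example.com"}],
    },
    {
        "name": "get_order",
        "description": (
            "Fetch one order by its ID. Use this only when the user gives an "
            "order ID. Otherwise, use search_orders."
        ),
        "input_schema": {
            "type": "object",
            "properties": {"order_id": {"type": "string"}},
            "required": ["order_id"],
        },
        "input_examples": [{"order_id": "A-1001"}],
    },
]


def duplicate_names(tool_list):
    """Hypothetical helper: return tool names that appear more than once."""
    counts = Counter(tool["name"] for tool in tool_list)
    return sorted(name for name, count in counts.items() if count > 1)


print(duplicate_names(tools))  # []
print(duplicate_names(tools + tools[:1]))  # ['search_orders']
```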

## Claude invents tool parameters

| Symptom | Likely cause | Fix |
| ----- | ----- | ----- |
| Claude sends a parameter that doesn’t exist in your schema | Without strict mode, the model can generate extra parameters | Add `strict: true` if your schema is in the [supported subset](https://platform.claude.com/docs/en/agents-and-tools/tool-use/strict-tool-use). |
| Claude sends parameter values outside your enum | Strict mode is off, or the enum is too large | Add `strict: true` if your schema is in the supported subset, shrink the enum, or add `input_examples` showing valid choices. |
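
The following sketch shows a strict tool definition with a small enum, plus a client-side check you could run when your schema can't use strict mode. The tool, its parameters, and the `find_invented_input` helper are hypothetical. It assumes the schema falls in the supported subset, so confirm that against the strict tool use page.

```python
# Hypothetical tool. Assumption: this schema is in the strict-mode subset.
tool = {
    "name": "set_ticket_priority",
    "description": "Set the priority of an existing support ticket.",
    "strict": True,
    "input_schema": {
        "type": "object",
        "properties": {
            "ticket_id": {"type": "string"},
            "priority": {"type": "string", "enum": ["low", "medium", "high"]},
        },
        "required": ["ticket_id", "priority"],
        "additionalProperties": False,
    },
    "input_examples": [{"ticket_id": "T-1", "priority": "high"}],
}


def find_invented_input(schema, tool_input):
    """Hypothetical helper: list top-level unknown keys and out-of-enum values."""
    properties = schema["properties"]
    problems = []
    for key, value in tool_input.items():
        if key not in properties:
            problems.append(f"unknown parameter: {key}")
        elif "enum" in properties[key] and value not in properties[key]["enum"]:
            problems.append(f"value outside enum: {key}={value}")
    return problems


bad_input = {"ticket_id": "T-1", "priority": "urgent", "assignee": "sam"}
print(find_invented_input(tool["input_schema"], bad_input))
# ['value outside enum: priority=urgent', 'unknown parameter: assignee']
```

The helper checks only top-level properties. It is not a full JSON Schema validator.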

## Parallel tool calls don’t work

| Symptom | Likely cause | Fix |
| ----- | ----- | ----- |
| Claude calls tools sequentially when parallel would be better | Tool results are split across separate messages in the history | Send all `tool_result` blocks for a response in ONE user message, not one message per result. See [Parallel tool use](https://platform.claude.com/docs/en/agents-and-tools/tool-use/parallel-tool-use). |
| `disable_parallel_tool_use` seems ignored | Set too late in the conversation | Set it on the request whose response contains the `tool_use` blocks. Setting it on a later request has no effect on earlier tool calls. |
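
The following minimal sketch collects the results of two parallel tool calls into one user message. The `get_weather` tool, the IDs, and the `run_tool` and `results_message` helpers are hypothetical, and plain dictionaries stand in for an API response.

```python
def run_tool(name, tool_input):
    """Hypothetical stand-in for your tool dispatcher."""
    return f"{name} result for {tool_input['city']}"


def results_message(assistant_content):
    """Hypothetical helper: one user message holding every tool_result."""
    return {
        "role": "user",
        "content": [
            {
                "type": "tool_result",
                "tool_use_id": block["id"],
                "content": run_tool(block["name"], block["input"]),
            }
            for block in assistant_content
            if block["type"] == "tool_use"
        ],
    }


# Hypothetical assistant content with two parallel tool calls.
assistant_content = [
    {"type": "text", "text": "Checking both cities."},
    {"type": "tool_use", "id": "toolu_a", "name": "get_weather", "input": {"city": "Paris"}},
    {"type": "tool_use", "id": "toolu_b", "name": "get_weather", "input": {"city": "Tokyo"}},
]

message = results_message(assistant_content)
print([block["tool_use_id"] for block in message["content"]])  # ['toolu_a', 'toolu_b']
```

To turn parallel calls off instead, set the flag inside `tool_choice`, as in `{"type": "auto", "disable_parallel_tool_use": true}`.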

## Cache keeps invalidating

| Symptom | Likely cause | Fix |
| ----- | ----- | ----- |
| Every request is a cache miss | `tool_choice`, the thinking configuration, or `output_config.effort` varying between requests | Keep `tool_choice` stable or place the `cache_control` breakpoint before the variation point; hold the thinking configuration and effort level constant for the life of a cached conversation. See [Tool use with prompt caching](https://platform.claude.com/docs/en/agents-and-tools/tool-use/tool-use-with-prompt-caching) and [Thinking context and caching](https://platform.claude.com/docs/en/build-with-claude/thinking/reference/context-and-caching#prompt-caching). |
| Adding a tool mid-conversation breaks cache | Tool prepended to the tools array | Declare the tool with `defer_loading: true` from the first request and let tool search load it inline, instead of adding it to the array later. |
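
One way to find the cause is to compare consecutive request bodies. The following sketch reports which of the settings in the table changed. The helpers and tool names are hypothetical, and the tool definitions are abbreviated to their names.

```python
def cache_inputs(request):
    """Hypothetical helper: extract the settings named in the table."""
    return {
        "tools": request.get("tools"),
        "tool_choice": request.get("tool_choice"),
        "thinking": request.get("thinking"),
        "effort": request.get("output_config", {}).get("effort"),
    }


def changed_inputs(previous, current):
    """Hypothetical helper: list the settings that differ between two requests."""
    before, after = cache_inputs(previous), cache_inputs(current)
    return [key for key in before if before[key] != after[key]]


# Abbreviated, hypothetical request bodies.
first = {"tools": [{"name": "get_weather"}], "tool_choice": {"type": "auto"}}
second = {
    "tools": [{"name": "get_time"}, {"name": "get_weather"}],  # Tool added later
    "tool_choice": {"type": "any"},  # tool_choice changed
}

print(changed_inputs(first, second))  # ['tools', 'tool_choice']
```

An empty list rules out only these four settings. The helper doesn't compare the system prompt or earlier messages.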

## Errors at request time

The Error column shows part of each message, and `...` stands for text that varies.

| Error | Cause | Fix |
| ----- | ----- | ----- |
| `tool_use ids were found without tool_result blocks immediately after` | Missing `tool_result` for some `tool_use` IDs, or `tool_result` is not the first content block in the user message | Return one `tool_result` for every `tool_use` block in the assistant response. Put `tool_result` blocks before any text. See [Handle tool calls](https://platform.claude.com/docs/en/agents-and-tools/tool-use/handle-tool-calls) and [Parallel tool use](https://platform.claude.com/docs/en/agents-and-tools/tool-use/parallel-tool-use). |
| `was found without a corresponding ... block` | The follow-up request prevents a waiting server tool from running | See [A server tool call has no result block](https://platform.claude.com/docs/en/agents-and-tools/tool-use/troubleshooting-tool-use#a-server-tool-call-has-no-result-block). |
| `The block is bound to a different conversation` | On a [model with preserved thinking](https://platform.claude.com/docs/en/build-with-claude/preserved-thinking/prefix-checks#outcomes), you sent a thinking block back after changing the system prompt, the tools, or a message before the block | To continue the conversation, [drop the invalid thinking blocks](https://platform.claude.com/docs/en/build-with-claude/preserved-thinking/fix-bound-to-a-different-conversation). To prevent the error, [append updates instead of editing what you already sent](https://platform.claude.com/docs/en/build-with-claude/preserved-thinking/change-tools-or-instructions). |
| `Unsupported regex feature in pattern field: ...` | A strict tool’s `pattern` uses a regex feature that strict mode can’t compile, such as a backreference, a word boundary, or a large `{n,m}` range | Simplify the pattern. See [JSON Schema limitations](https://platform.claude.com/docs/en/build-with-claude/structured-outputs/schema-rules#json-schema-limitations). |
| `Invalid regex in pattern field: ...` | A strict tool’s `pattern` has a lookahead, a lookbehind, or a syntax error | Remove any lookahead or lookbehind and fix any syntax errors. See [JSON Schema limitations](https://platform.claude.com/docs/en/build-with-claude/structured-outputs/schema-rules#json-schema-limitations). |
| `At least one tool must have defer_loading=false` | Every tool has `defer_loading: true` | Remove `defer_loading` from at least one tool. Never defer the tool search tool itself. |
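
You can catch the first and last errors in the table before you send the request. The following sketch checks that every `tool_use` block is answered by a `tool_result` block placed before any text, and that at least one tool isn't deferred. The helpers, IDs, and tool name are hypothetical, and the check is not a copy of the API's own validation.

```python
from itertools import takewhile


def blocks(message):
    """Hypothetical helper: return content blocks, or none for string content."""
    content = message["content"]
    return [] if isinstance(content, str) else content


def preflight(messages, tools):
    """Hypothetical helper: return problems found in a request body."""
    problems = []
    if tools and all(tool.get("defer_loading") for tool in tools):
        problems.append("every tool is deferred")

    # Pair each message with the next one. The last pairs with an empty message.
    for current, following in zip(messages, messages[1:] + [{"content": []}]):
        if current["role"] != "assistant":
            continue
        expected = {b["id"] for b in blocks(current) if b["type"] == "tool_use"}
        # Count only tool_result blocks that come before any other block type.
        leading = takewhile(lambda b: b["type"] == "tool_result", blocks(following))
        answered = {b["tool_use_id"] for b in leading}
        for tool_use_id in sorted(expected - answered):
            problems.append(f"no leading tool_result for {tool_use_id}")
    return problems


messages = [
    {"role": "user", "content": "What time is it?"},
    {
        "role": "assistant",
        "content": [{"type": "tool_use", "id": "toolu_a", "name": "get_time", "input": {}}],
    },
    {
        "role": "user",
        "content": [
            {"type": "text", "text": "Here you go."},  # Text first: wrong order
            {"type": "tool_result", "tool_use_id": "toolu_a", "content": "09:00"},
        ],
    },
]

print(preflight(messages, [{"name": "get_time"}]))
# ['no leading tool_result for toolu_a']
```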

### A server tool call has no result block

A [server tool](https://platform.claude.com/docs/en/agents-and-tools/tool-use/server-tools) is still waiting to run when its `server_tool_use` or `mcp_tool_use` block has no result block. The error `was found without a corresponding ... block` means the follow-up request prevents the waiting tool from running. To find the reason, check the error message and the previous response’s `stop_reason`, and use the first case that matches:

* **The message ends with ``but no `<name>` tool was provided`` or `is not available after the last message`:** Here, `<name>` is the tool’s name, such as `web_search`. The request no longer defines the tool. Send the same `tools` array as before, and the same `mcp_servers` for an MCP tool.
* **The previous `stop_reason` was `tool_use`:** Your user message had content after the `tool_result` blocks. Send only the `tool_result` blocks, one for each client `tool_use` block.
* **The previous `stop_reason` was `pause_turn`:** You added a user message. Remove it so that the request ends with the paused response as an `assistant` message.
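
The three cases can be sketched as one function that builds the follow-up request. The `follow_up` helper, the ID, and the query are hypothetical. Plain dictionaries stand in for the request and response, and the tool definition is abbreviated to its name.

```python
def follow_up(request, response, tool_results=()):
    """Hypothetical helper: build the next request while a server tool waits."""
    messages = [
        *request["messages"],
        {"role": "assistant", "content": response["content"]},
    ]
    stop_reason = response["stop_reason"]
    if stop_reason == "tool_use":
        # Send only tool_result blocks, with nothing after them.
        messages.append({"role": "user", "content": list(tool_results)})
    elif stop_reason != "pause_turn":
        raise ValueError(f"unhandled stop_reason: {stop_reason}")
    # For pause_turn, the request ends with the assistant message.
    # Copying the request carries over tools and mcp_servers unchanged.
    return {**request, "messages": messages}


request = {
    "tools": [{"name": "web_search"}],  # Abbreviated definition
    "messages": [{"role": "user", "content": "Find the release notes."}],
}
paused = {
    "stop_reason": "pause_turn",
    "content": [
        {
            "type": "server_tool_use",
            "id": "srvtoolu_a",
            "name": "web_search",
            "input": {"query": "release notes"},
        }
    ],
}

next_request = follow_up(request, paused)
print(next_request["messages"][-1]["role"])  # assistant
```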

For the full steps, see [When a server tool is still waiting](https://platform.claude.com/docs/en/build-with-claude/handling-stop-reasons#when-a-server-tool-is-still-waiting) and the [`pause_turn` stop reason](https://platform.claude.com/docs/en/build-with-claude/handling-stop-reasons#pause-turn).

## Error: thinking blocks cannot be modified

If a request fails with a 400 `invalid_request_error` whose message contains `` `thinking` or `redacted_thinking` blocks in the latest assistant message cannot be modified `` when continuing a conversation after a tool call, your application is altering the assistant’s thinking blocks before sending them back. Send the entire assistant message back unchanged, then append your `tool_result`.
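
The following minimal sketch passes the assistant content through untouched and then appends the result. The `continue_after_tool` helper, the tool, the ID, and the placeholder thinking text and signature are hypothetical.

```python
def continue_after_tool(messages, assistant_content, tool_use_id, result):
    """Hypothetical helper: extend the history without editing the assistant turn."""
    return [
        *messages,
        # Pass every block through as received: no filtering, trimming, or reordering.
        {"role": "assistant", "content": assistant_content},
        {
            "role": "user",
            "content": [
                {"type": "tool_result", "tool_use_id": tool_use_id, "content": result}
            ],
        },
    ]


# Hypothetical response content with placeholder values.
assistant_content = [
    {"type": "thinking", "thinking": "placeholder text", "signature": "placeholder"},
    {"type": "tool_use", "id": "toolu_a", "name": "get_time", "input": {}},
]

history = continue_after_tool(
    [{"role": "user", "content": "What time is it?"}],
    assistant_content,
    "toolu_a",
    "09:00",
)
print([message["role"] for message in history])  # ['user', 'assistant', 'user']
```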

See [Thinking blocks cannot be modified](https://platform.claude.com/docs/en/api/errors#thinking-blocks-cannot-be-modified) for the full error and fix steps.

## Claude flags tool results as prompt injection

| Symptom | Likely cause | Fix |
| ----- | ----- | ----- |
| Claude refuses to act on a tool result, or asks the user to confirm instructions that came from it | Your own instructions arrive inside the `tool_result` content | Claude is trained to treat instructions inside tool results as potentially untrusted third-party content. Move your instructions out of the tool result: send them in a `user` turn after the `tool_result` block, or, on supported models, in a [mid-conversation system message](https://platform.claude.com/docs/en/build-with-claude/mid-conversation-system-messages). Limit the tool result to the data. See [Mitigate jailbreaks and prompt injections](https://platform.claude.com/docs/en/test-and-evaluate/strengthen-guardrails/mitigate-jailbreaks#indirect-prompt-injection). |
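
The following sketch shows one way to separate the two, assuming you send the instruction as a text block in the same user turn. The helper, ID, data, and instruction are hypothetical.

```python
import json


def result_with_instruction(tool_use_id, data, instruction):
    """Hypothetical helper: keep data in the tool_result and instructions outside it."""
    return {
        "role": "user",
        "content": [
            # The tool_result comes first and carries only the data.
            {"type": "tool_result", "tool_use_id": tool_use_id, "content": json.dumps(data)},
            # Your instruction follows as a separate text block.
            {"type": "text", "text": instruction},
        ],
    }


message = result_with_instruction(
    "toolu_a",
    {"order_id": "A-1001", "status": "shipped"},
    "Summarize the order status in one sentence.",
)
print([block["type"] for block in message["content"]])  # ['tool_result', 'text']
```

Don't add the text block while a server tool is still waiting to run. In that case, the user message must contain only `tool_result` blocks.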

## JSON escaping differences between model versions

| Symptom | Cause | Fix |
| ----- | ----- | ----- |
| String comparison on tool inputs fails with newer models | Unicode and forward-slash escaping differs between model versions | Parse with `json.loads()` or `JSON.parse()`. Never do raw string matching on serialized input. |
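
The following minimal example shows why parsing matters: two valid serializations of the same input differ as strings but match once parsed. The `path` parameter and its value are hypothetical, and neither form is tied to a specific model version.

```python
import json

# Hypothetical inputs. Raw strings keep the JSON escapes intact.
escaped_unicode = r'{"path": "docs/caf\u00e9"}'  # Escaped Unicode, plain slash
escaped_slash = r'{"path": "docs\/café"}'  # Literal Unicode, escaped slash

print(escaped_unicode == escaped_slash)  # False
print(json.loads(escaped_unicode) == json.loads(escaped_slash))  # True
```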

## Next steps

<CardGroup cols={3}>
  <Card title="Define tools" href="https://platform.claude.com/docs/en/agents-and-tools/tool-use/define-tools">
    Write schemas and descriptions that steer Claude toward the right tool.
  </Card>

  <Card title="Handle tool calls" href="https://platform.claude.com/docs/en/agents-and-tools/tool-use/handle-tool-calls">
    Run tools and return results in the required message format.
  </Card>

  <Card title="Tool reference" href="https://platform.claude.com/docs/en/agents-and-tools/tool-use/tool-reference">
    Browse the full directory of Anthropic-provided tools and their version strings.
  </Card>
</CardGroup>