---
title: "Tutorial: Build a tool-using agent"
url: https://platform.claude.com/docs/en/agents-and-tools/tool-use/build-a-tool-using-agent
description: A guided walkthrough from a single tool call to a production-ready agentic loop.
---

This tutorial builds a calendar-management agent in five concentric rings. Each ring is a complete, runnable program that adds exactly one concept to the ring before it. By the end you will have written the agentic loop by hand and then replaced it with the tool runner SDK abstraction.

The example tool is `create_calendar_event`. Its schema uses nested objects, arrays, and optional fields, so you will see how Claude handles realistic input shapes rather than a single flat string.
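
The following minimal sketch shows what those shapes can look like when they reach your code. The field names (`title`, `start`, `end`, `attendees`, `recurrence`) match the tool's schema. The values and the `summarize_event` helper are hypothetical, and the `input` Claude generates might format titles or timestamps differently.

```python
# Hypothetical input with only the required fields.
minimal_input = {
    "title": "Sync",
    "start": "2026-03-30T10:00:00Z",
    "end": "2026-03-30T10:30:00Z",
}

# Hypothetical input that also fills in the optional array and nested object.
full_input = {
    **minimal_input,
    "attendees": ["alice@example.com", "bob@example.com"],
    "recurrence": {"frequency": "weekly", "count": 4},
}


def summarize_event(tool_input: dict) -> str:
    """Hypothetical helper: describe an event in one line."""
    # Required fields are read directly.
    summary = f"{tool_input['title']} from {tool_input['start']} to {tool_input['end']}"

    # Optional fields can be absent, so fall back to an empty value.
    attendees = tool_input.get("attendees", [])
    if attendees:
        summary += f" with {', '.join(attendees)}"

    # The fields inside the nested object are optional too.
    recurrence = tool_input.get("recurrence", {})
    if "frequency" in recurrence:
        summary += f", repeating {recurrence['frequency']}"
    if "count" in recurrence:
        summary += f" (count: {recurrence['count']})"
    return summary


print(summarize_event(minimal_input))
print(summarize_event(full_input))
```

Both inputs fit the same schema, so a tool implementation should not assume that the optional keys are present.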

<Note>
  Every ring runs standalone. With the SDK installed and `ANTHROPIC_API_KEY` set in your environment, you can copy any ring into a fresh file and run it without the code from earlier rings.
</Note>

## Ring 1: Single tool, single turn

This ring is the smallest possible tool-using program: one tool, one user message, one tool call, one result. The code is heavily commented so you can map each step to the [tool use lifecycle](https://platform.claude.com/docs/en/agents-and-tools/tool-use/how-tool-use-works).

The request sends a `tools` array alongside the user message. When Claude determines that a tool call is needed, the response comes back with `stop_reason: "tool_use"` and a `tool_use` content block containing the tool name, a unique `id`, and the structured `input`. Your code runs the tool, then makes a second request that repeats the conversation so far and adds a user message with a `tool_result` block whose `tool_use_id` matches the `id` from the call.
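
To isolate the `id` pairing, here is a minimal offline sketch that uses plain dictionaries instead of SDK objects and makes no API call. The mocked content blocks, the ID `toolu_example`, and the `fake_calendar` and `build_tool_result_message` helpers are hypothetical, and the sketch assumes at most one tool call per response.

```python
import json

# Hypothetical assistant content: a text block followed by a tool_use block.
assistant_content = [
    {"type": "text", "text": "I'll schedule that meeting."},
    {
        "type": "tool_use",
        "id": "toolu_example",  # placeholder ID; the API generates the real one
        "name": "create_calendar_event",
        "input": {
            "title": "Sync",
            "start": "2026-03-30T10:00:00Z",
            "end": "2026-03-30T10:30:00Z",
        },
    },
]


def fake_calendar(name: str, tool_input: dict) -> dict:
    """Hypothetical stand-in for a calendar API; ignores its arguments."""
    return {"event_id": "evt_123", "status": "created"}


def build_tool_result_message(content: list, run_tool):
    """Hypothetical helper: run the first tool call and wrap its output."""
    # Scan by type, because text blocks can precede the tool_use block.
    call = next((block for block in content if block["type"] == "tool_use"), None)
    if call is None:
        return None  # No tool call, so there is no result to send back.

    output = run_tool(call["name"], call["input"])
    return {
        "role": "user",
        "content": [
            {
                "type": "tool_result",
                "tool_use_id": call["id"],  # copied from the tool_use block
                "content": json.dumps(output),
            }
        ],
    }


message = build_tool_result_message(assistant_content, fake_calendar)
print(json.dumps(message, indent=2))
```

Copying the `id` from the call, rather than constructing one, is what links the result to the call it answers. The complete program performs the same pairing against the live API.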

<CodeGroup exclude="shell:cURL, shell:CLI">
  <CodeGroupItem language="cURL">
    This workflow needs more logic than a single shell command. Use the [Anthropic SDK](https://platform.claude.com/docs/en/cli-sdks-libraries/overview) to run it.
  </CodeGroupItem>

  <CodeGroupItem language="CLI">
    This workflow needs more logic than a single shell command. Use the [Anthropic SDK](https://platform.claude.com/docs/en/cli-sdks-libraries/overview) to run it.
  </CodeGroupItem>

  ```python Python
  # Ring 1: Single tool, single turn.

  import json

  import anthropic

  # Create a client. It reads ANTHROPIC_API_KEY from the environment.
  client = anthropic.Anthropic()

  # Define one tool. The input_schema is a JSON Schema object describing
  # the arguments Claude should pass when it calls this tool. This schema
  # includes nested objects (recurrence), arrays (attendees), and optional
  # fields, which is closer to real-world tools than a flat string argument.
  tools = [
      {
          "name": "create_calendar_event",
          "description": "Create a calendar event with attendees and optional recurrence.",
          "input_schema": {
              "type": "object",
              "properties": {
                  "title": {"type": "string"},
                  "start": {"type": "string", "format": "date-time"},
                  "end": {"type": "string", "format": "date-time"},
                  "attendees": {
                      "type": "array",
                      "items": {"type": "string", "format": "email"},
                  },
                  "recurrence": {
                      "type": "object",
                      "properties": {
                          "frequency": {"enum": ["daily", "weekly", "monthly"]},
                          "count": {"type": "integer", "minimum": 1},
                      },
                  },
              },
              "required": ["title", "start", "end"],
          },
      }
  ]

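  # Send the user's request along with the tool definition. Claude determines
  # whether to call the tool based on the request and the tool description.
  # disable_parallel_tool_use asks for at most one tool call in each turn so
  # the single-turn flow that follows stays predictable.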
  response = client.messages.create(
      model="claude-opus-5-6",
      max_tokens=1024,
      tools=tools,
      tool_choice={"type": "auto", "disable_parallel_tool_use": True},
      messages=[
          {
              "role": "user",
              "content": "Schedule a 30-minute sync with alice@example.com and bob@example.com on Monday, March 30, 2026 at 10am.",
          }
      ],
  )

  # When Claude calls a tool, the response has stop_reason "tool_use"
  # and the content array contains a tool_use block alongside any text.
  print(f"stop_reason: {response.stop_reason}")

  # Find the tool_use block. A response might contain text blocks before the
  # tool_use block, so scan the content array rather than assuming position.
  tool_use = next(block for block in response.content if block.type == "tool_use")
  print(f"Tool: {tool_use.name}")
  print(f"Input: {tool_use.input}")

  # Run the tool. In a real system this would call your calendar API.
  # Here the result is hardcoded to keep the example self-contained.
  result = {"event_id": "evt_123", "status": "created"}

  # Send the result back. The tool_result block goes in a user message and
  # its tool_use_id must match the ID from the earlier tool_use block. The
  # assistant's previous response is included so Claude has the full history.
  followup = client.messages.create(
      model="claude-opus-5-6",
      max_tokens=1024,
      tools=tools,
      tool_choice={"type": "auto", "disable_parallel_tool_use": True},
      messages=[
          {
              "role": "user",
              "content": "Schedule a 30-minute sync with alice@example.com and bob@example.com on Monday, March 30, 2026 at 10am.",
          },
          {"role": "assistant", "content": response.content},
          {
              "role": "user",
              "content": [
                  {
                      "type": "tool_result",
                      "tool_use_id": tool_use.id,
                      "content": json.dumps(result),
                  }
              ],
          },
      ],
  )

  # With the tool result, Claude produces a final natural-language
  # answer and stop_reason becomes "end_turn".
  print(f"stop_reason: {followup.stop_reason}")
  final_text = next(block for block in followup.content if block.type == "text")
  print(final_text.text)
  ```

  ```typescript TypeScript
  // Ring 1: Single tool, single turn.

  import Anthropic from "@anthropic-ai/sdk";

  // Create a client. It reads ANTHROPIC_API_KEY from the environment.
  const client = new Anthropic();

  // Define one tool. The input_schema is a JSON Schema object describing
  // the arguments Claude should pass when it calls this tool. This schema
  // includes nested objects (recurrence), arrays (attendees), and optional
  // fields, which is closer to real-world tools than a flat string argument.
  const tools: Anthropic.Tool[] = [
    {
      name: "create_calendar_event",
      description: "Create a calendar event with attendees and optional recurrence.",
      input_schema: {
        type: "object",
        properties: {
          title: { type: "string" },
          start: { type: "string", format: "date-time" },
          end: { type: "string", format: "date-time" },
          attendees: {
            type: "array",
            items: { type: "string", format: "email" }
          },
          recurrence: {
            type: "object",
            properties: {
              frequency: { enum: ["daily", "weekly", "monthly"] },
              count: { type: "integer", minimum: 1 }
            }
          }
        },
        required: ["title", "start", "end"]
      }
    }
  ];

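  // Send the user's request along with the tool definition. Claude determines
  // whether to call the tool based on the request and the tool description.
  // disable_parallel_tool_use asks for at most one tool call in each turn so
  // the single-turn flow that follows stays predictable.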
  const response = await client.messages.create({
    model: "claude-opus-5-6",
    max_tokens: 1024,
    tools,
    tool_choice: { type: "auto", disable_parallel_tool_use: true },
    messages: [
      {
        role: "user",
        content:
          "Schedule a 30-minute sync with alice@example.com and bob@example.com on Monday, March 30, 2026 at 10am."
      }
    ]
  });

  // When Claude calls a tool, the response has stop_reason "tool_use"
  // and the content array contains a tool_use block alongside any text.
  console.log(`stop_reason: ${response.stop_reason}`);

  // Find the tool_use block. A response might contain text blocks before the
  // tool_use block, so scan the content array rather than assuming position.
  const toolUse = response.content.find((block) => block.type === "tool_use")!;
  console.log(`Tool: ${toolUse.name}`);
  console.log(`Input: ${JSON.stringify(toolUse.input)}`);

  // Run the tool. In a real system this would call your calendar API.
  // Here the result is hardcoded to keep the example self-contained.
  const result = { event_id: "evt_123", status: "created" };

  // Send the result back. The tool_result block goes in a user message and
  // its tool_use_id must match the ID from the earlier tool_use block. The
  // assistant's previous response is included so Claude has the full history.
  const followup = await client.messages.create({
    model: "claude-opus-5-6",
    max_tokens: 1024,
    tools,
    tool_choice: { type: "auto", disable_parallel_tool_use: true },
    messages: [
      {
        role: "user",
        content:
          "Schedule a 30-minute sync with alice@example.com and bob@example.com on Monday, March 30, 2026 at 10am."
      },
      { role: "assistant", content: response.content },
      {
        role: "user",
        content: [
          {
            type: "tool_result",
            tool_use_id: toolUse.id,
            content: JSON.stringify(result)
          }
        ]
      }
    ]
  });

  // With the tool result, Claude produces a final natural-language
  // answer and stop_reason becomes "end_turn".
  console.log(`stop_reason: ${followup.stop_reason}`);
  for (const block of followup.content) {
    if (block.type === "text") {
      console.log(block.text);
    }
  }
  ```

  ```csharp C#
  // Ring 1: Single tool, single turn.

  using System;
  using System.Collections.Generic;
  using System.Linq;
  using System.Text.Json;
  using System.Threading.Tasks;
  using Anthropic;
  using Anthropic.Models.Messages;

  // Create a client. It reads ANTHROPIC_API_KEY from the environment.
  AnthropicClient client = new();

  // Define one tool. The input schema is a JSON Schema object describing
  // the arguments Claude should pass when it calls this tool. This schema
  // includes nested objects (recurrence), arrays (attendees), and optional
  // fields, which is closer to real-world tools than a flat string argument.
  List<ToolUnion> tools =
  [
      new ToolUnion(new Tool()
      {
          Name = "create_calendar_event",
          Description = "Create a calendar event with attendees and optional recurrence.",
          InputSchema = new InputSchema()
          {
              Properties = new Dictionary<string, JsonElement>
              {
                  ["title"] = JsonSerializer.SerializeToElement(new { type = "string" }),
                  ["start"] = JsonSerializer.SerializeToElement(new { type = "string", format = "date-time" }),
                  ["end"] = JsonSerializer.SerializeToElement(new { type = "string", format = "date-time" }),
                  ["attendees"] = JsonSerializer.SerializeToElement(new
                  {
                      type = "array",
                      items = new { type = "string", format = "email" },
                  }),
                  ["recurrence"] = JsonSerializer.SerializeToElement(new
                  {
                      type = "object",
                      properties = new
                      {
                          frequency = new { @enum = new[] { "daily", "weekly", "monthly" } },
                          count = new { type = "integer", minimum = 1 },
                      },
                  }),
              },
              Required = ["title", "start", "end"],
          },
      }),
  ];

  // Ask for at most one tool call in each turn so the single-turn flow
  // that follows stays predictable.
  var toolChoice = new ToolChoice(new ToolChoiceAuto { DisableParallelToolUse = true });

  const string userPrompt =
      "Schedule a 30-minute sync with alice@example.com and bob@example.com on Monday, March 30, 2026 at 10am.";

  // Send the user's request along with the tool definition. Claude determines
  // whether to call the tool based on the request and the tool description.
  var response = await client.Messages.Create(new MessageCreateParams
  {
      Model = Model.ClaudeOpus5_6,
      MaxTokens = 1024,
      Tools = tools,
      ToolChoice = toolChoice,
      Messages = [new UserMessageParam { Content = userPrompt }],
  });

  // When Claude calls a tool, the response has stop_reason "tool_use"
  // and the content array contains a tool_use block alongside any text.
  Console.WriteLine($"stop_reason: {response.StopReason?.Raw()}");

  // Find the tool_use block. A response might contain text blocks before the
  // tool_use block, so scan the content array rather than assuming position.
  ToolUseBlock? toolUse = null;
  foreach (var block in response.Content)
  {
      if (block.TryPickToolUse(out var picked))
      {
          toolUse = picked;
          break;
      }
  }
  Console.WriteLine($"Tool: {toolUse!.Name}");
  Console.WriteLine($"Input: {JsonSerializer.Serialize(toolUse.Input)}");

  // Run the tool. In a real system this would call your calendar API.
  // Here the result is hardcoded to keep the example self-contained.
  var result = """{"event_id": "evt_123", "status": "created"}""";

  // Send the result back. The tool_result block goes in a user message and
  // its tool_use_id must match the ID from the earlier tool_use block. The
  // assistant's previous response is included so Claude has the full history.
  List<ContentBlockParam> toolResults =
  [
      new ContentBlockParam(new ToolResultBlockParam()
      {
          ToolUseID = toolUse.ID,
          Content = result,
      }),
  ];

  var followup = await client.Messages.Create(new MessageCreateParams
  {
      Model = Model.ClaudeOpus5_6,
      MaxTokens = 1024,
      Tools = tools,
      ToolChoice = toolChoice,
      Messages =
      [
          new UserMessageParam { Content = userPrompt },
          new AssistantMessageParam { Content = response.Content.Select(block => new ContentBlockParam(block.Json)).ToList() },
          new UserMessageParam { Content = toolResults },
      ],
  });

  // With the tool result, Claude produces a final natural-language
  // answer and stop_reason becomes "end_turn".
  Console.WriteLine($"stop_reason: {followup.StopReason?.Raw()}");
  foreach (var block in followup.Content)
  {
      if (block.TryPickText(out var text))
      {
          Console.WriteLine(text.Text);
      }
  }
  ```

  ```go Go
  // Ring 1: Single tool, single turn.

  package main

  import (
  	"context"
  	"fmt"
  	"log"

  	"github.com/anthropics/anthropic-sdk-go/v2"
  )

  func main() {
  	// Create a client. It reads ANTHROPIC_API_KEY from the environment.
  	client := anthropic.NewClient()
  	ctx := context.Background()

  	// Define one tool. The input schema is a JSON Schema object describing
  	// the arguments Claude should pass when it calls this tool. This schema
  	// includes nested objects (recurrence), arrays (attendees), and optional
  	// fields, which is closer to real-world tools than a flat string argument.
  	tools := []anthropic.ToolUnionParam{
  		{OfTool: &anthropic.ToolParam{
  			Name:        "create_calendar_event",
  			Description: anthropic.String("Create a calendar event with attendees and optional recurrence."),
  			InputSchema: anthropic.ToolInputSchemaParam{
  				Properties: map[string]any{
  					"title": map[string]any{"type": "string"},
  					"start": map[string]any{"type": "string", "format": "date-time"},
  					"end":   map[string]any{"type": "string", "format": "date-time"},
  					"attendees": map[string]any{
  						"type":  "array",
  						"items": map[string]any{"type": "string", "format": "email"},
  					},
  					"recurrence": map[string]any{
  						"type": "object",
  						"properties": map[string]any{
  							"frequency": map[string]any{"enum": []string{"daily", "weekly", "monthly"}},
  							"count":     map[string]any{"type": "integer", "minimum": 1},
  						},
  					},
  				},
  				Required: []string{"title", "start", "end"},
  			},
  		}},
  	}

  	// Ask for at most one tool call in each turn so the single-turn flow
  	// that follows stays predictable.
  	toolChoice := anthropic.ToolChoiceUnionParam{
  		OfAuto: &anthropic.ToolChoiceAutoParam{DisableParallelToolUse: anthropic.Bool(true)},
  	}

  	userMessage := anthropic.NewUserMessage(anthropic.NewTextBlock(
  		"Schedule a 30-minute sync with alice@example.com and bob@example.com on Monday, March 30, 2026 at 10am.",
  	))

  	// Send the user's request along with the tool definition. Claude determines
  	// whether to call the tool based on the request and the tool description.
  	response, err := client.Messages.New(ctx, anthropic.MessageNewParams{
  		Model:      anthropic.ModelClaudeOpus5_6,
  		MaxTokens:  1024,
  		Tools:      tools,
  		ToolChoice: toolChoice,
  		Messages:   []anthropic.MessageParam{userMessage},
  	})
  	if err != nil {
  		log.Fatal(err)
  	}

  	// When Claude calls a tool, the response has stop_reason "tool_use"
  	// and the content array contains a tool_use block alongside any text.
  	fmt.Printf("stop_reason: %s\n", response.StopReason)

  	// Find the tool_use block. A response might contain text blocks before the
  	// tool_use block, so scan the content array rather than assuming position.
  	var toolUse anthropic.ContentBlockUnion
  	for _, block := range response.Content {
  		if block.Type == "tool_use" {
  			toolUse = block
  			break
  		}
  	}
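  	// With tool_choice "auto", Claude might reply with text only.
  	if toolUse.Type != "tool_use" {
  		log.Fatal("Claude responded without calling the tool.")
  	}
  	fmt.Printf("Tool: %s\n", toolUse.Name)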
  	fmt.Printf("Input: %s\n", string(toolUse.Input))

  	// Run the tool. In a real system this would call your calendar API.
  	// Here the result is hardcoded to keep the example self-contained.
  	result := `{"event_id": "evt_123", "status": "created"}`

  	// Send the result back. The tool_result block goes in a user message and
  	// its tool_use_id must match the ID from the earlier tool_use block. The
  	// assistant's previous response is included so Claude has the full history.
  	var assistantContent []anthropic.ContentBlockParamUnion
  	for _, block := range response.Content {
  		assistantContent = append(assistantContent, block.ToParam())
  	}

  	followup, err := client.Messages.New(ctx, anthropic.MessageNewParams{
  		Model:      anthropic.ModelClaudeOpus5_6,
  		MaxTokens:  1024,
  		Tools:      tools,
  		ToolChoice: toolChoice,
  		Messages: []anthropic.MessageParam{
  			userMessage,
  			anthropic.NewAssistantMessage(assistantContent...),
  			anthropic.NewUserMessage(anthropic.NewToolResultBlock(toolUse.ID, result, false)),
  		},
  	})
  	if err != nil {
  		log.Fatal(err)
  	}

  	// With the tool result, Claude produces a final natural-language
  	// answer and stop_reason becomes "end_turn".
  	fmt.Printf("stop_reason: %s\n", followup.StopReason)
  	for _, block := range followup.Content {
  		if block.Type == "text" {
  			fmt.Println(block.Text)
  		}
  	}
  }
  ```

  ```java Java
  // Ring 1: Single tool, single turn.

  import com.anthropic.client.AnthropicClient;
  import com.anthropic.client.okhttp.AnthropicOkHttpClient;
  import com.anthropic.core.JsonValue;
  import com.anthropic.models.messages.ContentBlockParam;
  import com.anthropic.models.messages.Message;
  import com.anthropic.models.messages.MessageCreateParams;
  import com.anthropic.models.messages.Model;
  import com.anthropic.models.messages.Tool;
  import com.anthropic.models.messages.Tool.InputSchema;
  import com.anthropic.models.messages.ToolChoiceAuto;
  import com.anthropic.models.messages.ToolResultBlockParam;
  import com.anthropic.models.messages.ToolUseBlock;
  import java.util.List;
  import java.util.Map;

  void main() {
      // Create a client. It reads ANTHROPIC_API_KEY from the environment.
      AnthropicClient client = AnthropicOkHttpClient.fromEnv();

      // Define one tool. The input schema is a JSON Schema object describing
      // the arguments Claude should pass when it calls this tool. This schema
      // includes nested objects (recurrence), arrays (attendees), and optional
      // fields, which is closer to real-world tools than a flat string argument.
      Tool calendarTool = Tool.builder()
          .name("create_calendar_event")
          .description("Create a calendar event with attendees and optional recurrence.")
          .inputSchema(InputSchema.builder()
              .properties(JsonValue.from(Map.of(
                  "title", Map.of("type", "string"),
                  "start", Map.of("type", "string", "format", "date-time"),
                  "end", Map.of("type", "string", "format", "date-time"),
                  "attendees", Map.of(
                      "type", "array",
                      "items", Map.of("type", "string", "format", "email")
                  ),
                  "recurrence", Map.of(
                      "type", "object",
                      "properties", Map.of(
                          "frequency", Map.of("enum", List.of("daily", "weekly", "monthly")),
                          "count", Map.of("type", "integer", "minimum", 1)
                      )
                  )
              )))
              .required(List.of("title", "start", "end"))
              .build())
          .build();

      // Ask for at most one tool call in each turn so the single-turn flow
      // that follows stays predictable.
      ToolChoiceAuto toolChoice = ToolChoiceAuto.builder()
          .disableParallelToolUse(true)
          .build();

      String userPrompt =
          "Schedule a 30-minute sync with alice@example.com and bob@example.com on Monday, March 30, 2026 at 10am.";

      // Send the user's request along with the tool definition. Claude determines
      // whether to call the tool based on the request and the tool description.
      Message response = client.messages().create(MessageCreateParams.builder()
          .model(Model.CLAUDE_OPUS_5_6)
          .maxTokens(1024L)
          .addTool(calendarTool)
          .toolChoice(toolChoice)
          .addUserMessage(userPrompt)
          .build());

      // When Claude calls a tool, the response has stop_reason "tool_use"
      // and the content array contains a tool_use block alongside any text.
      IO.println("stop_reason: " + response.stopReason().orElse(null));

      // Find the tool_use block. A response might contain text blocks before the
      // tool_use block, so scan the content array rather than assuming position.
      ToolUseBlock toolUse = response.content().stream()
          .flatMap(block -> block.toolUse().stream())
          .findFirst()
          .orElseThrow();
      IO.println("Tool: " + toolUse.name());
      IO.println("Input: " + toolUse._input());

      // Run the tool. In a real system this would call your calendar API.
      // Here the result is hardcoded to keep the example self-contained.
      String result = "{\"event_id\": \"evt_123\", \"status\": \"created\"}";

      // Send the result back. The tool_result block goes in a user message and
      // its tool_use_id must match the ID from the earlier tool_use block. The
      // assistant's previous response is included so Claude has the full history.
      Message followup = client.messages().create(MessageCreateParams.builder()
          .model(Model.CLAUDE_OPUS_5_6)
          .maxTokens(1024L)
          .addTool(calendarTool)
          .toolChoice(toolChoice)
          .addUserMessage(userPrompt)
          .addMessage(response)
          .addUserMessageOfContentBlockParams(List.of(ContentBlockParam.ofToolResult(
              ToolResultBlockParam.builder()
                  .toolUseId(toolUse.id())
                  .content(result)
                  .build())))
          .build());

      // With the tool result, Claude produces a final natural-language
      // answer and stop_reason becomes "end_turn".
      IO.println("stop_reason: " + followup.stopReason().orElse(null));
      followup.content().stream()
          .flatMap(block -> block.text().stream())
          .forEach(textBlock -> IO.println(textBlock.text()));
  }
  ```

  ```php PHP
  <?php

  // Ring 1: Single tool, single turn.

  require 'vendor/autoload.php';

  use Anthropic\Client;
  use Anthropic\Messages\ToolChoiceAuto;

  // Create a client. It reads ANTHROPIC_API_KEY from the environment.
  $client = new Client();

  // Define one tool. The input_schema is a JSON Schema object describing
  // the arguments Claude should pass when it calls this tool. This schema
  // includes nested objects (recurrence), arrays (attendees), and optional
  // fields, which is closer to real-world tools than a flat string argument.
  $tools = [
      [
          'name' => 'create_calendar_event',
          'description' => 'Create a calendar event with attendees and optional recurrence.',
          'input_schema' => [
              'type' => 'object',
              'properties' => [
                  'title' => ['type' => 'string'],
                  'start' => ['type' => 'string', 'format' => 'date-time'],
                  'end' => ['type' => 'string', 'format' => 'date-time'],
                  'attendees' => [
                      'type' => 'array',
                      'items' => ['type' => 'string', 'format' => 'email'],
                  ],
                  'recurrence' => [
                      'type' => 'object',
                      'properties' => [
                          'frequency' => ['enum' => ['daily', 'weekly', 'monthly']],
                          'count' => ['type' => 'integer', 'minimum' => 1],
                      ],
                  ],
              ],
              'required' => ['title', 'start', 'end'],
          ],
      ],
  ];

  $userMessage = [
      'role' => 'user',
      'content' => 'Schedule a 30-minute sync with alice@example.com and bob@example.com on Monday, March 30, 2026 at 10am.',
  ];

  // Ask for at most one tool call in each turn so the single-turn flow
  // that follows stays predictable.
  $toolChoice = ToolChoiceAuto::with(disableParallelToolUse: true);

  // Send the user's request along with the tool definition. Claude determines
  // whether to call the tool based on the request and the tool description.
  $response = $client->messages->create(
      model: 'claude-opus-5-6',
      maxTokens: 1024,
      tools: $tools,
      toolChoice: $toolChoice,
      messages: [$userMessage],
  );

  // When Claude calls a tool, the response has stop_reason "tool_use"
  // and the content array contains a tool_use block alongside any text.
  printf("stop_reason: %s\n", $response->stopReason);

  // Find the tool_use block. A response might contain text blocks before the
  // tool_use block, so scan the content array rather than assuming position.
  $toolUse = null;
  foreach ($response->content as $block) {
      if ($block->type === 'tool_use') {
          $toolUse = $block;
          break;
      }
  }
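  // With tool_choice "auto", Claude might reply with text only.
  if ($toolUse === null) {
      throw new RuntimeException('Claude responded without calling the tool.');
  }
  printf("Tool: %s\n", $toolUse->name);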
  printf("Input: %s\n", json_encode($toolUse->input));

  // Run the tool. In a real system this would call your calendar API.
  // Here the result is hardcoded to keep the example self-contained.
  $result = ['event_id' => 'evt_123', 'status' => 'created'];

  // Send the result back. The tool_result block goes in a user message and
  // its tool_use_id must match the ID from the earlier tool_use block. The
  // assistant's previous response is included so Claude has the full history.
  $followup = $client->messages->create(
      model: 'claude-opus-5-6',
      maxTokens: 1024,
      tools: $tools,
      toolChoice: $toolChoice,
      messages: [
          $userMessage,
          ['role' => 'assistant', 'content' => $response->content],
          [
              'role' => 'user',
              'content' => [
                  [
                      'type' => 'tool_result',
                      'tool_use_id' => $toolUse->id,
                      'content' => json_encode($result),
                  ],
              ],
          ],
      ],
  );

  // With the tool result, Claude produces a final natural-language
  // answer and stop_reason becomes "end_turn".
  printf("stop_reason: %s\n", $followup->stopReason);
  foreach ($followup->content as $block) {
      if ($block->type === 'text') {
          echo $block->text, "\n";
      }
  }
  ```

  ```ruby Ruby
  # Ring 1: Single tool, single turn.

  require "json"
  require "anthropic"

  # Create a client. It reads ANTHROPIC_API_KEY from the environment.
  client = Anthropic::Client.new

  # Define one tool. The input_schema is a JSON Schema object describing
  # the arguments Claude should pass when it calls this tool. This schema
  # includes nested objects (recurrence), arrays (attendees), and optional
  # fields, which is closer to real-world tools than a flat string argument.
  tools = [
    {
      name: "create_calendar_event",
      description: "Create a calendar event with attendees and optional recurrence.",
      input_schema: {
        type: "object",
        properties: {
          title: {type: "string"},
          start: {type: "string", format: "date-time"},
          end: {type: "string", format: "date-time"},
          attendees: {
            type: "array",
            items: {type: "string", format: "email"}
          },
          recurrence: {
            type: "object",
            properties: {
              frequency: {enum: ["daily", "weekly", "monthly"]},
              count: {type: "integer", minimum: 1}
            }
          }
        },
        required: ["title", "start", "end"]
      }
    }
  ]

  user_message = {
    role: "user",
    content: "Schedule a 30-minute sync with alice@example.com and bob@example.com on Monday, March 30, 2026 at 10am."
  }

  # Ask for at most one tool call in each turn so the single-turn flow
  # that follows stays predictable.
  tool_choice = {type: "auto", disable_parallel_tool_use: true}

  # Send the user's request along with the tool definition. Claude determines
  # whether to call the tool based on the request and the tool description.
  response = client.messages.create(
    model: Anthropic::Model::CLAUDE_OPUS_5_6,
    max_tokens: 1024,
    tools: tools,
    tool_choice: tool_choice,
    messages: [user_message]
  )

  # When Claude calls a tool, the response has stop_reason "tool_use"
  # and the content array contains a tool_use block alongside any text.
  puts "stop_reason: #{response.stop_reason}"

  # Find the tool_use block. A response might contain text blocks before the
  # tool_use block, so scan the content array rather than assuming position.
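  tool_use = response.content.find { |block| block.type == :tool_use }
  # With tool_choice "auto", Claude might reply with text only.
  raise "Claude responded without calling the tool." if tool_use.nil?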
  puts "Tool: #{tool_use.name}"
  puts "Input: #{tool_use.input}"

  # Run the tool. In a real system this would call your calendar API.
  # Here the result is hardcoded to keep the example self-contained.
  result = {event_id: "evt_123", status: "created"}

  # Send the result back. The tool_result block goes in a user message and
  # its tool_use_id must match the ID from the earlier tool_use block. The
  # assistant's previous response is included so Claude has the full history.
  followup = client.messages.create(
    model: Anthropic::Model::CLAUDE_OPUS_5_6,
    max_tokens: 1024,
    tools: tools,
    tool_choice: tool_choice,
    messages: [
      user_message,
      {role: "assistant", content: response.content},
      {
        role: "user",
        content: [
          {
            type: "tool_result",
            tool_use_id: tool_use.id,
            content: JSON.generate(result)
          }
        ]
      }
    ]
  )

  # With the tool result, Claude produces a final natural-language
  # answer and stop_reason becomes "end_turn".
  puts "stop_reason: #{followup.stop_reason}"
  followup.content.each do |block|
    puts block.text if block.type == :text
  end
  ```

  ```rust Rust
  // Ring 1: Single tool, single turn.

  // cargo add anthropic anyhow schemars serde serde_json tokio --features anthropic/schemars,serde/derive,tokio/full
  use anthropic::{
      Client,
      types::messages::{MessageCreateParams, MessageParam, Model, Tool, ToolChoiceAuto},
  };
  use anyhow::Context;
  use schemars::JsonSchema;
  use serde_json::json;

  // The arguments Claude should pass when it calls the tool. They include
  // nested objects (recurrence), arrays (attendees), and optional fields,
  // which is closer to real-world tools than a flat string argument.
  #[derive(JsonSchema)]
  struct CreateCalendarEvent {
      title: String,
      #[schemars(extend("format" = "date-time"))]
      start: String,
      #[schemars(extend("format" = "date-time"))]
      end: String,
      #[serde(default)]
      #[schemars(inner(email))]
      attendees: Vec<String>,
      recurrence: Option<Recurrence>,
  }

  #[derive(JsonSchema)]
  struct Recurrence {
      frequency: Option<Frequency>,
      #[schemars(range(min = 1))]
      count: Option<u32>,
  }

  #[derive(JsonSchema)]
  #[serde(rename_all = "lowercase")]
  enum Frequency {
      Daily,
      Weekly,
      Monthly,
  }

  #[tokio::main]
  async fn main() -> anyhow::Result<()> {
      let client = Client::from_env()?;

      // Define one tool. Its input_schema is derived from the struct.
      let create_event = Tool::for_type::<CreateCalendarEvent>("create_calendar_event")
          .description("Create a calendar event with attendees and optional recurrence.");

      // Send the user's request along with the tool definition. Claude determines
      // whether to call the tool based on the request and the tool description.
      let prompt = "Schedule a 30-minute sync with alice@example.com and bob@example.com on \
          Monday, March 30, 2026 at 10am.";
      let question = MessageParam::user(prompt);
      let params = MessageCreateParams::builder()
          .model(Model::ClaudeOpus5_6)
          .max_tokens(1024)
          .messages([question])
          .add_tool(create_event)
          .tool_choice(ToolChoiceAuto::new().disable_parallel_tool_use(true))
          .build();
      let response = client.messages().create(&params).await?;

      // When Claude calls a tool, the response has stop_reason "tool_use"
      // and the content array contains a tool_use block alongside any text.
      if let Some(stop_reason) = &response.stop_reason {
          println!("stop_reason: {stop_reason}");
      }

      // Find the tool_use block. A response might contain text blocks before the
      // tool_use block, so scan the content array rather than assuming position.
      let call = response.tool_uses().next().context("No tool call")?;
      println!("Tool: {}", call.name);
      println!("Input: {}", call.input);

      // Run the tool. In a real system, this would call your calendar API.
      // Here, the result is hardcoded to keep the example self-contained.
      let result = call.result(json!({ "event_id": "evt_123", "status": "created" }));

      // Send the result back. The tool_result block goes in a user message and
      // its tool_use_id must match the ID from the earlier tool_use block. The
      // assistant's previous response is included so Claude has the full history.
      let params = params
          .add_message(response)
          .add_message(MessageParam::user([result]));
      let followup = client.messages().create(params).await?;

      // With the tool result, Claude produces a final natural-language
      // answer and stop_reason becomes "end_turn".
      if let Some(stop_reason) = &followup.stop_reason {
          println!("stop_reason: {stop_reason}");
      }
      println!("{}", followup.text());
      Ok(())
  }
  ```
</CodeGroup>

**What to expect**

```text Output wrap
stop_reason: tool_use
Tool: create_calendar_event
Input: {'title': 'Sync', 'start': '2026-03-30T10:00:00', 'end': '2026-03-30T10:30:00', 'attendees': ['alice@example.com', 'bob@example.com']}
stop_reason: end_turn
I've scheduled your 30-minute sync with Alice and Bob for Monday, March 30 at 10am.
```

The first `stop_reason` is `tool_use` because Claude is waiting for the calendar result. After you send the result, the second `stop_reason` is `end_turn` and the content is natural language for the user.
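To inspect both halves of the exchange without calling the API, here is a minimal offline sketch. It assumes plain dictionaries in place of SDK response objects (the SDK uses attribute access such as `response.stop_reason`). The ID `toolu_example` and the helpers `tool_result_message` and `final_text` are hypothetical names for illustration.

```python
import json

# Assumption: hand-written stand-ins for the two API responses.
first_response = {
    "stop_reason": "tool_use",
    "content": [
        {"type": "text", "text": "I'll create that event."},
        {
            "type": "tool_use",
            "id": "toolu_example",  # Hypothetical ID.
            "name": "create_calendar_event",
            "input": {"title": "Sync"},
        },
    ],
}
second_response = {
    "stop_reason": "end_turn",
    "content": [{"type": "text", "text": "Your sync is scheduled."}],
}


def tool_result_message(response, result):
    """Hypothetical helper: wrap a result in the user message that answers the call."""
    # Scan for the tool_use block because a text block can come first.
    call = next(b for b in response["content"] if b["type"] == "tool_use")
    return {
        "role": "user",
        "content": [
            {
                "type": "tool_result",
                "tool_use_id": call["id"],  # Must match the ID of the call.
                "content": json.dumps(result),
            }
        ],
    }


def final_text(response):
    """Hypothetical helper: join the text blocks meant for the user."""
    return "".join(b["text"] for b in response["content"] if b["type"] == "text")


reply = tool_result_message(first_response, {"event_id": "evt_123", "status": "created"})
print(reply["content"][0]["tool_use_id"])  # toolu_example
print(final_text(second_response))  # Your sync is scheduled.
```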

## Ring 2: The agentic loop

Ring 1 assumed Claude would call the tool exactly once. Real tasks often need several calls: Claude might create an event, read the confirmation, then create another. The fix is a `while` loop that keeps running tools and feeding results back until `stop_reason` is no longer `"tool_use"`.

The other change is conversation history. Instead of rebuilding the `messages` array on each request, keep a running list and append to it. Each request then includes the complete prior context.
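The following offline sketch shows how the loop and the history interact. It assumes a hypothetical `fake_create` function that replays scripted dictionaries instead of calling the API, and the IDs and event titles are made up.

```python
import json


def tool_call(call_id, title):
    """Hypothetical helper: build a scripted response that requests one tool call."""
    block = {
        "type": "tool_use",
        "id": call_id,
        "name": "create_calendar_event",
        "input": {"title": title},
    }
    return {"stop_reason": "tool_use", "content": [block]}


# Assumption: Claude asks for two calls in sequence, then answers.
scripted = iter(
    [
        tool_call("toolu_a", "Standup"),
        tool_call("toolu_b", "Retro"),
        {"stop_reason": "end_turn", "content": [{"type": "text", "text": "Done."}]},
    ]
)
request_sizes = []


def fake_create(messages):
    """Hypothetical stand-in for the API call: record the history length, then reply."""
    request_sizes.append(len(messages))
    return next(scripted)


messages = [{"role": "user", "content": "Schedule a standup and a retro."}]
response = fake_create(messages)

while response["stop_reason"] == "tool_use":
    call = next(b for b in response["content"] if b["type"] == "tool_use")
    result = {"status": "created", "title": call["input"]["title"]}
    result_block = {
        "type": "tool_result",
        "tool_use_id": call["id"],
        "content": json.dumps(result),
    }
    # Each iteration appends two messages: Claude's turn and the tool result.
    messages.append({"role": "assistant", "content": response["content"]})
    messages.append({"role": "user", "content": [result_block]})
    response = fake_create(messages)

print(request_sizes)  # [1, 3, 5]
```

Each tool call adds two messages, so every request carries all of the earlier calls and their results.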

<CodeGroup exclude="shell:cURL, shell:CLI">
  <CodeGroupItem language="cURL">
    This workflow needs more logic than a single shell command. Use the [Anthropic SDK](https://platform.claude.com/docs/en/cli-sdks-libraries/overview) to run it.
  </CodeGroupItem>

  <CodeGroupItem language="CLI">
    This workflow needs more logic than a single shell command. Use the [Anthropic SDK](https://platform.claude.com/docs/en/cli-sdks-libraries/overview) to run it.
  </CodeGroupItem>

  ```python Python
  # Ring 2: The agentic loop.

  import json

  import anthropic

  client = anthropic.Anthropic()

  tools = [
      {
          "name": "create_calendar_event",
          "description": "Create a calendar event with attendees and optional recurrence.",
          "input_schema": {
              "type": "object",
              "properties": {
                  "title": {"type": "string"},
                  "start": {"type": "string", "format": "date-time"},
                  "end": {"type": "string", "format": "date-time"},
                  "attendees": {
                      "type": "array",
                      "items": {"type": "string", "format": "email"},
                  },
                  "recurrence": {
                      "type": "object",
                      "properties": {
                          "frequency": {"enum": ["daily", "weekly", "monthly"]},
                          "count": {"type": "integer", "minimum": 1},
                      },
                  },
              },
              "required": ["title", "start", "end"],
          },
      }
  ]


  def run_tool(name, tool_input):
      if name == "create_calendar_event":
          return {
              "event_id": "evt_123",
              "status": "created",
              "title": tool_input["title"],
          }
      return {"error": f"Unknown tool: {name}"}


  # Keep the full conversation history in a list so each turn sees prior context.
  messages = [
      {
          "role": "user",
          "content": "Schedule a weekly team standup every Monday at 9am for the next 4 weeks, starting Monday, March 30, 2026. Invite the whole team: alice@example.com, bob@example.com, carol@example.com.",
      }
  ]

  response = client.messages.create(
      model="claude-opus-5-6",
      max_tokens=1024,
      tools=tools,
      tool_choice={"type": "auto", "disable_parallel_tool_use": True},
      messages=messages,
  )

  # Loop until Claude stops asking for tools. Each iteration runs the requested
  # tool, appends the result to history, and asks Claude to continue.
  while response.stop_reason == "tool_use":
      tool_use = next(block for block in response.content if block.type == "tool_use")
      result = run_tool(tool_use.name, tool_use.input)

      messages.append({"role": "assistant", "content": response.content})
      messages.append(
          {
              "role": "user",
              "content": [
                  {
                      "type": "tool_result",
                      "tool_use_id": tool_use.id,
                      "content": json.dumps(result),
                  }
              ],
          }
      )

      response = client.messages.create(
          model="claude-opus-5-6",
          max_tokens=1024,
          tools=tools,
          tool_choice={"type": "auto", "disable_parallel_tool_use": True},
          messages=messages,
      )

  final_text = next(block for block in response.content if block.type == "text")
  print(final_text.text)
  ```

  ```typescript TypeScript
  // Ring 2: The agentic loop.

  import Anthropic from "@anthropic-ai/sdk";

  const client = new Anthropic();

  const tools: Anthropic.Tool[] = [
    {
      name: "create_calendar_event",
      description: "Create a calendar event with attendees and optional recurrence.",
      input_schema: {
        type: "object",
        properties: {
          title: { type: "string" },
          start: { type: "string", format: "date-time" },
          end: { type: "string", format: "date-time" },
          attendees: {
            type: "array",
            items: { type: "string", format: "email" }
          },
          recurrence: {
            type: "object",
            properties: {
              frequency: { enum: ["daily", "weekly", "monthly"] },
              count: { type: "integer", minimum: 1 }
            }
          }
        },
        required: ["title", "start", "end"]
      }
    }
  ];

  function runTool(name: string, input: Record<string, unknown>) {
    if (name === "create_calendar_event") {
      return { event_id: "evt_123", status: "created", title: input.title };
    }
    return { error: `Unknown tool: ${name}` };
  }

  // Keep the full conversation history so each turn sees prior context.
  const messages: Anthropic.MessageParam[] = [
    {
      role: "user",
      content:
        "Schedule a weekly team standup every Monday at 9am for the next 4 weeks, starting Monday, March 30, 2026. Invite the whole team: alice@example.com, bob@example.com, carol@example.com."
    }
  ];

  let response = await client.messages.create({
    model: "claude-opus-5-6",
    max_tokens: 1024,
    tools,
    tool_choice: { type: "auto", disable_parallel_tool_use: true },
    messages
  });

  // Loop until Claude stops asking for tools. Each iteration runs the requested
  // tool, appends the result to history, and asks Claude to continue.
  while (response.stop_reason === "tool_use") {
    const toolUse = response.content.find((block) => block.type === "tool_use")!;
    const result = runTool(toolUse.name, toolUse.input as Record<string, unknown>);

    messages.push({ role: "assistant", content: response.content });
    messages.push({
      role: "user",
      content: [
        {
          type: "tool_result",
          tool_use_id: toolUse.id,
          content: JSON.stringify(result)
        }
      ]
    });

    response = await client.messages.create({
      model: "claude-opus-5-6",
      max_tokens: 1024,
      tools,
      tool_choice: { type: "auto", disable_parallel_tool_use: true },
      messages
    });
  }

  for (const block of response.content) {
    if (block.type === "text") {
      console.log(block.text);
    }
  }
  ```

  ```csharp C#
  // Ring 2: The agentic loop.

  using System;
  using System.Collections.Generic;
  using System.Linq;
  using System.Text.Json;
  using System.Threading.Tasks;
  using Anthropic;
  using Anthropic.Models.Messages;

  AnthropicClient client = new();

  List<ToolUnion> tools =
  [
      new ToolUnion(new Tool()
      {
          Name = "create_calendar_event",
          Description = "Create a calendar event with attendees and optional recurrence.",
          InputSchema = new InputSchema()
          {
              Properties = new Dictionary<string, JsonElement>
              {
                  ["title"] = JsonSerializer.SerializeToElement(new { type = "string" }),
                  ["start"] = JsonSerializer.SerializeToElement(new { type = "string", format = "date-time" }),
                  ["end"] = JsonSerializer.SerializeToElement(new { type = "string", format = "date-time" }),
                  ["attendees"] = JsonSerializer.SerializeToElement(new
                  {
                      type = "array",
                      items = new { type = "string", format = "email" },
                  }),
                  ["recurrence"] = JsonSerializer.SerializeToElement(new
                  {
                      type = "object",
                      properties = new
                      {
                          frequency = new { @enum = new[] { "daily", "weekly", "monthly" } },
                          count = new { type = "integer", minimum = 1 },
                      },
                  }),
              },
              Required = ["title", "start", "end"],
          },
      }),
  ];

  // Run the requested tool and return its result as a string.
  string RunTool(ToolUseBlock toolUse)
  {
      if (toolUse.Name == "create_calendar_event")
      {
          var title = toolUse.Input.TryGetValue("title", out var t) ? t.GetString() : "";
          return JsonSerializer.Serialize(new { event_id = "evt_123", status = "created", title });
      }
      return JsonSerializer.Serialize(new { error = $"Unknown tool: {toolUse.Name}" });
  }

  var toolChoice = new ToolChoice(new ToolChoiceAuto { DisableParallelToolUse = true });

  // Keep the full conversation history in a list so each turn sees prior context.
  List<MessageParam> messages =
  [
      new UserMessageParam
      {
          Content = "Schedule a weekly team standup every Monday at 9am for the next 4 weeks, starting Monday, March 30, 2026. Invite the whole team: alice@example.com, bob@example.com, carol@example.com.",
      },
  ];

  var response = await client.Messages.Create(new MessageCreateParams
  {
      Model = Model.ClaudeOpus5_6,
      MaxTokens = 1024,
      Tools = tools,
      ToolChoice = toolChoice,
      Messages = messages,
  });

  // Loop until Claude stops asking for tools. Each iteration runs the requested
  // tool, appends the result to history, and asks Claude to continue.
  while (response.StopReason == StopReason.ToolUse)
  {
      ToolUseBlock? toolUse = null;
      foreach (var block in response.Content)
      {
          if (block.TryPickToolUse(out var picked))
          {
              toolUse = picked;
              break;
          }
      }
      var result = RunTool(toolUse!);

      messages.Add(new AssistantMessageParam
      {
          Content = response.Content.Select(block => new ContentBlockParam(block.Json)).ToList(),
      });
      messages.Add(new UserMessageParam
      {
          Content = new MessageContentParam(
          [
              new ContentBlockParam(new ToolResultBlockParam() { ToolUseID = toolUse!.ID, Content = result }),
          ]),
      });

      response = await client.Messages.Create(new MessageCreateParams
      {
          Model = Model.ClaudeOpus5_6,
          MaxTokens = 1024,
          Tools = tools,
          ToolChoice = toolChoice,
          Messages = messages,
      });
  }

  foreach (var block in response.Content)
  {
      if (block.TryPickText(out var text))
      {
          Console.WriteLine(text.Text);
      }
  }
  ```

  ```go Go
  // Ring 2: The agentic loop.

  package main

  import (
  	"context"
  	"encoding/json"
  	"fmt"
  	"log"

  	"github.com/anthropics/anthropic-sdk-go/v2"
  )

  func runTool(name string, input map[string]any) string {
  	if name == "create_calendar_event" {
  		title, _ := input["title"].(string)
  		return fmt.Sprintf(`{"event_id": "evt_123", "status": "created", "title": %q}`, title)
  	}
  	return fmt.Sprintf(`{"error": "Unknown tool: %s"}`, name)
  }

  func main() {
  	client := anthropic.NewClient()
  	ctx := context.Background()

  	tools := []anthropic.ToolUnionParam{
  		{OfTool: &anthropic.ToolParam{
  			Name:        "create_calendar_event",
  			Description: anthropic.String("Create a calendar event with attendees and optional recurrence."),
  			InputSchema: anthropic.ToolInputSchemaParam{
  				Properties: map[string]any{
  					"title": map[string]any{"type": "string"},
  					"start": map[string]any{"type": "string", "format": "date-time"},
  					"end":   map[string]any{"type": "string", "format": "date-time"},
  					"attendees": map[string]any{
  						"type":  "array",
  						"items": map[string]any{"type": "string", "format": "email"},
  					},
  					"recurrence": map[string]any{
  						"type": "object",
  						"properties": map[string]any{
  							"frequency": map[string]any{"enum": []string{"daily", "weekly", "monthly"}},
  							"count":     map[string]any{"type": "integer", "minimum": 1},
  						},
  					},
  				},
  				Required: []string{"title", "start", "end"},
  			},
  		}},
  	}

  	toolChoice := anthropic.ToolChoiceUnionParam{
  		OfAuto: &anthropic.ToolChoiceAutoParam{DisableParallelToolUse: anthropic.Bool(true)},
  	}

  	// Keep the full conversation history in a slice so each turn sees prior context.
  	messages := []anthropic.MessageParam{
  		anthropic.NewUserMessage(anthropic.NewTextBlock(
  			"Schedule a weekly team standup every Monday at 9am for the next 4 weeks, starting Monday, March 30, 2026. Invite the whole team: alice@example.com, bob@example.com, carol@example.com.",
  		)),
  	}

  	response, err := client.Messages.New(ctx, anthropic.MessageNewParams{
  		Model:      anthropic.ModelClaudeOpus5_6,
  		MaxTokens:  1024,
  		Tools:      tools,
  		ToolChoice: toolChoice,
  		Messages:   messages,
  	})
  	if err != nil {
  		log.Fatal(err)
  	}

  	// Loop until Claude stops asking for tools. Each iteration runs the requested
  	// tool, appends the result to history, and asks Claude to continue.
  	for response.StopReason == "tool_use" {
  		var toolUse anthropic.ContentBlockUnion
  		for _, block := range response.Content {
  			if block.Type == "tool_use" {
  				toolUse = block
  				break
  			}
  		}

  		var input map[string]any
  		if err := json.Unmarshal(toolUse.Input, &input); err != nil {
  			log.Fatal(err)
  		}
  		result := runTool(toolUse.Name, input)

  		var assistantContent []anthropic.ContentBlockParamUnion
  		for _, block := range response.Content {
  			assistantContent = append(assistantContent, block.ToParam())
  		}
  		messages = append(messages, anthropic.NewAssistantMessage(assistantContent...))
  		messages = append(messages, anthropic.NewUserMessage(
  			anthropic.NewToolResultBlock(toolUse.ID, result, false),
  		))

  		response, err = client.Messages.New(ctx, anthropic.MessageNewParams{
  			Model:      anthropic.ModelClaudeOpus5_6,
  			MaxTokens:  1024,
  			Tools:      tools,
  			ToolChoice: toolChoice,
  			Messages:   messages,
  		})
  		if err != nil {
  			log.Fatal(err)
  		}
  	}

  	for _, block := range response.Content {
  		if block.Type == "text" {
  			fmt.Println(block.Text)
  		}
  	}
  }
  ```

  ```java Java
  // Ring 2: The agentic loop.

  import com.anthropic.client.AnthropicClient;
  import com.anthropic.client.okhttp.AnthropicOkHttpClient;
  import com.anthropic.core.JsonValue;
  import com.anthropic.models.messages.ContentBlockParam;
  import com.anthropic.models.messages.Message;
  import com.anthropic.models.messages.MessageCreateParams;
  import com.anthropic.models.messages.MessageParam;
  import com.anthropic.models.messages.Model;
  import com.anthropic.models.messages.StopReason;
  import com.anthropic.models.messages.Tool;
  import com.anthropic.models.messages.Tool.InputSchema;
  import com.anthropic.models.messages.ToolChoiceAuto;
  import com.anthropic.models.messages.ToolResultBlockParam;
  import com.anthropic.models.messages.ToolUseBlock;
  import java.util.ArrayList;
  import java.util.List;
  import java.util.Map;

  String runTool(ToolUseBlock toolUse) {
      // The raw tool input is a JSON object; read fields out of it as a map.
      Map<String, JsonValue> input = (Map<String, JsonValue>) toolUse._input().asObject().get();
      if (toolUse.name().equals("create_calendar_event")) {
          String title = input.containsKey("title") ? input.get("title").asStringOrThrow() : "";
          return "{\"event_id\": \"evt_123\", \"status\": \"created\", \"title\": \"" + title + "\"}";
      }
      return "{\"error\": \"Unknown tool: " + toolUse.name() + "\"}";
  }

  void main() {
      AnthropicClient client = AnthropicOkHttpClient.fromEnv();

      Tool calendarTool = Tool.builder()
          .name("create_calendar_event")
          .description("Create a calendar event with attendees and optional recurrence.")
          .inputSchema(InputSchema.builder()
              .properties(JsonValue.from(Map.of(
                  "title", Map.of("type", "string"),
                  "start", Map.of("type", "string", "format", "date-time"),
                  "end", Map.of("type", "string", "format", "date-time"),
                  "attendees", Map.of(
                      "type", "array",
                      "items", Map.of("type", "string", "format", "email")
                  ),
                  "recurrence", Map.of(
                      "type", "object",
                      "properties", Map.of(
                          "frequency", Map.of("enum", List.of("daily", "weekly", "monthly")),
                          "count", Map.of("type", "integer", "minimum", 1)
                      )
                  )
              )))
              .required(List.of("title", "start", "end"))
              .build())
          .build();

      ToolChoiceAuto toolChoice = ToolChoiceAuto.builder()
          .disableParallelToolUse(true)
          .build();

      // Keep the full conversation history in a list so each turn sees prior context.
      List<MessageParam> messages = new ArrayList<>();
      messages.add(MessageParam.ofUser(
          "Schedule a weekly team standup every Monday at 9am for the next 4 weeks, starting Monday, March 30, 2026. Invite the whole team: alice@example.com, bob@example.com, carol@example.com."));

      Message response = client.messages().create(MessageCreateParams.builder()
          .model(Model.CLAUDE_OPUS_5_6)
          .maxTokens(1024L)
          .addTool(calendarTool)
          .toolChoice(toolChoice)
          .messages(messages)
          .build());

      // Loop until Claude stops asking for tools. Each iteration runs the requested
      // tool, appends the result to history, and asks Claude to continue.
      while (response.stopReason().isPresent()
              && response.stopReason().get().equals(StopReason.TOOL_USE)) {
          ToolUseBlock toolUse = response.content().stream()
              .flatMap(block -> block.toolUse().stream())
              .findFirst()
              .orElseThrow();
          String result = runTool(toolUse);

          messages.add(response.toParam());
          messages.add(MessageParam.ofUserOfContentBlockParams(List.of(ContentBlockParam.ofToolResult(
              ToolResultBlockParam.builder()
                  .toolUseId(toolUse.id())
                  .content(result)
                  .build()))));

          response = client.messages().create(MessageCreateParams.builder()
              .model(Model.CLAUDE_OPUS_5_6)
              .maxTokens(1024L)
              .addTool(calendarTool)
              .toolChoice(toolChoice)
              .messages(messages)
              .build());
      }

      response.content().stream()
          .flatMap(block -> block.text().stream())
          .forEach(textBlock -> IO.println(textBlock.text()));
  }
  ```

  ```php PHP
  <?php

  // Ring 2: The agentic loop.

  require 'vendor/autoload.php';

  use Anthropic\Client;
  use Anthropic\Messages\ToolChoiceAuto;

  $client = new Client();

  $tools = [
      [
          'name' => 'create_calendar_event',
          'description' => 'Create a calendar event with attendees and optional recurrence.',
          'input_schema' => [
              'type' => 'object',
              'properties' => [
                  'title' => ['type' => 'string'],
                  'start' => ['type' => 'string', 'format' => 'date-time'],
                  'end' => ['type' => 'string', 'format' => 'date-time'],
                  'attendees' => [
                      'type' => 'array',
                      'items' => ['type' => 'string', 'format' => 'email'],
                  ],
                  'recurrence' => [
                      'type' => 'object',
                      'properties' => [
                          'frequency' => ['enum' => ['daily', 'weekly', 'monthly']],
                          'count' => ['type' => 'integer', 'minimum' => 1],
                      ],
                  ],
              ],
              'required' => ['title', 'start', 'end'],
          ],
      ],
  ];

  function runTool(string $name, array $input): string
  {
      if ($name === 'create_calendar_event') {
          return json_encode([
              'event_id' => 'evt_123',
              'status' => 'created',
              'title' => $input['title'],
          ]);
      }

      return json_encode(['error' => "Unknown tool: {$name}"]);
  }

  $toolChoice = ToolChoiceAuto::with(disableParallelToolUse: true);

  // Keep the full conversation history in an array so each turn sees prior context.
  $messages = [
      [
          'role' => 'user',
          'content' => 'Schedule a weekly team standup every Monday at 9am for the next 4 weeks, starting Monday, March 30, 2026. Invite the whole team: alice@example.com, bob@example.com, carol@example.com.',
      ],
  ];

  $response = $client->messages->create(
      model: 'claude-opus-5-6',
      maxTokens: 1024,
      tools: $tools,
      toolChoice: $toolChoice,
      messages: $messages,
  );

  // Loop until Claude stops asking for tools. Each iteration runs the requested
  // tool, appends the result to history, and asks Claude to continue.
  while ($response->stopReason === 'tool_use') {
      $toolUse = null;
      foreach ($response->content as $block) {
          if ($block->type === 'tool_use') {
              $toolUse = $block;
              break;
          }
      }

      $result = runTool($toolUse->name, $toolUse->input);

      $messages[] = ['role' => 'assistant', 'content' => $response->content];
      $messages[] = [
          'role' => 'user',
          'content' => [
              [
                  'type' => 'tool_result',
                  'tool_use_id' => $toolUse->id,
                  'content' => $result,
              ],
          ],
      ];

      $response = $client->messages->create(
          model: 'claude-opus-5-6',
          maxTokens: 1024,
          tools: $tools,
          toolChoice: $toolChoice,
          messages: $messages,
      );
  }

  foreach ($response->content as $block) {
      if ($block->type === 'text') {
          echo $block->text, "\n";
      }
  }
  ```

  ```ruby Ruby
  # Ring 2: The agentic loop.

  require "json"
  require "anthropic"

  client = Anthropic::Client.new

  tools = [
    {
      name: "create_calendar_event",
      description: "Create a calendar event with attendees and optional recurrence.",
      input_schema: {
        type: "object",
        properties: {
          title: {type: "string"},
          start: {type: "string", format: "date-time"},
          end: {type: "string", format: "date-time"},
          attendees: {
            type: "array",
            items: {type: "string", format: "email"}
          },
          recurrence: {
            type: "object",
            properties: {
              frequency: {enum: ["daily", "weekly", "monthly"]},
              count: {type: "integer", minimum: 1}
            }
          }
        },
        required: ["title", "start", "end"]
      }
    }
  ]

  def run_tool(name, input)
    case name
    when "create_calendar_event"
      JSON.generate({event_id: "evt_123", status: "created", title: input[:title]})
    else
      JSON.generate({error: "Unknown tool: #{name}"})
    end
  end

  tool_choice = {type: "auto", disable_parallel_tool_use: true}

  # Keep the full conversation history in an array so each turn sees prior context.
  messages = [
    {
      role: "user",
      content: "Schedule a weekly team standup every Monday at 9am for the next 4 weeks, starting Monday, March 30, 2026. Invite the whole team: alice@example.com, bob@example.com, carol@example.com."
    }
  ]

  response = client.messages.create(
    model: Anthropic::Model::CLAUDE_OPUS_5_6,
    max_tokens: 1024,
    tools: tools,
    tool_choice: tool_choice,
    messages: messages
  )

  # Loop until Claude stops asking for tools. Each iteration runs the requested
  # tool, appends the result to history, and asks Claude to continue.
  while response.stop_reason == :tool_use
    tool_use = response.content.find { |block| block.type == :tool_use }
    result = run_tool(tool_use.name, tool_use.input)

    messages << {role: "assistant", content: response.content}
    messages << {
      role: "user",
      content: [
        {
          type: "tool_result",
          tool_use_id: tool_use.id,
          content: result
        }
      ]
    }

    response = client.messages.create(
      model: Anthropic::Model::CLAUDE_OPUS_5_6,
      max_tokens: 1024,
      tools: tools,
      tool_choice: tool_choice,
      messages: messages
    )
  end

  response.content.each do |block|
    puts block.text if block.type == :text
  end
  ```

  ```rust Rust
  // Ring 2: The agentic loop.

  use anthropic::{
      Client,
      types::messages::{
          MessageCreateParams, MessageParam, Model, StopReason, Tool, ToolChoiceAuto, ToolUseBlock,
      },
  };
  use anyhow::Context;
  use schemars::JsonSchema;
  use serde::Deserialize;
  use serde_json::{Value, json};

  #[derive(Deserialize, JsonSchema)]
  struct CreateCalendarEvent {
      title: String,
      #[schemars(extend("format" = "date-time"))]
      start: String,
      #[schemars(extend("format" = "date-time"))]
      end: String,
      #[serde(default)]
      #[schemars(inner(email))]
      attendees: Vec<String>,
      recurrence: Option<Recurrence>,
  }

  #[derive(Deserialize, JsonSchema)]
  struct Recurrence {
      frequency: Option<Frequency>,
      #[schemars(range(min = 1))]
      count: Option<u32>,
  }

  #[derive(Deserialize, JsonSchema)]
  #[serde(rename_all = "lowercase")]
  enum Frequency {
      Daily,
      Weekly,
      Monthly,
  }

  fn run_tool(call: &ToolUseBlock) -> anyhow::Result<Value> {
      match call.name.as_str() {
          "create_calendar_event" => {
              let CreateCalendarEvent { title, .. } = call.parse_input()?;
              Ok(json!({ "event_id": "evt_123", "status": "created", "title": title }))
          }
          name => Ok(json!({ "error": format!("Unknown tool: {name}") })),
      }
  }

  #[tokio::main]
  async fn main() -> anyhow::Result<()> {
      let client = Client::from_env()?;

      let create_event = Tool::for_type::<CreateCalendarEvent>("create_calendar_event")
          .description("Create a calendar event with attendees and optional recurrence.");

      let prompt = "Schedule a weekly team standup every Monday at 9am for the next 4 weeks, \
          starting Monday, March 30, 2026. Invite the whole team: alice@example.com, \
          bob@example.com, carol@example.com.";
      let question = MessageParam::user(prompt);
      // Keep the full conversation history in the parameters so each turn sees prior context.
      let mut params = MessageCreateParams::builder()
          .model(Model::ClaudeOpus5_6)
          .max_tokens(1024)
          .messages([question])
          .add_tool(create_event)
          .tool_choice(ToolChoiceAuto::new().disable_parallel_tool_use(true))
          .build();
      let mut response = client.messages().create(&params).await?;

      // Loop until Claude stops asking for tools. Each iteration runs the requested
      // tool, appends the result to history, and asks Claude to continue.
      while response.stop_reason == Some(StopReason::ToolUse) {
          let call = response.tool_uses().next().context("No tool call")?;
          let result = call.result(run_tool(call)?);

          params = params
              .add_message(response)
              .add_message(MessageParam::user([result]));
          response = client.messages().create(&params).await?;
      }

      println!("{}", response.text());
      Ok(())
  }
  ```
</CodeGroup>

**What to expect**

```text Output wrap
I've set up your weekly team standup for the next 4 Mondays at 9am with Alice, Bob, and Carol invited.
```

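The loop might run once or several times depending on how Claude breaks down the task. For example, Claude could make one call with a `recurrence` object or a separate call for each of the four Mondays. Your code no longer needs to know the number of tool calls in advance.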
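
To see why the number of turns doesn't matter, here is a minimal offline sketch of the same loop. It assumes canned dictionaries in place of real API responses, and the helpers `tool_call` and `run_loop` and the IDs such as `call_1` are hypothetical names used only for illustration.

```python
import json


def tool_call(call_id):
    # Hypothetical canned response that asks for one tool call.
    block = {
        "type": "tool_use",
        "id": call_id,
        "name": "create_calendar_event",
        "input": {},
    }
    return {"stop_reason": "tool_use", "content": [block]}


# Hypothetical canned final response with no tool call.
DONE = {"stop_reason": "end_turn", "content": [{"type": "text", "text": "Done."}]}


def run_loop(scripted_responses):
    # Assumption: next(responses) stands in for each API request.
    responses = iter(scripted_responses)
    messages = [{"role": "user", "content": "Schedule a weekly team standup."}]
    response = next(responses)

    while response["stop_reason"] == "tool_use":
        call = next(b for b in response["content"] if b["type"] == "tool_use")
        result = {
            "type": "tool_result",
            "tool_use_id": call["id"],
            "content": json.dumps({"status": "created"}),
        }
        # Each iteration adds two messages: the tool call and its result.
        messages.append({"role": "assistant", "content": response["content"]})
        messages.append({"role": "user", "content": [result]})
        response = next(responses)

    return messages


one_call = run_loop([tool_call("call_1"), DONE])
four_calls = run_loop([tool_call(f"call_{i}") for i in range(1, 5)] + [DONE])
print(len(one_call), len(four_calls))  # 3 9
```

The same loop handles both scripts because the exit condition depends only on `stop_reason`.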

## Ring 3: Multiple tools, parallel calls

Agents rarely have just one capability. Add a second tool, `list_calendar_events`, so Claude can check the existing schedule before creating something new.

Ring 2 set `disable_parallel_tool_use`, so each response contained at most one tool call. This ring drops that setting. When Claude has multiple independent tool calls to make, it might return several `tool_use` blocks in a single response. Iterate over every `tool_use` block in `response.content`, not just the first, and send all of the results back together in one user message, with one `tool_result` block per `tool_use` block.
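
As a minimal sketch of that pairing, the following example turns one response with two tool calls into one user message with two results. The response content, the IDs `call_a` and `call_b`, and the stub `run_tool` are hypothetical, and plain dictionaries stand in for the SDK's content block objects.

```python
import json

# Hypothetical response content: one text block and two independent tool calls.
content = [
    {"type": "text", "text": "I'll check both days."},
    {
        "type": "tool_use",
        "id": "call_a",
        "name": "list_calendar_events",
        "input": {"date": "2026-03-30"},
    },
    {
        "type": "tool_use",
        "id": "call_b",
        "name": "list_calendar_events",
        "input": {"date": "2026-03-31"},
    },
]


def run_tool(name, tool_input):
    # Hypothetical stub: reports an empty schedule for the requested date.
    return {"date": tool_input["date"], "events": []}


# One user message holds one tool_result per tool_use block; text blocks are skipped.
user_message = {
    "role": "user",
    "content": [
        {
            "type": "tool_result",
            "tool_use_id": block["id"],
            "content": json.dumps(run_tool(block["name"], block["input"])),
        }
        for block in content
        if block["type"] == "tool_use"
    ],
}

print([r["tool_use_id"] for r in user_message["content"]])  # ['call_a', 'call_b']
```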

<CodeGroup exclude="shell:cURL, shell:CLI">
  <CodeGroupItem language="cURL">
    This workflow needs more logic than a single shell command. Use the [Anthropic SDK](https://platform.claude.com/docs/en/cli-sdks-libraries/overview) to run it.
  </CodeGroupItem>

  <CodeGroupItem language="CLI">
    This workflow needs more logic than a single shell command. Use the [Anthropic SDK](https://platform.claude.com/docs/en/cli-sdks-libraries/overview) to run it.
  </CodeGroupItem>

  ```python Python
  # Ring 3: Multiple tools, parallel calls.

  import json

  import anthropic

  client = anthropic.Anthropic()

  tools = [
      {
          "name": "create_calendar_event",
          "description": "Create a calendar event with attendees and optional recurrence.",
          "input_schema": {
              "type": "object",
              "properties": {
                  "title": {"type": "string"},
                  "start": {"type": "string", "format": "date-time"},
                  "end": {"type": "string", "format": "date-time"},
                  "attendees": {
                      "type": "array",
                      "items": {"type": "string", "format": "email"},
                  },
                  "recurrence": {
                      "type": "object",
                      "properties": {
                          "frequency": {"enum": ["daily", "weekly", "monthly"]},
                          "count": {"type": "integer", "minimum": 1},
                      },
                  },
              },
              "required": ["title", "start", "end"],
          },
      },
      {
          "name": "list_calendar_events",
          "description": "List all calendar events on a given date.",
          "input_schema": {
              "type": "object",
              "properties": {
                  "date": {"type": "string", "format": "date"},
              },
              "required": ["date"],
          },
      },
  ]


  def run_tool(name, tool_input):
      if name == "create_calendar_event":
          return {
              "event_id": "evt_123",
              "status": "created",
              "title": tool_input["title"],
          }
      if name == "list_calendar_events":
          return {
              "events": [{"title": "Existing meeting", "start": "14:00", "end": "15:00"}]
          }
      return {"error": f"Unknown tool: {name}"}


  messages = [
      {
          "role": "user",
          "content": "Check what I have on Monday, March 30, 2026, then schedule a one-hour planning session that day that avoids any conflicts.",
      }
  ]

  response = client.messages.create(
      model="claude-opus-5-6",
      max_tokens=1024,
      tools=tools,
      messages=messages,
  )

  while response.stop_reason == "tool_use":
      # A single response can contain multiple tool_use blocks. Process all of
      # them and return all results together in one user message.
      tool_results = []
      for block in response.content:
          if block.type == "tool_use":
              result = run_tool(block.name, block.input)
              tool_results.append(
                  {
                      "type": "tool_result",
                      "tool_use_id": block.id,
                      "content": json.dumps(result),
                  }
              )

      messages.append({"role": "assistant", "content": response.content})
      messages.append({"role": "user", "content": tool_results})

      response = client.messages.create(
          model="claude-opus-5-6",
          max_tokens=1024,
          tools=tools,
          messages=messages,
      )

  final_text = next(block for block in response.content if block.type == "text")
  print(final_text.text)
  ```

  ```typescript TypeScript
  // Ring 3: Multiple tools, parallel calls.

  import Anthropic from "@anthropic-ai/sdk";

  const client = new Anthropic();

  const tools: Anthropic.Tool[] = [
    {
      name: "create_calendar_event",
      description: "Create a calendar event with attendees and optional recurrence.",
      input_schema: {
        type: "object",
        properties: {
          title: { type: "string" },
          start: { type: "string", format: "date-time" },
          end: { type: "string", format: "date-time" },
          attendees: {
            type: "array",
            items: { type: "string", format: "email" }
          },
          recurrence: {
            type: "object",
            properties: {
              frequency: { enum: ["daily", "weekly", "monthly"] },
              count: { type: "integer", minimum: 1 }
            }
          }
        },
        required: ["title", "start", "end"]
      }
    },
    {
      name: "list_calendar_events",
      description: "List all calendar events on a given date.",
      input_schema: {
        type: "object",
        properties: {
          date: { type: "string", format: "date" }
        },
        required: ["date"]
      }
    }
  ];

  function runTool(name: string, input: Record<string, unknown>) {
    if (name === "create_calendar_event") {
      return { event_id: "evt_123", status: "created", title: input.title };
    }
    if (name === "list_calendar_events") {
      return {
        events: [{ title: "Existing meeting", start: "14:00", end: "15:00" }]
      };
    }
    return { error: `Unknown tool: ${name}` };
  }

  const messages: Anthropic.MessageParam[] = [
    {
      role: "user",
      content:
        "Check what I have on Monday, March 30, 2026, then schedule a one-hour planning session that day that avoids any conflicts."
    }
  ];

  let response = await client.messages.create({
    model: "claude-opus-5-6",
    max_tokens: 1024,
    tools,
    messages
  });

  while (response.stop_reason === "tool_use") {
    // A single response can contain multiple tool_use blocks. Process all of
    // them and return all results together in one user message.
    const toolResults: Anthropic.ToolResultBlockParam[] = [];
    for (const block of response.content) {
      if (block.type === "tool_use") {
        const result = runTool(block.name, block.input as Record<string, unknown>);
        toolResults.push({
          type: "tool_result",
          tool_use_id: block.id,
          content: JSON.stringify(result)
        });
      }
    }

    messages.push({ role: "assistant", content: response.content });
    messages.push({ role: "user", content: toolResults });

    response = await client.messages.create({
      model: "claude-opus-5-6",
      max_tokens: 1024,
      tools,
      messages
    });
  }

  for (const block of response.content) {
    if (block.type === "text") {
      console.log(block.text);
    }
  }
  ```

  ```csharp C#
  // Ring 3: Multiple tools, parallel calls.

  using System;
  using System.Collections.Generic;
  using System.Linq;
  using System.Text.Json;
  using System.Threading.Tasks;
  using Anthropic;
  using Anthropic.Models.Messages;

  AnthropicClient client = new();

  List<ToolUnion> tools =
  [
      new ToolUnion(new Tool()
      {
          Name = "create_calendar_event",
          Description = "Create a calendar event with attendees and optional recurrence.",
          InputSchema = new InputSchema()
          {
              Properties = new Dictionary<string, JsonElement>
              {
                  ["title"] = JsonSerializer.SerializeToElement(new { type = "string" }),
                  ["start"] = JsonSerializer.SerializeToElement(new { type = "string", format = "date-time" }),
                  ["end"] = JsonSerializer.SerializeToElement(new { type = "string", format = "date-time" }),
                  ["attendees"] = JsonSerializer.SerializeToElement(new
                  {
                      type = "array",
                      items = new { type = "string", format = "email" },
                  }),
                  ["recurrence"] = JsonSerializer.SerializeToElement(new
                  {
                      type = "object",
                      properties = new
                      {
                          frequency = new { @enum = new[] { "daily", "weekly", "monthly" } },
                          count = new { type = "integer", minimum = 1 },
                      },
                  }),
              },
              Required = ["title", "start", "end"],
          },
      }),
      new ToolUnion(new Tool()
      {
          Name = "list_calendar_events",
          Description = "List all calendar events on a given date.",
          InputSchema = new InputSchema()
          {
              Properties = new Dictionary<string, JsonElement>
              {
                  ["date"] = JsonSerializer.SerializeToElement(new { type = "string", format = "date" }),
              },
              Required = ["date"],
          },
      }),
  ];

  string RunTool(ToolUseBlock toolUse)
  {
      if (toolUse.Name == "create_calendar_event")
      {
          var title = toolUse.Input.TryGetValue("title", out var t) ? t.GetString() : "";
          return JsonSerializer.Serialize(new { event_id = "evt_123", status = "created", title });
      }
      if (toolUse.Name == "list_calendar_events")
      {
          return """{"events": [{"title": "Existing meeting", "start": "14:00", "end": "15:00"}]}""";
      }
      return JsonSerializer.Serialize(new { error = $"Unknown tool: {toolUse.Name}" });
  }

  List<MessageParam> messages =
  [
      new UserMessageParam
      {
          Content = "Check what I have on Monday, March 30, 2026, then schedule a one-hour planning session that day that avoids any conflicts.",
      },
  ];

  var response = await client.Messages.Create(new MessageCreateParams
  {
      Model = Model.ClaudeOpus5_6,
      MaxTokens = 1024,
      Tools = tools,
      Messages = messages,
  });

  while (response.StopReason == StopReason.ToolUse)
  {
      // A single response can contain multiple tool_use blocks. Process all of
      // them and return all results together in one user message.
      List<ContentBlockParam> toolResults = [];
      foreach (var block in response.Content)
      {
          if (block.TryPickToolUse(out var toolUse))
          {
              toolResults.Add(new ContentBlockParam(new ToolResultBlockParam()
              {
                  ToolUseID = toolUse.ID,
                  Content = RunTool(toolUse),
              }));
          }
      }

      messages.Add(new AssistantMessageParam
      {
          Content = response.Content.Select(block => new ContentBlockParam(block.Json)).ToList(),
      });
      messages.Add(new UserMessageParam { Content = toolResults });

      response = await client.Messages.Create(new MessageCreateParams
      {
          Model = Model.ClaudeOpus5_6,
          MaxTokens = 1024,
          Tools = tools,
          Messages = messages,
      });
  }

  foreach (var block in response.Content)
  {
      if (block.TryPickText(out var text))
      {
          Console.WriteLine(text.Text);
      }
  }
  ```

  ```go Go
  // Ring 3: Multiple tools, parallel calls.

  package main

  import (
  	"context"
  	"encoding/json"
  	"fmt"
  	"log"

  	"github.com/anthropics/anthropic-sdk-go/v2"
  )

  func runTool(name string, input map[string]any) string {
  	if name == "create_calendar_event" {
  		title, _ := input["title"].(string)
  		return fmt.Sprintf(`{"event_id": "evt_123", "status": "created", "title": %q}`, title)
  	}
  	if name == "list_calendar_events" {
  		return `{"events": [{"title": "Existing meeting", "start": "14:00", "end": "15:00"}]}`
  	}
  	return fmt.Sprintf(`{"error": "Unknown tool: %s"}`, name)
  }

  func main() {
  	client := anthropic.NewClient()
  	ctx := context.Background()

  	tools := []anthropic.ToolUnionParam{
  		{OfTool: &anthropic.ToolParam{
  			Name:        "create_calendar_event",
  			Description: anthropic.String("Create a calendar event with attendees and optional recurrence."),
  			InputSchema: anthropic.ToolInputSchemaParam{
  				Properties: map[string]any{
  					"title": map[string]any{"type": "string"},
  					"start": map[string]any{"type": "string", "format": "date-time"},
  					"end":   map[string]any{"type": "string", "format": "date-time"},
  					"attendees": map[string]any{
  						"type":  "array",
  						"items": map[string]any{"type": "string", "format": "email"},
  					},
  					"recurrence": map[string]any{
  						"type": "object",
  						"properties": map[string]any{
  							"frequency": map[string]any{"enum": []string{"daily", "weekly", "monthly"}},
  							"count":     map[string]any{"type": "integer", "minimum": 1},
  						},
  					},
  				},
  				Required: []string{"title", "start", "end"},
  			},
  		}},
  		{OfTool: &anthropic.ToolParam{
  			Name:        "list_calendar_events",
  			Description: anthropic.String("List all calendar events on a given date."),
  			InputSchema: anthropic.ToolInputSchemaParam{
  				Properties: map[string]any{
  					"date": map[string]any{"type": "string", "format": "date"},
  				},
  				Required: []string{"date"},
  			},
  		}},
  	}

  	messages := []anthropic.MessageParam{
  		anthropic.NewUserMessage(anthropic.NewTextBlock(
  			"Check what I have on Monday, March 30, 2026, then schedule a one-hour planning session that day that avoids any conflicts.",
  		)),
  	}

  	response, err := client.Messages.New(ctx, anthropic.MessageNewParams{
  		Model:     anthropic.ModelClaudeOpus5_6,
  		MaxTokens: 1024,
  		Tools:     tools,
  		Messages:  messages,
  	})
  	if err != nil {
  		log.Fatal(err)
  	}

  	for response.StopReason == "tool_use" {
  		// A single response can contain multiple tool_use blocks. Process all of
  		// them and return all results together in one user message.
  		var toolResults []anthropic.ContentBlockParamUnion
  		for _, block := range response.Content {
  			if block.Type == "tool_use" {
  				var input map[string]any
  				if err := json.Unmarshal(block.Input, &input); err != nil {
  					log.Fatal(err)
  				}
  				result := runTool(block.Name, input)
  				toolResults = append(toolResults, anthropic.NewToolResultBlock(block.ID, result, false))
  			}
  		}

  		var assistantContent []anthropic.ContentBlockParamUnion
  		for _, block := range response.Content {
  			assistantContent = append(assistantContent, block.ToParam())
  		}
  		messages = append(messages, anthropic.NewAssistantMessage(assistantContent...))
  		messages = append(messages, anthropic.NewUserMessage(toolResults...))

  		response, err = client.Messages.New(ctx, anthropic.MessageNewParams{
  			Model:     anthropic.ModelClaudeOpus5_6,
  			MaxTokens: 1024,
  			Tools:     tools,
  			Messages:  messages,
  		})
  		if err != nil {
  			log.Fatal(err)
  		}
  	}

  	for _, block := range response.Content {
  		if block.Type == "text" {
  			fmt.Println(block.Text)
  		}
  	}
  }
  ```

  ```java Java
  // Ring 3: Multiple tools, parallel calls.

  import com.anthropic.client.AnthropicClient;
  import com.anthropic.client.okhttp.AnthropicOkHttpClient;
  import com.anthropic.core.JsonValue;
  import com.anthropic.models.messages.ContentBlock;
  import com.anthropic.models.messages.ContentBlockParam;
  import com.anthropic.models.messages.Message;
  import com.anthropic.models.messages.MessageCreateParams;
  import com.anthropic.models.messages.MessageParam;
  import com.anthropic.models.messages.Model;
  import com.anthropic.models.messages.StopReason;
  import com.anthropic.models.messages.Tool;
  import com.anthropic.models.messages.Tool.InputSchema;
  import com.anthropic.models.messages.ToolResultBlockParam;
  import com.anthropic.models.messages.ToolUseBlock;
  import java.util.ArrayList;
  import java.util.List;
  import java.util.Map;

  String runTool(ToolUseBlock toolUse) {
      // The raw tool input is a JSON object; read fields out of it as a map.
      Map<String, JsonValue> input = (Map<String, JsonValue>) toolUse._input().asObject().get();
      if (toolUse.name().equals("create_calendar_event")) {
          String title = input.containsKey("title") ? input.get("title").asStringOrThrow() : "";
          return "{\"event_id\": \"evt_123\", \"status\": \"created\", \"title\": \"" + title + "\"}";
      }
      if (toolUse.name().equals("list_calendar_events")) {
          return "{\"events\": [{\"title\": \"Existing meeting\", \"start\": \"14:00\", \"end\": \"15:00\"}]}";
      }
      return "{\"error\": \"Unknown tool: " + toolUse.name() + "\"}";
  }

  void main() {
      AnthropicClient client = AnthropicOkHttpClient.fromEnv();

      Tool calendarTool = Tool.builder()
          .name("create_calendar_event")
          .description("Create a calendar event with attendees and optional recurrence.")
          .inputSchema(InputSchema.builder()
              .properties(JsonValue.from(Map.of(
                  "title", Map.of("type", "string"),
                  "start", Map.of("type", "string", "format", "date-time"),
                  "end", Map.of("type", "string", "format", "date-time"),
                  "attendees", Map.of(
                      "type", "array",
                      "items", Map.of("type", "string", "format", "email")
                  ),
                  "recurrence", Map.of(
                      "type", "object",
                      "properties", Map.of(
                          "frequency", Map.of("enum", List.of("daily", "weekly", "monthly")),
                          "count", Map.of("type", "integer", "minimum", 1)
                      )
                  )
              )))
              .required(List.of("title", "start", "end"))
              .build())
          .build();

      Tool listTool = Tool.builder()
          .name("list_calendar_events")
          .description("List all calendar events on a given date.")
          .inputSchema(InputSchema.builder()
              .properties(JsonValue.from(Map.of(
                  "date", Map.of("type", "string", "format", "date")
              )))
              .required(List.of("date"))
              .build())
          .build();

      List<MessageParam> messages = new ArrayList<>();
      messages.add(MessageParam.ofUser(
          "Check what I have on Monday, March 30, 2026, then schedule a one-hour planning session that day that avoids any conflicts."));

      Message response = client.messages().create(MessageCreateParams.builder()
          .model(Model.CLAUDE_OPUS_5_6)
          .maxTokens(1024L)
          .addTool(calendarTool)
          .addTool(listTool)
          .messages(messages)
          .build());

      while (response.stopReason().isPresent()
              && response.stopReason().get().equals(StopReason.TOOL_USE)) {
          // A single response can contain multiple tool_use blocks. Process all of
          // them and return all results together in one user message.
          List<ContentBlockParam> toolResults = new ArrayList<>();
          for (ContentBlock block : response.content()) {
              if (block.toolUse().isPresent()) {
                  ToolUseBlock toolUse = block.toolUse().get();
                  toolResults.add(ContentBlockParam.ofToolResult(
                      ToolResultBlockParam.builder()
                          .toolUseId(toolUse.id())
                          .content(runTool(toolUse))
                          .build()));
              }
          }

          messages.add(response.toParam());
          messages.add(MessageParam.ofUserOfContentBlockParams(toolResults));

          response = client.messages().create(MessageCreateParams.builder()
              .model(Model.CLAUDE_OPUS_5_6)
              .maxTokens(1024L)
              .addTool(calendarTool)
              .addTool(listTool)
              .messages(messages)
              .build());
      }

      response.content().stream()
          .flatMap(block -> block.text().stream())
          .forEach(textBlock -> IO.println(textBlock.text()));
  }
  ```

  ```php PHP
  <?php

  // Ring 3: Multiple tools, parallel calls.

  require 'vendor/autoload.php';

  use Anthropic\Client;

  $client = new Client();

  $tools = [
      [
          'name' => 'create_calendar_event',
          'description' => 'Create a calendar event with attendees and optional recurrence.',
          'input_schema' => [
              'type' => 'object',
              'properties' => [
                  'title' => ['type' => 'string'],
                  'start' => ['type' => 'string', 'format' => 'date-time'],
                  'end' => ['type' => 'string', 'format' => 'date-time'],
                  'attendees' => [
                      'type' => 'array',
                      'items' => ['type' => 'string', 'format' => 'email'],
                  ],
                  'recurrence' => [
                      'type' => 'object',
                      'properties' => [
                          'frequency' => ['enum' => ['daily', 'weekly', 'monthly']],
                          'count' => ['type' => 'integer', 'minimum' => 1],
                      ],
                  ],
              ],
              'required' => ['title', 'start', 'end'],
          ],
      ],
      [
          'name' => 'list_calendar_events',
          'description' => 'List all calendar events on a given date.',
          'input_schema' => [
              'type' => 'object',
              'properties' => [
                  'date' => ['type' => 'string', 'format' => 'date'],
              ],
              'required' => ['date'],
          ],
      ],
  ];

  function runTool(string $name, array $input): string
  {
      if ($name === 'create_calendar_event') {
          return json_encode([
              'event_id' => 'evt_123',
              'status' => 'created',
              'title' => $input['title'],
          ]);
      }
      if ($name === 'list_calendar_events') {
          return json_encode([
              'events' => [['title' => 'Existing meeting', 'start' => '14:00', 'end' => '15:00']],
          ]);
      }

      return json_encode(['error' => "Unknown tool: {$name}"]);
  }

  $messages = [
      [
          'role' => 'user',
          'content' => 'Check what I have on Monday, March 30, 2026, then schedule a one-hour planning session that day that avoids any conflicts.',
      ],
  ];

  $response = $client->messages->create(
      model: 'claude-opus-5-6',
      maxTokens: 1024,
      tools: $tools,
      messages: $messages,
  );

  while ($response->stopReason === 'tool_use') {
      // A single response can contain multiple tool_use blocks. Process all of
      // them and return all results together in one user message.
      $toolResults = [];
      foreach ($response->content as $block) {
          if ($block->type === 'tool_use') {
              $toolResults[] = [
                  'type' => 'tool_result',
                  'tool_use_id' => $block->id,
                  'content' => runTool($block->name, $block->input),
              ];
          }
      }

      $messages[] = ['role' => 'assistant', 'content' => $response->content];
      $messages[] = ['role' => 'user', 'content' => $toolResults];

      $response = $client->messages->create(
          model: 'claude-opus-5-6',
          maxTokens: 1024,
          tools: $tools,
          messages: $messages,
      );
  }

  foreach ($response->content as $block) {
      if ($block->type === 'text') {
          echo $block->text, "\n";
      }
  }
  ```

  ```ruby Ruby
  # Ring 3: Multiple tools, parallel calls.

  require "json"
  require "anthropic"

  client = Anthropic::Client.new

  tools = [
    {
      name: "create_calendar_event",
      description: "Create a calendar event with attendees and optional recurrence.",
      input_schema: {
        type: "object",
        properties: {
          title: {type: "string"},
          start: {type: "string", format: "date-time"},
          end: {type: "string", format: "date-time"},
          attendees: {
            type: "array",
            items: {type: "string", format: "email"}
          },
          recurrence: {
            type: "object",
            properties: {
              frequency: {enum: ["daily", "weekly", "monthly"]},
              count: {type: "integer", minimum: 1}
            }
          }
        },
        required: ["title", "start", "end"]
      }
    },
    {
      name: "list_calendar_events",
      description: "List all calendar events on a given date.",
      input_schema: {
        type: "object",
        properties: {
          date: {type: "string", format: "date"}
        },
        required: ["date"]
      }
    }
  ]

  def run_tool(name, input)
    case name
    when "create_calendar_event"
      JSON.generate({event_id: "evt_123", status: "created", title: input[:title]})
    when "list_calendar_events"
      JSON.generate({events: [{title: "Existing meeting", start: "14:00", end: "15:00"}]})
    else
      JSON.generate({error: "Unknown tool: #{name}"})
    end
  end

  messages = [
    {
      role: "user",
      content: "Check what I have on Monday, March 30, 2026, then schedule a one-hour planning session that day that avoids any conflicts."
    }
  ]

  response = client.messages.create(
    model: Anthropic::Model::CLAUDE_OPUS_5_6,
    max_tokens: 1024,
    tools: tools,
    messages: messages
  )

  while response.stop_reason == :tool_use
    # A single response can contain multiple tool_use blocks. Process all of
    # them and return all results together in one user message.
    tool_results = response.content.select { |block| block.type == :tool_use }.map do |tool_use|
      {
        type: "tool_result",
        tool_use_id: tool_use.id,
        content: run_tool(tool_use.name, tool_use.input)
      }
    end

    messages << {role: "assistant", content: response.content}
    messages << {role: "user", content: tool_results}

    response = client.messages.create(
      model: Anthropic::Model::CLAUDE_OPUS_5_6,
      max_tokens: 1024,
      tools: tools,
      messages: messages
    )
  end

  response.content.each do |block|
    puts block.text if block.type == :text
  end
  ```

  ```rust Rust
  // Ring 3: Multiple tools, parallel calls.

  use anthropic::{
      Client,
      types::messages::{MessageCreateParams, MessageParam, Model, StopReason, Tool, ToolUseBlock},
  };
  use schemars::JsonSchema;
  use serde::Deserialize;
  use serde_json::{Value, json};

  #[derive(Deserialize, JsonSchema)]
  struct CreateCalendarEvent {
      title: String,
      #[schemars(extend("format" = "date-time"))]
      start: String,
      #[schemars(extend("format" = "date-time"))]
      end: String,
      #[serde(default)]
      #[schemars(inner(email))]
      attendees: Vec<String>,
      recurrence: Option<Recurrence>,
  }

  #[derive(Deserialize, JsonSchema)]
  struct Recurrence {
      frequency: Option<Frequency>,
      #[schemars(range(min = 1))]
      count: Option<u32>,
  }

  #[derive(Deserialize, JsonSchema)]
  #[serde(rename_all = "lowercase")]
  enum Frequency {
      Daily,
      Weekly,
      Monthly,
  }

  #[derive(JsonSchema)]
  struct ListCalendarEvents {
      #[schemars(extend("format" = "date"))]
      date: String,
  }

  fn run_tool(call: &ToolUseBlock) -> anyhow::Result<Value> {
      match call.name.as_str() {
          "create_calendar_event" => {
              let CreateCalendarEvent { title, .. } = call.parse_input()?;
              Ok(json!({ "event_id": "evt_123", "status": "created", "title": title }))
          }
          "list_calendar_events" => Ok(json!({
              "events": [{ "title": "Existing meeting", "start": "14:00", "end": "15:00" }],
          })),
          name => Ok(json!({ "error": format!("Unknown tool: {name}") })),
      }
  }

  #[tokio::main]
  async fn main() -> anyhow::Result<()> {
      let client = Client::from_env()?;

      let create_event = Tool::for_type::<CreateCalendarEvent>("create_calendar_event")
          .description("Create a calendar event with attendees and optional recurrence.");

      let list_events = Tool::for_type::<ListCalendarEvents>("list_calendar_events")
          .description("List all calendar events on a given date.");

      let prompt = "Check what I have on Monday, March 30, 2026, then schedule a one-hour \
          planning session that day that avoids any conflicts.";
      let question = MessageParam::user(prompt);
      let mut params = MessageCreateParams::builder()
          .model(Model::ClaudeOpus5_6)
          .max_tokens(1024)
          .messages([question])
          .tools([create_event, list_events])
          .build();
      let mut response = client.messages().create(&params).await?;

      while response.stop_reason == Some(StopReason::ToolUse) {
          // A single response can contain multiple tool_use blocks. Process all of
          // them and return all results together in one user message.
          let tool_results = response
              .tool_uses()
              .map(|call| Ok(call.result(run_tool(call)?)))
              .collect::<anyhow::Result<Vec<_>>>()?;

          params = params
              .add_message(response)
              .add_message(MessageParam::user(tool_results));
          response = client.messages().create(&params).await?;
      }

      println!("{}", response.text());
      Ok(())
  }
  ```
</CodeGroup>

**What to expect**

```text Output wrap
I checked your calendar for Monday, March 30 and found an existing meeting from 2pm to 3pm. I've scheduled the planning session for 10am to 11am to avoid the conflict.
```

For more on concurrent execution and ordering guarantees, see [Parallel tool use](https://platform.claude.com/docs/en/agents-and-tools/tool-use/parallel-tool-use).
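
The Ring 3 Python loop runs the requested tools one after another. One possible way to run them concurrently, assuming the calls are independent and your tool code is thread-safe, is a thread pool from the Python standard library. The `calls` list, the `DELAYS` table, and the `execute` helper in this sketch are hypothetical.

```python
import json
import time
from concurrent.futures import ThreadPoolExecutor

# Hypothetical tool_use blocks taken from a single response.
calls = [
    {"id": "call_a", "name": "list_calendar_events", "input": {"date": "2026-03-30"}},
    {"id": "call_b", "name": "list_calendar_events", "input": {"date": "2026-03-31"}},
]

# Hypothetical latencies in seconds: the first call is the slower one.
DELAYS = {"call_a": 0.05, "call_b": 0.01}


def execute(call):
    # Assumption: the sleep stands in for a network request to a calendar API.
    time.sleep(DELAYS[call["id"]])
    result = {"date": call["input"]["date"], "events": []}
    return {
        "type": "tool_result",
        "tool_use_id": call["id"],
        "content": json.dumps(result),
    }


# Executor.map yields results in input order, whichever call finishes first.
with ThreadPoolExecutor() as pool:
    tool_results = list(pool.map(execute, calls))

print([r["tool_use_id"] for r in tool_results])  # ['call_a', 'call_b']
```

The resulting `tool_results` list goes back in one user message, just as in the sequential version.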

## Ring 4: Error handling

Tools fail. A calendar API might reject an event with too many attendees, or a date might be malformed. When a tool raises an error, catch it and send the error message back in a `tool_result` block with `is_error: true` instead of letting your program crash. Claude reads the error and can retry with corrected input, ask the user for clarification, or explain the limitation.
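
In isolation, the pattern can be sketched as a small wrapper that always returns a `tool_result` block, whether the tool succeeds or fails. The helper `to_tool_result` and the ID `call_1` are hypothetical, and a plain dictionary stands in for the SDK's `tool_use` block.

```python
import json


def run_tool(name, tool_input):
    # Simplified stub that enforces the 10-attendee limit used in this ring.
    if len(tool_input.get("attendees", [])) > 10:
        raise ValueError("Too many attendees (max 10)")
    return {"status": "created", "title": tool_input["title"]}


def to_tool_result(call):
    # Hypothetical helper: converts success or failure into a tool_result block.
    result = {"type": "tool_result", "tool_use_id": call["id"]}
    try:
        result["content"] = json.dumps(run_tool(call["name"], call["input"]))
    except Exception as exc:
        # Report the failure to Claude instead of ending the loop.
        result["content"] = str(exc)
        result["is_error"] = True
    return result


# Hypothetical tool_use block with 15 attendees, which exceeds the limit.
call = {
    "id": "call_1",
    "name": "create_calendar_event",
    "input": {
        "title": "All-hands",
        "attendees": [f"user{i}@example.com" for i in range(15)],
    },
}

failed = to_tool_result(call)
print(failed["is_error"], failed["content"])  # True Too many attendees (max 10)
```

A specific message such as "max 10" gives Claude something to act on, whereas a bare "failed" does not.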

<CodeGroup exclude="shell:cURL, shell:CLI">
  <CodeGroupItem language="cURL">
    This workflow needs more logic than a single shell command. Use the [Anthropic SDK](https://platform.claude.com/docs/en/cli-sdks-libraries/overview) to run it.
  </CodeGroupItem>

  <CodeGroupItem language="CLI">
    This workflow needs more logic than a single shell command. Use the [Anthropic SDK](https://platform.claude.com/docs/en/cli-sdks-libraries/overview) to run it.
  </CodeGroupItem>

  ```python Python
  # Ring 4: Error handling.

  import json

  import anthropic

  client = anthropic.Anthropic()

  tools = [
      {
          "name": "create_calendar_event",
          "description": "Create a calendar event with attendees and optional recurrence.",
          "input_schema": {
              "type": "object",
              "properties": {
                  "title": {"type": "string"},
                  "start": {"type": "string", "format": "date-time"},
                  "end": {"type": "string", "format": "date-time"},
                  "attendees": {
                      "type": "array",
                      "items": {"type": "string", "format": "email"},
                  },
                  "recurrence": {
                      "type": "object",
                      "properties": {
                          "frequency": {"enum": ["daily", "weekly", "monthly"]},
                          "count": {"type": "integer", "minimum": 1},
                      },
                  },
              },
              "required": ["title", "start", "end"],
          },
      },
      {
          "name": "list_calendar_events",
          "description": "List all calendar events on a given date.",
          "input_schema": {
              "type": "object",
              "properties": {
                  "date": {"type": "string", "format": "date"},
              },
              "required": ["date"],
          },
      },
  ]


  def run_tool(name, tool_input):
      if name == "create_calendar_event":
          if "attendees" in tool_input and len(tool_input["attendees"]) > 10:
              raise ValueError("Too many attendees (max 10)")
          return {
              "event_id": "evt_123",
              "status": "created",
              "title": tool_input["title"],
          }
      if name == "list_calendar_events":
          return {
              "events": [{"title": "Existing meeting", "start": "14:00", "end": "15:00"}]
          }
      raise ValueError(f"Unknown tool: {name}")


  # Build a request that exceeds the tool's attendee limit so the error path runs.
  messages = [
      {
          "role": "user",
          "content": "Schedule a one-hour all-hands on Monday, March 30, 2026 at 10am with everyone: "
          + ", ".join(f"user{i}@example.com" for i in range(15)),
      }
  ]

  response = client.messages.create(
      model="claude-opus-5-6",
      max_tokens=1024,
      tools=tools,
      messages=messages,
  )

  while response.stop_reason == "tool_use":
      tool_results = []
      for block in response.content:
          if block.type == "tool_use":
              try:
                  result = run_tool(block.name, block.input)
                  tool_results.append(
                      {
                          "type": "tool_result",
                          "tool_use_id": block.id,
                          "content": json.dumps(result),
                      }
                  )
              except Exception as exc:
                  # Signal failure so Claude can retry or ask for clarification.
                  tool_results.append(
                      {
                          "type": "tool_result",
                          "tool_use_id": block.id,
                          "content": str(exc),
                          "is_error": True,
                      }
                  )

      messages.append({"role": "assistant", "content": response.content})
      messages.append({"role": "user", "content": tool_results})

      response = client.messages.create(
          model="claude-opus-5-6",
          max_tokens=1024,
          tools=tools,
          messages=messages,
      )

  final_text = next(block for block in response.content if block.type == "text")
  print(final_text.text)
  ```

  ```typescript TypeScript
  // Ring 4: Error handling.

  import Anthropic from "@anthropic-ai/sdk";

  const client = new Anthropic();

  const tools: Anthropic.Tool[] = [
    {
      name: "create_calendar_event",
      description: "Create a calendar event with attendees and optional recurrence.",
      input_schema: {
        type: "object",
        properties: {
          title: { type: "string" },
          start: { type: "string", format: "date-time" },
          end: { type: "string", format: "date-time" },
          attendees: {
            type: "array",
            items: { type: "string", format: "email" }
          },
          recurrence: {
            type: "object",
            properties: {
              frequency: { enum: ["daily", "weekly", "monthly"] },
              count: { type: "integer", minimum: 1 }
            }
          }
        },
        required: ["title", "start", "end"]
      }
    },
    {
      name: "list_calendar_events",
      description: "List all calendar events on a given date.",
      input_schema: {
        type: "object",
        properties: {
          date: { type: "string", format: "date" }
        },
        required: ["date"]
      }
    }
  ];

  function runTool(name: string, input: Record<string, unknown>) {
    if (name === "create_calendar_event") {
      const attendees = input.attendees as string[] | undefined;
      if (attendees && attendees.length > 10) {
        throw new Error("Too many attendees (max 10)");
      }
      return { event_id: "evt_123", status: "created", title: input.title };
    }
    if (name === "list_calendar_events") {
      return {
        events: [{ title: "Existing meeting", start: "14:00", end: "15:00" }]
      };
    }
    throw new Error(`Unknown tool: ${name}`);
  }

  // Build a request that exceeds the tool's attendee limit so the error path runs.
  const emails = Array.from({ length: 15 }, (_, i) => `user${i}@example.com`).join(", ");
  const messages: Anthropic.MessageParam[] = [
    {
      role: "user",
      content: `Schedule a one-hour all-hands on Monday, March 30, 2026 at 10am with everyone: ${emails}`
    }
  ];

  let response = await client.messages.create({
    model: "claude-opus-5-6",
    max_tokens: 1024,
    tools,
    messages
  });

  while (response.stop_reason === "tool_use") {
    const toolResults: Anthropic.ToolResultBlockParam[] = [];
    for (const block of response.content) {
      if (block.type === "tool_use") {
        try {
          const result = runTool(block.name, block.input as Record<string, unknown>);
          toolResults.push({
            type: "tool_result",
            tool_use_id: block.id,
            content: JSON.stringify(result)
          });
        } catch (err) {
          // Signal failure so Claude can retry or ask for clarification.
          toolResults.push({
            type: "tool_result",
            tool_use_id: block.id,
            content: String(err),
            is_error: true
          });
        }
      }
    }

    messages.push({ role: "assistant", content: response.content });
    messages.push({ role: "user", content: toolResults });

    response = await client.messages.create({
      model: "claude-opus-5-6",
      max_tokens: 1024,
      tools,
      messages
    });
  }

  for (const block of response.content) {
    if (block.type === "text") {
      console.log(block.text);
    }
  }
  ```

  ```csharp C#
  // Ring 4: Error handling.

  using System;
  using System.Collections.Generic;
  using System.Linq;
  using System.Text.Json;
  using System.Threading.Tasks;
  using Anthropic;
  using Anthropic.Models.Messages;

  AnthropicClient client = new();

  List<ToolUnion> tools =
  [
      new ToolUnion(new Tool()
      {
          Name = "create_calendar_event",
          Description = "Create a calendar event with attendees and optional recurrence.",
          InputSchema = new InputSchema()
          {
              Properties = new Dictionary<string, JsonElement>
              {
                  ["title"] = JsonSerializer.SerializeToElement(new { type = "string" }),
                  ["start"] = JsonSerializer.SerializeToElement(new { type = "string", format = "date-time" }),
                  ["end"] = JsonSerializer.SerializeToElement(new { type = "string", format = "date-time" }),
                  ["attendees"] = JsonSerializer.SerializeToElement(new
                  {
                      type = "array",
                      items = new { type = "string", format = "email" },
                  }),
                  ["recurrence"] = JsonSerializer.SerializeToElement(new
                  {
                      type = "object",
                      properties = new
                      {
                          frequency = new { @enum = new[] { "daily", "weekly", "monthly" } },
                          count = new { type = "integer", minimum = 1 },
                      },
                  }),
              },
              Required = ["title", "start", "end"],
          },
      }),
      new ToolUnion(new Tool()
      {
          Name = "list_calendar_events",
          Description = "List all calendar events on a given date.",
          InputSchema = new InputSchema()
          {
              Properties = new Dictionary<string, JsonElement>
              {
                  ["date"] = JsonSerializer.SerializeToElement(new { type = "string", format = "date" }),
              },
              Required = ["date"],
          },
      }),
  ];

  string RunTool(ToolUseBlock toolUse)
  {
      if (toolUse.Name == "create_calendar_event")
      {
          if (toolUse.Input.TryGetValue("attendees", out var attendees) && attendees.GetArrayLength() > 10)
          {
              throw new InvalidOperationException("Too many attendees (max 10)");
          }
          var title = toolUse.Input.TryGetValue("title", out var t) ? t.GetString() : "";
          return JsonSerializer.Serialize(new { event_id = "evt_123", status = "created", title });
      }
      if (toolUse.Name == "list_calendar_events")
      {
          return """{"events": [{"title": "Existing meeting", "start": "14:00", "end": "15:00"}]}""";
      }
      throw new InvalidOperationException($"Unknown tool: {toolUse.Name}");
  }

  // Build a request that exceeds the tool's attendee limit so the error path runs.
  var emails = string.Join(", ", Enumerable.Range(0, 15).Select(i => $"user{i}@example.com"));

  List<MessageParam> messages =
  [
      new UserMessageParam { Content = $"Schedule a one-hour all-hands on Monday, March 30, 2026 at 10am with everyone: {emails}" },
  ];

  var response = await client.Messages.Create(new MessageCreateParams
  {
      Model = Model.ClaudeOpus5_6,
      MaxTokens = 1024,
      Tools = tools,
      Messages = messages,
  });

  while (response.StopReason == StopReason.ToolUse)
  {
      List<ContentBlockParam> toolResults = [];
      foreach (var block in response.Content)
      {
          if (block.TryPickToolUse(out var toolUse))
          {
              ToolResultBlockParam toolResult;
              try
              {
                  toolResult = new ToolResultBlockParam() { ToolUseID = toolUse.ID, Content = RunTool(toolUse) };
              }
              catch (Exception e)
              {
                  // Signal failure so Claude can retry or ask for clarification.
                  toolResult = new ToolResultBlockParam()
                  {
                      ToolUseID = toolUse.ID,
                      Content = e.Message,
                      IsError = true,
                  };
              }
              toolResults.Add(new ContentBlockParam(toolResult));
          }
      }

      messages.Add(new AssistantMessageParam
      {
          Content = response.Content.Select(block => new ContentBlockParam(block.Json)).ToList(),
      });
      messages.Add(new UserMessageParam { Content = toolResults });

      response = await client.Messages.Create(new MessageCreateParams
      {
          Model = Model.ClaudeOpus5_6,
          MaxTokens = 1024,
          Tools = tools,
          Messages = messages,
      });
  }

  foreach (var block in response.Content)
  {
      if (block.TryPickText(out var text))
      {
          Console.WriteLine(text.Text);
      }
  }
  ```

  ```go Go
  // Ring 4: Error handling.

  package main

  import (
  	"context"
  	"encoding/json"
  	"fmt"
  	"log"
  	"strings"

  	"github.com/anthropics/anthropic-sdk-go/v2"
  )

  func runTool(name string, input map[string]any) (string, error) {
  	if name == "create_calendar_event" {
  		if attendees, ok := input["attendees"].([]any); ok && len(attendees) > 10 {
  			return "", fmt.Errorf("too many attendees (max 10)")
  		}
  		title, _ := input["title"].(string)
  		return fmt.Sprintf(`{"event_id": "evt_123", "status": "created", "title": %q}`, title), nil
  	}
  	if name == "list_calendar_events" {
  		return `{"events": [{"title": "Existing meeting", "start": "14:00", "end": "15:00"}]}`, nil
  	}
  	return "", fmt.Errorf("unknown tool: %s", name)
  }

  func main() {
  	client := anthropic.NewClient()
  	ctx := context.Background()

  	tools := []anthropic.ToolUnionParam{
  		{OfTool: &anthropic.ToolParam{
  			Name:        "create_calendar_event",
  			Description: anthropic.String("Create a calendar event with attendees and optional recurrence."),
  			InputSchema: anthropic.ToolInputSchemaParam{
  				Properties: map[string]any{
  					"title": map[string]any{"type": "string"},
  					"start": map[string]any{"type": "string", "format": "date-time"},
  					"end":   map[string]any{"type": "string", "format": "date-time"},
  					"attendees": map[string]any{
  						"type":  "array",
  						"items": map[string]any{"type": "string", "format": "email"},
  					},
  					"recurrence": map[string]any{
  						"type": "object",
  						"properties": map[string]any{
  							"frequency": map[string]any{"enum": []string{"daily", "weekly", "monthly"}},
  							"count":     map[string]any{"type": "integer", "minimum": 1},
  						},
  					},
  				},
  				Required: []string{"title", "start", "end"},
  			},
  		}},
  		{OfTool: &anthropic.ToolParam{
  			Name:        "list_calendar_events",
  			Description: anthropic.String("List all calendar events on a given date."),
  			InputSchema: anthropic.ToolInputSchemaParam{
  				Properties: map[string]any{
  					"date": map[string]any{"type": "string", "format": "date"},
  				},
  				Required: []string{"date"},
  			},
  		}},
  	}

  	// Build a request that exceeds the tool's attendee limit so the error path runs.
  	emails := make([]string, 15)
  	for i := range emails {
  		emails[i] = fmt.Sprintf("user%d@example.com", i)
  	}
  	messages := []anthropic.MessageParam{
  		anthropic.NewUserMessage(anthropic.NewTextBlock(
  			"Schedule a one-hour all-hands on Monday, March 30, 2026 at 10am with everyone: " + strings.Join(emails, ", "),
  		)),
  	}

  	response, err := client.Messages.New(ctx, anthropic.MessageNewParams{
  		Model:     anthropic.ModelClaudeOpus5_6,
  		MaxTokens: 1024,
  		Tools:     tools,
  		Messages:  messages,
  	})
  	if err != nil {
  		log.Fatal(err)
  	}

  	for response.StopReason == "tool_use" {
  		var toolResults []anthropic.ContentBlockParamUnion
  		for _, block := range response.Content {
  			if block.Type == "tool_use" {
  				var input map[string]any
  				if err := json.Unmarshal(block.Input, &input); err != nil {
  					log.Fatal(err)
  				}
  				result, toolErr := runTool(block.Name, input)
  				if toolErr != nil {
  					// Signal failure so Claude can retry or ask for clarification.
  					toolResults = append(toolResults, anthropic.NewToolResultBlock(block.ID, toolErr.Error(), true))
  				} else {
  					toolResults = append(toolResults, anthropic.NewToolResultBlock(block.ID, result, false))
  				}
  			}
  		}

  		var assistantContent []anthropic.ContentBlockParamUnion
  		for _, block := range response.Content {
  			assistantContent = append(assistantContent, block.ToParam())
  		}
  		messages = append(messages, anthropic.NewAssistantMessage(assistantContent...))
  		messages = append(messages, anthropic.NewUserMessage(toolResults...))

  		response, err = client.Messages.New(ctx, anthropic.MessageNewParams{
  			Model:     anthropic.ModelClaudeOpus5_6,
  			MaxTokens: 1024,
  			Tools:     tools,
  			Messages:  messages,
  		})
  		if err != nil {
  			log.Fatal(err)
  		}
  	}

  	for _, block := range response.Content {
  		if block.Type == "text" {
  			fmt.Println(block.Text)
  		}
  	}
  }
  ```

  ```java Java
  // Ring 4: Error handling.

  import com.anthropic.client.AnthropicClient;
  import com.anthropic.client.okhttp.AnthropicOkHttpClient;
  import com.anthropic.core.JsonValue;
  import com.anthropic.models.messages.ContentBlock;
  import com.anthropic.models.messages.ContentBlockParam;
  import com.anthropic.models.messages.Message;
  import com.anthropic.models.messages.MessageCreateParams;
  import com.anthropic.models.messages.MessageParam;
  import com.anthropic.models.messages.Model;
  import com.anthropic.models.messages.StopReason;
  import com.anthropic.models.messages.Tool;
  import com.anthropic.models.messages.Tool.InputSchema;
  import com.anthropic.models.messages.ToolResultBlockParam;
  import com.anthropic.models.messages.ToolUseBlock;
  import java.util.ArrayList;
  import java.util.List;
  import java.util.Map;
  import java.util.stream.Collectors;
  import java.util.stream.IntStream;

  String runTool(ToolUseBlock toolUse) {
      // The raw tool input is a JSON object; read fields out of it as a map.
      Map<String, JsonValue> input = (Map<String, JsonValue>) toolUse._input().asObject().get();
      if (toolUse.name().equals("create_calendar_event")) {
          int attendeeCount = input.containsKey("attendees")
              ? ((List<?>) input.get("attendees").asArray().get()).size()
              : 0;
          if (attendeeCount > 10) {
              throw new IllegalArgumentException("Too many attendees (max 10)");
          }
          String title = input.containsKey("title") ? input.get("title").asStringOrThrow() : "";
          return "{\"event_id\": \"evt_123\", \"status\": \"created\", \"title\": \"" + title + "\"}";
      }
      if (toolUse.name().equals("list_calendar_events")) {
          return "{\"events\": [{\"title\": \"Existing meeting\", \"start\": \"14:00\", \"end\": \"15:00\"}]}";
      }
      throw new IllegalArgumentException("Unknown tool: " + toolUse.name());
  }

  void main() {
      AnthropicClient client = AnthropicOkHttpClient.fromEnv();

      Tool calendarTool = Tool.builder()
          .name("create_calendar_event")
          .description("Create a calendar event with attendees and optional recurrence.")
          .inputSchema(InputSchema.builder()
              .properties(JsonValue.from(Map.of(
                  "title", Map.of("type", "string"),
                  "start", Map.of("type", "string", "format", "date-time"),
                  "end", Map.of("type", "string", "format", "date-time"),
                  "attendees", Map.of(
                      "type", "array",
                      "items", Map.of("type", "string", "format", "email")
                  ),
                  "recurrence", Map.of(
                      "type", "object",
                      "properties", Map.of(
                          "frequency", Map.of("enum", List.of("daily", "weekly", "monthly")),
                          "count", Map.of("type", "integer", "minimum", 1)
                      )
                  )
              )))
              .required(List.of("title", "start", "end"))
              .build())
          .build();

      Tool listTool = Tool.builder()
          .name("list_calendar_events")
          .description("List all calendar events on a given date.")
          .inputSchema(InputSchema.builder()
              .properties(JsonValue.from(Map.of(
                  "date", Map.of("type", "string", "format", "date")
              )))
              .required(List.of("date"))
              .build())
          .build();

      // Build a request that exceeds the tool's attendee limit so the error path runs.
      String emails = IntStream.range(0, 15)
          .mapToObj(i -> "user" + i + "@example.com")
          .collect(Collectors.joining(", "));

      List<MessageParam> messages = new ArrayList<>();
      messages.add(MessageParam.ofUser(
          "Schedule a one-hour all-hands on Monday, March 30, 2026 at 10am with everyone: " + emails));

      Message response = client.messages().create(MessageCreateParams.builder()
          .model(Model.CLAUDE_OPUS_5_6)
          .maxTokens(1024L)
          .addTool(calendarTool)
          .addTool(listTool)
          .messages(messages)
          .build());

      while (response.stopReason().isPresent()
              && response.stopReason().get().equals(StopReason.TOOL_USE)) {
          List<ContentBlockParam> toolResults = new ArrayList<>();
          for (ContentBlock block : response.content()) {
              if (block.toolUse().isPresent()) {
                  ToolUseBlock toolUse = block.toolUse().get();
                  ToolResultBlockParam.Builder resultBuilder = ToolResultBlockParam.builder()
                      .toolUseId(toolUse.id());
                  try {
                      resultBuilder.content(runTool(toolUse));
                  } catch (Exception e) {
                      // Signal failure so Claude can retry or ask for clarification.
                      resultBuilder.content(e.getMessage()).isError(true);
                  }
                  toolResults.add(ContentBlockParam.ofToolResult(resultBuilder.build()));
              }
          }

          messages.add(response.toParam());
          messages.add(MessageParam.ofUserOfContentBlockParams(toolResults));

          response = client.messages().create(MessageCreateParams.builder()
              .model(Model.CLAUDE_OPUS_5_6)
              .maxTokens(1024L)
              .addTool(calendarTool)
              .addTool(listTool)
              .messages(messages)
              .build());
      }

      response.content().stream()
          .flatMap(block -> block.text().stream())
          .forEach(textBlock -> IO.println(textBlock.text()));
  }
  ```

  ```php PHP
  <?php

  // Ring 4: Error handling.

  require 'vendor/autoload.php';

  use Anthropic\Client;

  $client = new Client();

  $tools = [
      [
          'name' => 'create_calendar_event',
          'description' => 'Create a calendar event with attendees and optional recurrence.',
          'input_schema' => [
              'type' => 'object',
              'properties' => [
                  'title' => ['type' => 'string'],
                  'start' => ['type' => 'string', 'format' => 'date-time'],
                  'end' => ['type' => 'string', 'format' => 'date-time'],
                  'attendees' => [
                      'type' => 'array',
                      'items' => ['type' => 'string', 'format' => 'email'],
                  ],
                  'recurrence' => [
                      'type' => 'object',
                      'properties' => [
                          'frequency' => ['enum' => ['daily', 'weekly', 'monthly']],
                          'count' => ['type' => 'integer', 'minimum' => 1],
                      ],
                  ],
              ],
              'required' => ['title', 'start', 'end'],
          ],
      ],
      [
          'name' => 'list_calendar_events',
          'description' => 'List all calendar events on a given date.',
          'input_schema' => [
              'type' => 'object',
              'properties' => [
                  'date' => ['type' => 'string', 'format' => 'date'],
              ],
              'required' => ['date'],
          ],
      ],
  ];

  function runTool(string $name, array $input): string
  {
      if ($name === 'create_calendar_event') {
          if (count($input['attendees'] ?? []) > 10) {
              throw new \InvalidArgumentException('Too many attendees (max 10)');
          }

          return json_encode([
              'event_id' => 'evt_123',
              'status' => 'created',
              'title' => $input['title'],
          ]);
      }
      if ($name === 'list_calendar_events') {
          return json_encode([
              'events' => [['title' => 'Existing meeting', 'start' => '14:00', 'end' => '15:00']],
          ]);
      }

      throw new \InvalidArgumentException("Unknown tool: {$name}");
  }

  // Build a request that exceeds the tool's attendee limit so the error path runs.
  $emails = array_map(fn (int $i): string => "user{$i}@example.com", range(0, 14));
  $messages = [
      [
          'role' => 'user',
          'content' => 'Schedule a one-hour all-hands on Monday, March 30, 2026 at 10am with everyone: ' . implode(', ', $emails),
      ],
  ];

  $response = $client->messages->create(
      model: 'claude-opus-5-6',
      maxTokens: 1024,
      tools: $tools,
      messages: $messages,
  );

  while ($response->stopReason === 'tool_use') {
      $toolResults = [];
      foreach ($response->content as $block) {
          if ($block->type === 'tool_use') {
              try {
                  $toolResults[] = [
                      'type' => 'tool_result',
                      'tool_use_id' => $block->id,
                      'content' => runTool($block->name, $block->input),
                  ];
              } catch (\Exception $e) {
                  // Signal failure so Claude can retry or ask for clarification.
                  $toolResults[] = [
                      'type' => 'tool_result',
                      'tool_use_id' => $block->id,
                      'content' => $e->getMessage(),
                      'is_error' => true,
                  ];
              }
          }
      }

      $messages[] = ['role' => 'assistant', 'content' => $response->content];
      $messages[] = ['role' => 'user', 'content' => $toolResults];

      $response = $client->messages->create(
          model: 'claude-opus-5-6',
          maxTokens: 1024,
          tools: $tools,
          messages: $messages,
      );
  }

  foreach ($response->content as $block) {
      if ($block->type === 'text') {
          echo $block->text, "\n";
      }
  }
  ```

  ```ruby Ruby
  # Ring 4: Error handling.

  require "anthropic"
  require "json"

  client = Anthropic::Client.new

  tools = [
    {
      name: "create_calendar_event",
      description: "Create a calendar event with attendees and optional recurrence.",
      input_schema: {
        type: "object",
        properties: {
          title: {type: "string"},
          start: {type: "string", format: "date-time"},
          end: {type: "string", format: "date-time"},
          attendees: {
            type: "array",
            items: {type: "string", format: "email"}
          },
          recurrence: {
            type: "object",
            properties: {
              frequency: {enum: ["daily", "weekly", "monthly"]},
              count: {type: "integer", minimum: 1}
            }
          }
        },
        required: ["title", "start", "end"]
      }
    },
    {
      name: "list_calendar_events",
      description: "List all calendar events on a given date.",
      input_schema: {
        type: "object",
        properties: {
          date: {type: "string", format: "date"}
        },
        required: ["date"]
      }
    }
  ]

  def run_tool(name, input)
    case name
    when "create_calendar_event"
      attendees = input[:attendees]
      raise ArgumentError, "Too many attendees (max 10)" if attendees && attendees.length > 10
      JSON.generate({event_id: "evt_123", status: "created", title: input[:title]})
    when "list_calendar_events"
      JSON.generate({events: [{title: "Existing meeting", start: "14:00", end: "15:00"}]})
    else
      raise ArgumentError, "Unknown tool: #{name}"
    end
  end

  # Build a request that exceeds the tool's attendee limit so the error path runs.
  emails = (0...15).map { |i| "user#{i}@example.com" }
  messages = [
    {
      role: "user",
      content: "Schedule a one-hour all-hands on Monday, March 30, 2026 at 10am with everyone: #{emails.join(", ")}"
    }
  ]

  response = client.messages.create(
    model: Anthropic::Model::CLAUDE_OPUS_5_6,
    max_tokens: 1024,
    tools: tools,
    messages: messages
  )

  while response.stop_reason == :tool_use
    tool_results = response.content.select { |block| block.type == :tool_use }.map do |tool_use|
      begin
        {
          type: "tool_result",
          tool_use_id: tool_use.id,
          content: run_tool(tool_use.name, tool_use.input)
        }
      rescue => e
        # Signal failure so Claude can retry or ask for clarification.
        {
          type: "tool_result",
          tool_use_id: tool_use.id,
          content: e.message,
          is_error: true
        }
      end
    end

    messages << {role: "assistant", content: response.content}
    messages << {role: "user", content: tool_results}

    response = client.messages.create(
      model: Anthropic::Model::CLAUDE_OPUS_5_6,
      max_tokens: 1024,
      tools: tools,
      messages: messages
    )
  end

  response.content.each do |block|
    puts block.text if block.type == :text
  end
  ```

  ```rust Rust
  // Ring 4: Error handling.

  use anthropic::{
      Client,
      types::messages::{MessageCreateParams, MessageParam, Model, StopReason, Tool, ToolUseBlock},
  };
  use anyhow::{bail, ensure};
  use schemars::JsonSchema;
  use serde::Deserialize;
  use serde_json::{Value, json};

  #[derive(Deserialize, JsonSchema)]
  struct CreateCalendarEvent {
      title: String,
      #[schemars(extend("format" = "date-time"))]
      start: String,
      #[schemars(extend("format" = "date-time"))]
      end: String,
      #[serde(default)]
      #[schemars(inner(email))]
      attendees: Vec<String>,
      recurrence: Option<Recurrence>,
  }

  #[derive(Deserialize, JsonSchema)]
  struct Recurrence {
      frequency: Option<Frequency>,
      #[schemars(range(min = 1))]
      count: Option<u32>,
  }

  #[derive(Deserialize, JsonSchema)]
  #[serde(rename_all = "lowercase")]
  enum Frequency {
      Daily,
      Weekly,
      Monthly,
  }

  #[derive(JsonSchema)]
  struct ListCalendarEvents {
      #[schemars(extend("format" = "date"))]
      date: String,
  }

  fn run_tool(call: &ToolUseBlock) -> anyhow::Result<Value> {
      match call.name.as_str() {
          "create_calendar_event" => {
              let CreateCalendarEvent {
                  title, attendees, ..
              } = call.parse_input()?;
              ensure!(attendees.len() <= 10, "Too many attendees (max 10)");
              Ok(json!({ "event_id": "evt_123", "status": "created", "title": title }))
          }
          "list_calendar_events" => Ok(json!({
              "events": [{ "title": "Existing meeting", "start": "14:00", "end": "15:00" }],
          })),
          name => bail!("Unknown tool: {name}"),
      }
  }

  #[tokio::main]
  async fn main() -> anthropic::Result<()> {
      let client = Client::from_env()?;

      let create_event = Tool::for_type::<CreateCalendarEvent>("create_calendar_event")
          .description("Create a calendar event with attendees and optional recurrence.");

      let list_events = Tool::for_type::<ListCalendarEvents>("list_calendar_events")
          .description("List all calendar events on a given date.");

      let everyone = Vec::from_fn(15, |number| format!("user{number}@example.com"));
      let prompt = format!(
          "Schedule a one-hour all-hands on Monday, March 30, 2026 at 10am with everyone: {}",
          everyone.join(", ")
      );
      let question = MessageParam::user(prompt);
      let mut params = MessageCreateParams::builder()
          .model(Model::ClaudeOpus5_6)
          .max_tokens(1024)
          .messages([question])
          .tools([create_event, list_events])
          .build();
      let mut response = client.messages().create(&params).await?;

      while response.stop_reason == Some(StopReason::ToolUse) {
          let tool_results: Vec<_> = response
              .tool_uses()
              .map(|call| match run_tool(call) {
                  Ok(result) => call.result(result),
                  // Signal failure so Claude can retry or ask for clarification.
                  Err(error) => call.error_result(error.to_string()),
              })
              .collect();

          params = params
              .add_message(response)
              .add_message(MessageParam::user(tool_results));
          response = client.messages().create(&params).await?;
      }

      println!("{}", response.text());
      Ok(())
  }
  ```
</CodeGroup>

**What to expect**

```text Output wrap
I tried to schedule the all-hands but the calendar only allows 10 attendees per event. I can split this into two sessions, or you can let me know which 10 people to prioritize.
```

Structurally, the `is_error` flag is the only difference from a successful result: the block is still a `tool_result` with a matching `tool_use_id`, and its content carries the error text instead of the tool output. Claude reads both and can retry or ask for clarification. See [Handle tool calls](https://platform.claude.com/docs/en/agents-and-tools/tool-use/handle-tool-calls) for the full error-handling reference.
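
To see the two result shapes side by side without calling the API, here is a minimal sketch using plain dictionaries. The `to_tool_result` and `create_event` helpers and the `toolu_ok` and `toolu_fail` IDs are hypothetical names for illustration, not SDK features.

```python
import json


def to_tool_result(tool_use_id, run):
    """Hypothetical helper: run a tool and wrap the outcome in a tool_result block."""
    block = {"type": "tool_result", "tool_use_id": tool_use_id}
    try:
        block["content"] = json.dumps(run())
    except Exception as error:
        # Same block type and ID; only the content and the flag change.
        block["content"] = str(error)
        block["is_error"] = True
    return block


def create_event(attendees):
    """Hypothetical stand-in for create_calendar_event with the same limit."""
    if len(attendees) > 10:
        raise ValueError("Too many attendees (max 10)")
    return {"event_id": "evt_123", "status": "created"}


everyone = [f"user{number}@example.com" for number in range(15)]

# The IDs are placeholders; real ones come from the tool_use blocks.
ok = to_tool_result("toolu_ok", lambda: create_event(everyone[:3]))
failed = to_tool_result("toolu_fail", lambda: create_event(everyone))

print(ok)
print(failed)
```

Catching the exception at this boundary keeps one failing tool from ending the loop: every call still gets a result.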

## Ring 5: The tool runner SDK abstraction

In Rings 2 through 4 you wrote the same loop by hand: call the API, check `stop_reason`, run tools, append results, repeat. The tool runner does this for you. Define each tool, pass the tools to `client.beta.messages.tool_runner()` in Python or Ruby (TypeScript: `client.beta.messages.toolRunner()`; Java: `client.beta().messages().toolRunner()`; PHP: `$client->beta->messages->toolRunner()`; C#: `client.Beta.Messages.ToolRunner()`; Go: `client.Beta.Messages.NewToolRunner()`), and retrieve the final message once the loop completes. The runner handles error wrapping, result formatting, and conversation management for you.
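
As a mental model for the work the runner takes over, the loop can be sketched offline. This is a minimal sketch, not the SDK's implementation: `run_until_done`, the `create_message` callback, the scripted responses, and the `toolu_1` ID are all hypothetical stand-ins.

```python
import json


def run_until_done(create_message, tools, messages):
    """Hypothetical loop, not the SDK's code. `tools` maps names to functions."""
    while True:
        response = create_message(messages)
        # Conversation management: keep every assistant turn in the history.
        messages.append({"role": "assistant", "content": response["content"]})
        if response["stop_reason"] != "tool_use":
            return response

        results = []
        for block in response["content"]:
            if block["type"] != "tool_use":
                continue
            # Result formatting: echo the call's ID back as tool_use_id.
            result = {"type": "tool_result", "tool_use_id": block["id"]}
            try:
                result["content"] = tools[block["name"]](**block["input"])
            except Exception as error:
                # Error wrapping: report the failure instead of raising it.
                result["content"] = str(error)
                result["is_error"] = True
            results.append(result)
        messages.append({"role": "user", "content": results})


def list_calendar_events(date):
    return json.dumps({"events": [{"title": "Existing meeting"}]})


# Assumption: scripted responses stand in for real API calls.
scripted = iter(
    [
        {
            "stop_reason": "tool_use",
            "content": [
                {
                    "type": "tool_use",
                    "id": "toolu_1",
                    "name": "list_calendar_events",
                    "input": {"date": "2026-03-30"},
                }
            ],
        },
        {"stop_reason": "end_turn", "content": [{"type": "text", "text": "Done."}]},
    ]
)

history = [{"role": "user", "content": "What do I have on March 30, 2026?"}]
final = run_until_done(
    lambda messages: next(scripted),
    {"list_calendar_events": list_calendar_events},
    history,
)
print(final["content"][0]["text"])
```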

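Each SDK that has a tool runner provides a helper that pairs a tool's implementation with its input schema. Python derives the schema from the function signature, TypeScript from a Zod schema, and Go, Java, and Ruby from a typed struct or class, while C# and PHP take explicit JSON Schema. The following examples show the idiomatic form in each language.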

<CodeGroup exclude="shell:cURL, shell:CLI">
  <CodeGroupItem language="cURL">
    The tool runner is a helper in the [Anthropic SDK](https://platform.claude.com/docs/en/cli-sdks-libraries/overview). Raw HTTP requests have no equivalent.
  </CodeGroupItem>

  <CodeGroupItem language="CLI">
    The tool runner is a helper in the [Anthropic SDK](https://platform.claude.com/docs/en/cli-sdks-libraries/overview). The `ant` CLI has no equivalent.
  </CodeGroupItem>

  ```python Python
  # Ring 5: The tool runner SDK abstraction.

  import json

  import anthropic
  from anthropic import beta_tool

  client = anthropic.Anthropic()


  @beta_tool
  def create_calendar_event(
      title: str,
      start: str,
      end: str,
      attendees: list[str] | None = None,
      recurrence: dict | None = None,
  ) -> str:
      """Create a calendar event with attendees and optional recurrence.

      Args:
          title: Event title.
          start: Start time in ISO 8601 format.
          end: End time in ISO 8601 format.
          attendees: Email addresses to invite.
          recurrence: Dict with 'frequency' (daily, weekly, monthly) and 'count'.
      """
      if attendees and len(attendees) > 10:
          raise ValueError("Too many attendees (max 10)")
      return json.dumps({"event_id": "evt_123", "status": "created", "title": title})


  @beta_tool
  def list_calendar_events(date: str) -> str:
      """List all calendar events on a given date.

      Args:
          date: Date in YYYY-MM-DD format.
      """
      return json.dumps(
          {"events": [{"title": "Existing meeting", "start": "14:00", "end": "15:00"}]}
      )


  final_message = client.beta.messages.tool_runner(
      model="claude-opus-5-6",
      max_tokens=1024,
      tools=[create_calendar_event, list_calendar_events],
      messages=[
          {
              "role": "user",
              "content": "Check what I have on Monday, March 30, 2026, then schedule a one-hour planning session that day that avoids any conflicts.",
          }
      ],
  ).until_done()

  for block in final_message.content:
      if block.type == "text":
          print(block.text)
  ```

  ```typescript TypeScript
  // Ring 5: The tool runner SDK abstraction.

  import Anthropic from "@anthropic-ai/sdk";
  import { betaZodTool } from "@anthropic-ai/sdk/helpers/beta/zod";
  import { z } from "zod";

  const client = new Anthropic();

  const createCalendarEvent = betaZodTool({
    name: "create_calendar_event",
    description: "Create a calendar event with attendees and optional recurrence.",
    inputSchema: z.object({
      title: z.string(),
      start: z.string().datetime(),
      end: z.string().datetime(),
      attendees: z.array(z.string().email()).optional(),
      recurrence: z
        .object({
          frequency: z.enum(["daily", "weekly", "monthly"]),
          count: z.number().int().min(1)
        })
        .optional()
    }),
    run: async (input) => {
      if (input.attendees && input.attendees.length > 10) {
        throw new Error("Too many attendees (max 10)");
      }
      return JSON.stringify({
        event_id: "evt_123",
        status: "created",
        title: input.title
      });
    }
  });

  const listCalendarEvents = betaZodTool({
    name: "list_calendar_events",
    description: "List all calendar events on a given date.",
    inputSchema: z.object({
      date: z.string().date()
    }),
    run: async () => {
      return JSON.stringify({
        events: [{ title: "Existing meeting", start: "14:00", end: "15:00" }]
      });
    }
  });

  const finalMessage = await client.beta.messages.toolRunner({
    model: "claude-opus-5-6",
    max_tokens: 1024,
    tools: [createCalendarEvent, listCalendarEvents],
    messages: [
      {
        role: "user",
        content:
          "Check what I have on Monday, March 30, 2026, then schedule a one-hour planning session that day that avoids any conflicts."
      }
    ]
  });

  for (const block of finalMessage.content) {
    if (block.type === "text") {
      console.log(block.text);
    }
  }
  ```

  ```csharp C#
  // Ring 5: The tool runner SDK abstraction.

  using System;
  using System.Collections.Generic;
  using System.Text.Json;
  using System.Threading.Tasks;
  using Anthropic;
  using Anthropic.Helpers.Beta;
  using Anthropic.Models.Beta.Messages;
  using MessageCreateParams = Anthropic.Models.Beta.Messages.MessageCreateParams;
  using InputSchema = Anthropic.Models.Beta.Messages.InputSchema;
  using Model = Anthropic.Models.Messages.Model;

  AnthropicClient client = new();

  // Define each tool as a runnable tool: the definition carries the JSON Schema
  // and the Run callback holds the implementation. Throwing an exception sends
  // the message back to Claude as a tool result with is_error set.
  var createCalendarEvent = new BetaRunnableTool
  {
      Name = "create_calendar_event",
      Definition = new BetaTool
      {
          Name = "create_calendar_event",
          Description = "Create a calendar event with attendees and optional recurrence.",
          InputSchema = new InputSchema
          {
              Properties = new Dictionary<string, JsonElement>
              {
                  ["title"] = JsonSerializer.SerializeToElement(new { type = "string", description = "Event title" }),
                  ["start"] = JsonSerializer.SerializeToElement(new { type = "string", description = "Start time in ISO 8601 format" }),
                  ["end"] = JsonSerializer.SerializeToElement(new { type = "string", description = "End time in ISO 8601 format" }),
                  ["attendees"] = JsonSerializer.SerializeToElement(new
                  {
                      type = "array",
                      items = new { type = "string" },
                      description = "Email addresses to invite",
                  }),
                  ["recurrence"] = JsonSerializer.SerializeToElement(new
                  {
                      type = "object",
                      properties = new
                      {
                          frequency = new { @enum = new[] { "daily", "weekly", "monthly" } },
                          count = new { type = "integer", minimum = 1 },
                      },
                  }),
              },
              Required = ["title", "start", "end"],
          },
      },
      Run = (toolUse, _) =>
      {
          if (toolUse.Input.TryGetValue("attendees", out var attendees) && attendees.GetArrayLength() > 10)
          {
              throw new InvalidOperationException("Too many attendees (max 10)");
          }
          var title = toolUse.Input.TryGetValue("title", out var t) ? t.GetString() : "";
          return Task.FromResult<BetaToolResultBlockParamContent>(
              JsonSerializer.Serialize(new { event_id = "evt_123", status = "created", title })
          );
      },
  };

  var listCalendarEvents = new BetaRunnableTool
  {
      Name = "list_calendar_events",
      Definition = new BetaTool
      {
          Name = "list_calendar_events",
          Description = "List all calendar events on a given date.",
          InputSchema = new InputSchema
          {
              Properties = new Dictionary<string, JsonElement>
              {
                  ["date"] = JsonSerializer.SerializeToElement(new { type = "string", description = "Date in YYYY-MM-DD format" }),
              },
              Required = ["date"],
          },
      },
      Run = (toolUse, _) => Task.FromResult<BetaToolResultBlockParamContent>(
          """{"events": [{"title": "Existing meeting", "start": "14:00", "end": "15:00"}]}"""
      ),
  };

  // The runner calls the API, runs requested tools, and feeds results back
  // until Claude produces a final answer.
  var runner = client.Beta.Messages.ToolRunner(
      new MessageCreateParams
      {
          Model = Model.ClaudeOpus5_6,
          MaxTokens = 1024,
          Messages =
          [
              new BetaUserMessageParam
              {
                  Content = "Check what I have on Monday, March 30, 2026, then schedule a one-hour planning session that day that avoids any conflicts.",
              },
          ],
      },
      [createCalendarEvent, listCalendarEvents]
  );

  BetaMessage? finalMessage = null;
  await foreach (var message in runner)
  {
      finalMessage = message;
  }

  foreach (var block in finalMessage!.Content)
  {
      if (block.TryPickText(out var text))
      {
          Console.WriteLine(text.Text);
      }
  }
  ```

  ```go Go
  // Ring 5: The tool runner SDK abstraction.

  package main

  import (
  	"context"
  	"fmt"
  	"log"

  	"github.com/anthropics/anthropic-sdk-go/v2"
  	"github.com/anthropics/anthropic-sdk-go/v2/toolrunner"
  )

  // The input structs define each tool's schema. The tool runner generates the
  // JSON Schema from the struct fields and their jsonschema tags.
  type RecurrenceInput struct {
  	Frequency string `json:"frequency,omitempty" jsonschema:"enum=daily,enum=weekly,enum=monthly,description=How often the event repeats"`
  	Count     int    `json:"count,omitempty" jsonschema:"description=Number of occurrences"`
  }

  type CreateCalendarEventInput struct {
  	Title      string           `json:"title" jsonschema:"required,description=Event title"`
  	Start      string           `json:"start" jsonschema:"required,description=Start time in ISO 8601 format"`
  	End        string           `json:"end" jsonschema:"required,description=End time in ISO 8601 format"`
  	Attendees  []string         `json:"attendees,omitempty" jsonschema:"description=Email addresses to invite"`
  	Recurrence *RecurrenceInput `json:"recurrence,omitempty"`
  }

  type ListCalendarEventsInput struct {
  	Date string `json:"date" jsonschema:"required,description=Date in YYYY-MM-DD format"`
  }

  func main() {
  	client := anthropic.NewClient()
  	ctx := context.Background()

  	// Define each tool as a handler function. Returning an error sends the
  	// message back to Claude as a tool result with is_error set.
  	createCalendarEvent, err := toolrunner.NewBetaToolFromJSONSchema(
  		"create_calendar_event",
  		"Create a calendar event with attendees and optional recurrence.",
  		func(ctx context.Context, input CreateCalendarEventInput) (anthropic.BetaToolResultBlockParamContentUnion, error) {
  			if len(input.Attendees) > 10 {
  				return anthropic.BetaToolResultBlockParamContentUnion{}, fmt.Errorf("too many attendees (max 10)")
  			}
  			return anthropic.BetaToolResultBlockParamContentUnion{
  				OfText: &anthropic.BetaTextBlockParam{
  					Text: fmt.Sprintf(`{"event_id": "evt_123", "status": "created", "title": %q}`, input.Title),
  				},
  			}, nil
  		},
  	)
  	if err != nil {
  		log.Fatal(err)
  	}

  	listCalendarEvents, err := toolrunner.NewBetaToolFromJSONSchema(
  		"list_calendar_events",
  		"List all calendar events on a given date.",
  		func(ctx context.Context, input ListCalendarEventsInput) (anthropic.BetaToolResultBlockParamContentUnion, error) {
  			return anthropic.BetaToolResultBlockParamContentUnion{
  				OfText: &anthropic.BetaTextBlockParam{
  					Text: `{"events": [{"title": "Existing meeting", "start": "14:00", "end": "15:00"}]}`,
  				},
  			}, nil
  		},
  	)
  	if err != nil {
  		log.Fatal(err)
  	}

  	// The runner calls the API, runs requested tools, and feeds results back
  	// until Claude produces a final answer.
  	runner := client.Beta.Messages.NewToolRunner(
  		[]anthropic.BetaTool{createCalendarEvent, listCalendarEvents},
  		anthropic.BetaToolRunnerParams{
  			BetaMessageNewParams: anthropic.BetaMessageNewParams{
  				Model:     anthropic.ModelClaudeOpus5_6,
  				MaxTokens: 1024,
  				Messages: []anthropic.BetaMessageParam{
  					anthropic.NewBetaUserMessage(anthropic.NewBetaTextBlock(
  						"Check what I have on Monday, March 30, 2026, then schedule a one-hour planning session that day that avoids any conflicts.",
  					)),
  				},
  			},
  		},
  	)

  	var finalMessage *anthropic.BetaMessage
  	for message, err := range runner.All(ctx) {
  		if err != nil {
  			log.Fatal(err)
  		}
  		finalMessage = message
  	}

  	for _, block := range finalMessage.Content {
  		if block.Type == "text" {
  			fmt.Println(block.Text)
  		}
  	}
  }
  ```

  ```java Java
  // Ring 5: The tool runner SDK abstraction.

  import com.anthropic.client.AnthropicClient;
  import com.anthropic.client.okhttp.AnthropicOkHttpClient;
  import com.anthropic.helpers.BetaToolRunner;
  import com.anthropic.models.beta.messages.BetaMessage;
  import com.anthropic.models.beta.messages.MessageCreateParams;
  import com.anthropic.models.messages.Model;
  import com.fasterxml.jackson.annotation.JsonClassDescription;
  import com.fasterxml.jackson.annotation.JsonPropertyDescription;
  import io.swagger.v3.oas.annotations.media.Schema;
  import java.util.List;
  import java.util.Optional;
  import java.util.function.Supplier;

  // Define each tool as a class: the fields describe the input schema, and the
  // get() method holds the implementation. Throwing an exception sends the
  // message back to Claude as a tool result with is_error set.
  @JsonClassDescription("Create a calendar event with attendees and optional recurrence.")
  static class CreateCalendarEvent implements Supplier<String> {
      @JsonPropertyDescription("Event title")
      public String title;

      @JsonPropertyDescription("Start time in ISO 8601 format")
      public String start;

      @JsonPropertyDescription("End time in ISO 8601 format")
      public String end;

      @JsonPropertyDescription("Email addresses to invite")
      public List<String> attendees;

      // The schema marks every field as required. Optional lets Claude send null.
      @JsonPropertyDescription("Optional recurrence rule")
      public Optional<Recurrence> recurrence;

      @Override
      public String get() {
          if (attendees != null && attendees.size() > 10) {
              throw new IllegalArgumentException("Too many attendees (max 10)");
          }
          return "{\"event_id\": \"evt_123\", \"status\": \"created\", \"title\": \"" + title + "\"}";
      }
  }

  static class Recurrence {
      // allowableValues becomes the field's enum in the schema.
      @JsonPropertyDescription("How often the event repeats")
      @Schema(allowableValues = {"daily", "weekly", "monthly"})
      public String frequency;

      @JsonPropertyDescription("Number of occurrences")
      public int count;
  }

  @JsonClassDescription("List all calendar events on a given date.")
  static class ListCalendarEvents implements Supplier<String> {
      @JsonPropertyDescription("Date in YYYY-MM-DD format")
      public String date;

      @Override
      public String get() {
          return "{\"events\": [{\"title\": \"Existing meeting\", \"start\": \"14:00\", \"end\": \"15:00\"}]}";
      }
  }

  void main() {
      AnthropicClient client = AnthropicOkHttpClient.fromEnv();

      // The runner calls the API, runs requested tools, and feeds results back
      // until Claude produces a final answer.
      BetaToolRunner runner = client.beta()
          .messages()
          .toolRunner(MessageCreateParams.builder()
              .model(Model.CLAUDE_OPUS_5_6)
              .maxTokens(1024)
              .addUserMessage("Check what I have on Monday, March 30, 2026, then schedule a one-hour planning session that day that avoids any conflicts.")
              .addTool(CreateCalendarEvent.class)
              .addTool(ListCalendarEvents.class)
              .build());

      BetaMessage finalMessage = null;
      for (BetaMessage message : runner) {
          finalMessage = message;
      }

      finalMessage.content().stream()
          .flatMap(block -> block.text().stream())
          .forEach(textBlock -> IO.println(textBlock.text()));
  }
  ```

  ```php PHP
  <?php

  // Ring 5: The tool runner SDK abstraction.

  require 'vendor/autoload.php';

  use Anthropic\Client;
  use Anthropic\Lib\Tools\BetaRunnableTool;
  use Anthropic\Messages\Model;

  $client = new Client();

  // Define each tool as a runnable tool: the definition carries the JSON Schema
  // and the run closure holds the implementation. Throwing an exception sends the
  // message back to Claude as a tool result with is_error set.
  $createCalendarEvent = new BetaRunnableTool(
      definition: [
          'name' => 'create_calendar_event',
          'description' => 'Create a calendar event with attendees and optional recurrence.',
          'input_schema' => [
              'type' => 'object',
              'properties' => [
                  'title' => ['type' => 'string', 'description' => 'Event title'],
                  'start' => ['type' => 'string', 'description' => 'Start time in ISO 8601 format'],
                  'end' => ['type' => 'string', 'description' => 'End time in ISO 8601 format'],
                  'attendees' => [
                      'type' => 'array',
                      'items' => ['type' => 'string'],
                      'description' => 'Email addresses to invite',
                  ],
                  'recurrence' => [
                      'type' => 'object',
                      'properties' => [
                          'frequency' => ['enum' => ['daily', 'weekly', 'monthly']],
                          'count' => ['type' => 'integer', 'minimum' => 1],
                      ],
                  ],
              ],
              'required' => ['title', 'start', 'end'],
          ],
      ],
      run: function (array $input): string {
          if (count($input['attendees'] ?? []) > 10) {
              throw new \InvalidArgumentException('Too many attendees (max 10)');
          }

          return json_encode([
              'event_id' => 'evt_123',
              'status' => 'created',
              'title' => $input['title'],
          ]);
      },
  );

  $listCalendarEvents = new BetaRunnableTool(
      definition: [
          'name' => 'list_calendar_events',
          'description' => 'List all calendar events on a given date.',
          'input_schema' => [
              'type' => 'object',
              'properties' => [
                  'date' => ['type' => 'string', 'description' => 'Date in YYYY-MM-DD format'],
              ],
              'required' => ['date'],
          ],
      ],
      run: fn (array $input): string => json_encode([
          'events' => [['title' => 'Existing meeting', 'start' => '14:00', 'end' => '15:00']],
      ]),
  );

  // The runner calls the API, runs requested tools, and feeds results back
  // until Claude produces a final answer.
  $runner = $client->beta->messages->toolRunner(
      maxTokens: 1024,
      messages: [
          [
              'role' => 'user',
              'content' => 'Check what I have on Monday, March 30, 2026, then schedule a one-hour planning session that day that avoids any conflicts.',
          ],
      ],
      model: Model::CLAUDE_OPUS_5_6,
      tools: [$createCalendarEvent, $listCalendarEvents],
  );

  $finalMessage = null;
  foreach ($runner as $message) {
      $finalMessage = $message;
  }

  foreach ($finalMessage->content as $block) {
      if ($block->type === 'text') {
          echo $block->text, "\n";
      }
  }
  ```

  ```ruby Ruby
  # Ring 5: The tool runner SDK abstraction.

  require "anthropic"
  require "json"

  client = Anthropic::Client.new

  # Define each tool as a class: a typed input model describes the schema, and
  # the call method holds the implementation. Raising an error sends the message
  # back to Claude as a tool result with is_error set.
  class RecurrenceInput < Anthropic::BaseModel
    optional :frequency, Anthropic::InputSchema::EnumOf["daily", "weekly", "monthly"],
             doc: "How often the event repeats"
    optional :count, Integer, doc: "Number of occurrences"
  end

  class CreateCalendarEventInput < Anthropic::BaseModel
    required :title, String, doc: "Event title"
    required :start, String, doc: "Start time in ISO 8601 format"
    required :end, String, doc: "End time in ISO 8601 format"
    optional :attendees, Anthropic::InputSchema::ArrayOf[String], doc: "Email addresses to invite"
    optional :recurrence, RecurrenceInput, doc: "Optional recurrence rule"
  end

  class CreateCalendarEvent < Anthropic::BaseTool
    doc "Create a calendar event with attendees and optional recurrence."
    input_schema CreateCalendarEventInput

    def call(input)
      raise ArgumentError, "Too many attendees (max 10)" if input.attendees && input.attendees.length > 10
      JSON.generate({event_id: "evt_123", status: "created", title: input.title})
    end
  end

  class ListCalendarEventsInput < Anthropic::BaseModel
    required :date, String, doc: "Date in YYYY-MM-DD format"
  end

  class ListCalendarEvents < Anthropic::BaseTool
    doc "List all calendar events on a given date."
    input_schema ListCalendarEventsInput

    def call(input)
      JSON.generate({events: [{title: "Existing meeting", start: "14:00", end: "15:00"}]})
    end
  end

  # The runner calls the API, runs requested tools, and feeds results back
  # until Claude produces a final answer.
  runner = client.beta.messages.tool_runner(
    model: Anthropic::Model::CLAUDE_OPUS_5_6,
    max_tokens: 1024,
    tools: [CreateCalendarEvent.new, ListCalendarEvents.new],
    messages: [
      {
        role: "user",
        content: "Check what I have on Monday, March 30, 2026, then schedule a one-hour planning session that day that avoids any conflicts."
      }
    ]
  )

  final_message = nil
  runner.each_message { |message| final_message = message }

  final_message.content.each do |block|
    puts block.text if block.type == :text
  end
  ```

  <CodeGroupItem language="Rust">
    The Rust SDK doesn't have a tool runner. Use the loop from [Ring 4: Error handling](https://platform.claude.com/docs/en/agents-and-tools/tool-use/build-a-tool-using-agent#ring-4-error-handling) instead.
  </CodeGroupItem>
</CodeGroup>

**What to expect**

```text Output wrap
I checked your calendar for Monday, March 30 and found an existing meeting from 2pm to 3pm. I've scheduled the planning session for 10am to 11am to avoid the conflict.
```

The outcome matches Ring 3, although the exact wording can vary between runs. The difference is in the code: roughly half the lines, no manual loop, and a schema that lives next to the implementation.

## What you built

You started with a single hardcoded tool call, built it into a production-shaped agent that handles multiple tools, parallel calls, and errors, and then collapsed the loop into the tool runner. Along the way you saw the core pieces of the tool-use protocol: `tool_use` blocks, `tool_result` blocks, `tool_use_id` matching, `stop_reason` checking, and `is_error` signaling.
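
If you keep a hand-written loop, `tool_use_id` matching is easy to check before each request. This minimal sketch assumes the history is a list of plain dictionaries; `unanswered_tool_calls` and the sample IDs are hypothetical. It reports any `tool_use` block that has no matching `tool_result` in the next message.

```python
def unanswered_tool_calls(messages):
    """Hypothetical check: IDs of tool_use blocks not answered in the next message."""
    missing = []
    for index, message in enumerate(messages):
        if message["role"] != "assistant" or isinstance(message["content"], str):
            continue
        call_ids = [b["id"] for b in message["content"] if b["type"] == "tool_use"]

        # Only the message directly after the calls is searched for results.
        reply = messages[index + 1]["content"] if index + 1 < len(messages) else []
        if isinstance(reply, str):
            reply = []
        answered = {b["tool_use_id"] for b in reply if b["type"] == "tool_result"}

        missing.extend(call_id for call_id in call_ids if call_id not in answered)
    return missing


# Sample history with placeholder IDs: two parallel calls, one result.
history = [
    {"role": "user", "content": "Check my calendar, then schedule a session."},
    {
        "role": "assistant",
        "content": [
            {"type": "tool_use", "id": "toolu_1", "name": "list_calendar_events", "input": {}},
            {"type": "tool_use", "id": "toolu_2", "name": "create_calendar_event", "input": {}},
        ],
    },
    {
        "role": "user",
        "content": [{"type": "tool_result", "tool_use_id": "toolu_1", "content": "[]"}],
    },
]

print(unanswered_tool_calls(history))  # ['toolu_2']
```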

## Next steps

<CardGroup>
  <Card href="https://platform.claude.com/docs/en/agents-and-tools/tool-use/define-tools" title="Define tools">
    Schema specification and best practices.
  </Card>

  <Card href="https://platform.claude.com/docs/en/agents-and-tools/tool-use/tool-runner" title="Tool runner">
    The full SDK abstraction reference.
  </Card>

  <Card href="https://platform.claude.com/docs/en/agents-and-tools/tool-use/troubleshooting-tool-use" title="Troubleshooting">
    Fix common tool-use errors.
  </Card>
</CardGroup>