---
title: Web fetch tool
url: https://platform.claude.com/docs/en/agents-and-tools/tool-use/web-fetch-tool
description: Fetch and read content from specific URLs to augment Claude's context with live web content.
featureMetadata:
  status: stable
  zdr:
    eligibility: eligible
    note: 'Restrictions apply to [Covered Models](https://platform.claude.com/docs/en/manage-claude/api-and-data-retention#model-specific-data-retention-requirements). `web_fetch_20260209` and later versions are not eligible for Legacy ZDR or EFS ZDR by default because they use dynamic filtering. To turn off dynamic filtering, set `"allowed_callers": ["direct"]` on the tool. Fetched web content is returned in the API response. Website publishers might retain request data (such as fetched URLs and request metadata) according to their own policies.'
  supportedModels:
    - claude-fable-5-2
    - claude-mythos-5-2
    - claude-fable-5-1
    - claude-mythos-5-1
    - claude-fable-5
    - claude-mythos-5
    - claude-mythos-preview
    - claude-opus-5-6
    - claude-opus-5-5
    - claude-opus-5
    - claude-sonnet-5-6
    - claude-sonnet-5-5
    - claude-sonnet-5
    - claude-haiku-5-5
    - claude-haiku-4-5-20251001
    - claude-opus-4-8
    - claude-opus-4-7
    - claude-opus-4-6
    - claude-sonnet-4-6
    - claude-opus-4-5-20251101
  supportedPlatforms:
    Claude API: stable
    Claude Platform on AWS: stable
    Claude Models on Google Cloud (Anthropic managed): stable
    Microsoft Foundry:
      availability: stable
      note: "Deployments hosted on Azure support only `web_fetch_20250910`: no dynamic filtering, response inclusion or cache bypass."
---

**API support**: Usage differs by product.

* **Messages API**: Add a `web_fetch` tool to the request’s `tools`.
* **Managed Agents**: On by default in the agent toolset, without `max_uses`, `citations` or `cache_control`.

The web fetch tool lets Claude retrieve the full content of specified webpages and PDF documents.

The latest web fetch tool version (`web_fetch_20260318`) supports **dynamic filtering**: Claude can write and run code to filter fetched content before it reaches the context window, keeping only relevant information and discarding the rest. This reduces token consumption while maintaining response quality. Dynamic filtering is available with Claude 4.6 and later models and [Claude Mythos Preview](https://anthropic.com/glasswing). `web_fetch_20260318` also adds [response inclusion](https://platform.claude.com/docs/en/agents-and-tools/tool-use/web-fetch-tool#response-inclusion) control for agentic workflows. The earlier versions are also available:

* `web_fetch_20260309`: Dynamic filtering and [cache bypass](https://platform.claude.com/docs/en/agents-and-tools/tool-use/web-fetch-tool#cache-bypass)
* `web_fetch_20260209`: Dynamic filtering only
* `web_fetch_20250910`: Basic fetch

Web fetch (with and without dynamic filtering) is available on the Claude API, [Claude Platform on AWS](https://platform.claude.com/docs/en/build-with-claude/claude-platform-on-aws), [Claude Models on Google Cloud (Anthropic managed)](https://platform.claude.com/docs/en/build-with-claude/claude-models-on-google-cloud/anthropic-managed), and [Microsoft Foundry](https://platform.claude.com/docs/en/build-with-claude/claude-in-microsoft-foundry). On Microsoft Foundry, deployments [hosted on Azure](https://platform.claude.com/docs/en/build-with-claude/claude-in-microsoft-foundry#additional-features-not-supported-when-hosted-on-azure) support only the basic web fetch tool (`web_fetch_20250910`, without dynamic filtering). Deployments hosted on Anthropic support all versions.

<Note>
  For [Claude Mythos Preview](https://anthropic.com/glasswing), web fetch is available on the Claude API and Microsoft Foundry.
</Note>

<Note>
  Use the [feedback form](https://forms.gle/NhWcgmkcvPCMmPE86) to comment on the quality of the model responses, the API itself, or the documentation.
</Note>

For Zero Data Retention eligibility and the `allowed_callers` workaround, see [Server tools](https://platform.claude.com/docs/en/agents-and-tools/tool-use/server-tools#zdr-and-allowed-callers).
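
As a minimal sketch of that workaround, this tool definition keeps a newer tool version but allows only direct calls, which turns off dynamic filtering. The variable name `direct_only_fetch` is hypothetical.

```python
# `direct_only_fetch` is a hypothetical name used only for this example.
direct_only_fetch = {
    "type": "web_fetch_20260318",
    "name": "web_fetch",
    # Allow only direct calls from Claude, which turns off dynamic filtering.
    "allowed_callers": ["direct"],
}
```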

<Warning>
  Enabling the web fetch tool in environments where Claude processes untrusted input alongside sensitive data poses data exfiltration risks. Use this tool only in trusted environments or when handling non-sensitive data.

  To minimize exfiltration risks, Claude cannot fetch URLs that appear only in its own output. Claude can only fetch URLs that have previously appeared in the conversation: URLs in user messages, URLs in client-side tool results, and URLs from previous web search or web fetch results (see [URL validation](https://platform.claude.com/docs/en/agents-and-tools/tool-use/web-fetch-tool#url-validation)). Claude also cannot fetch a URL that appears to contain a credential, such as an API key or a password, unless that credential appears in the system prompt or in the text of a user message.

  These restrictions reduce the risk but do not eliminate it, so weigh the residual risk carefully before using this tool.

  If data exfiltration is a concern, consider:

  * Disabling the web fetch tool entirely
  * Using the [`max_uses`](https://platform.claude.com/docs/en/agents-and-tools/tool-use/web-fetch-tool#max-uses) parameter to limit the number of fetches in a turn
  * Using the `allowed_domains` parameter to restrict to known safe domains
  * Using the `url_sources` parameter to stop client-side tool results from counting as a source (see [URL sources](https://platform.claude.com/docs/en/agents-and-tools/tool-use/web-fetch-tool#url-sources))

  With [Resumable Messages](https://platform.claude.com/docs/en/build-with-claude/resumption), which are in beta, a turn that you resume with a resumption token can exceed [`max_uses`](https://platform.claude.com/docs/en/agents-and-tools/tool-use/web-fetch-tool#max-uses).
</Warning>
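
One way to combine the `max_uses`, `allowed_domains`, and `url_sources` mitigations from the warning is a single restricted tool definition. In this sketch, the variable name, the limit of 3, and the domain are placeholder assumptions to replace with values that fit your application.

```python
# `restricted_fetch`, the limit, and the domain are placeholder assumptions.
restricted_fetch = {
    "type": "web_fetch_20250910",
    "name": "web_fetch",
    # Cap the number of fetches in a turn.
    "max_uses": 3,
    # Fetch only from domains you trust.
    "allowed_domains": ["docs.example.com"],
    # Do not count URLs in client-side tool results as a source.
    "url_sources": {"client_tool_results": {"type": "none"}},
}
```

These settings narrow the exfiltration paths but do not remove them. Leaving the tool out of the request remains the strictest option.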

For model support, see the [Tool reference](https://platform.claude.com/docs/en/agents-and-tools/tool-use/tool-reference).

## How web fetch works

Web fetch is a [server tool](https://platform.claude.com/docs/en/agents-and-tools/tool-use/server-tools): the API fetches the content during the request and inserts the results into the conversation. You don’t run anything or return a `tool_result`. The exception is when Claude calls web fetch and one of your client tools in the same group of parallel tool calls: the API returns the response with `stop_reason: "tool_use"` before that fetch has run, then runs the fetch when you send back the client `tool_result` blocks. See [Mixing server tools and client tools in one turn](https://platform.claude.com/docs/en/agents-and-tools/tool-use/server-tools#mixing-server-tools-and-client-tools-in-one-turn).
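
The following sketch shows one way to handle that exception: answer only the client `tool_use` blocks and send the pending `server_tool_use` block back unchanged. It assumes the response is a plain dictionary parsed from JSON. The helper `build_follow_up`, the `run_client_tool` callback, the `lookup_order` tool, and the block IDs are hypothetical.

```python
from typing import Callable, Optional


def build_follow_up(
    messages: list[dict],
    response: dict,
    run_client_tool: Callable[[str, dict], str],
) -> Optional[list[dict]]:
    """Hypothetical helper: return the next request's messages, or None."""
    if response["stop_reason"] != "tool_use":
        return None

    # Answer only client tool calls; the API runs the pending fetch itself.
    results = [
        {
            "type": "tool_result",
            "tool_use_id": block["id"],
            "content": run_client_tool(block["name"], block["input"]),
        }
        for block in response["content"]
        if block["type"] == "tool_use"
    ]
    return messages + [
        # Return the assistant content as is, including server_tool_use blocks.
        {"role": "assistant", "content": response["content"]},
        {"role": "user", "content": results},
    ]


# Hypothetical response that mixes a web fetch with a client tool call.
response = {
    "stop_reason": "tool_use",
    "content": [
        {
            "type": "server_tool_use",
            "id": "srvtoolu_1",
            "name": "web_fetch",
            "input": {"url": "https://example.com/article"},
        },
        {"type": "tool_use", "id": "toolu_1", "name": "lookup_order", "input": {}},
    ],
}
follow_up = build_follow_up([], response, lambda name, args: "shipped")
```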

When you add the web fetch tool to your API request:

1. Claude determines when to fetch content based on the prompt and available URLs.
2. The API retrieves the full text content from the specified URL.
3. For PDFs, the API returns the content as base64-encoded data and processes it like a directly attached PDF document.
4. Claude analyzes the fetched content and provides a response with optional citations.

<Note>
  The web fetch tool does not currently support websites that render their content dynamically with JavaScript. For pages that need a real browser (JavaScript rendering, clicking, or filling forms), consider the [browser use tool](https://platform.claude.com/docs/en/agents-and-tools/tool-use/browser-use-tool), a client tool where your application drives the browser and returns page text or screenshots to Claude as tool results.
</Note>

### When Claude fetches

Claude fetches when the request points at a specific page or document:

* A URL is provided in the conversation (or a previous tool result)
* The user names a specific resource (a particular article, README, pricing page, or documentation section) without a URL, and the [web search tool](https://platform.claude.com/docs/en/agents-and-tools/tool-use/web-search-tool) is also enabled so Claude can locate it first (see [Combined search and fetch](https://platform.claude.com/docs/en/agents-and-tools/tool-use/web-fetch-tool#combined-search-and-fetch))

Claude does **not** fetch for general-knowledge or open-ended questions that don’t reference a specific page. “Summarize this article: `<url>`” triggers a fetch. “What are best practices for REST API design?” is answered directly.
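
To check whether a prompt triggered a fetch, you can look for `server_tool_use` blocks named `web_fetch` in the response content. This sketch assumes the content is a list of plain dictionaries, and the helper name `fetched_urls` is hypothetical.

```python
def fetched_urls(content: list[dict]) -> list[str]:
    """Hypothetical helper: list the URLs Claude asked web fetch to retrieve."""
    return [
        block["input"]["url"]
        for block in content
        if block["type"] == "server_tool_use" and block["name"] == "web_fetch"
    ]


# Illustrative content for a prompt that names a specific page.
with_fetch = [
    {
        "type": "server_tool_use",
        "id": "srvtoolu_1",
        "name": "web_fetch",
        "input": {"url": "https://example.com/article"},
    }
]
# Illustrative content for a general question answered directly.
without_fetch = [{"type": "text", "text": "Use nouns for resource paths."}]

print(fetched_urls(with_fetch))  # ['https://example.com/article']
print(fetched_urls(without_fetch))  # []
```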

### Dynamic filtering

Fetching full webpages and PDFs can quickly consume tokens, especially when you need only a small part of a large document. With `web_fetch_20260209` or later, Claude can write and run code to filter the fetched content before loading it into context.

Dynamic filtering is particularly useful for:

* Extracting specific sections from long documents
* Processing structured data from webpages
* Filtering relevant information from PDFs
* Reducing token costs when working with large documents

<Note>
  Dynamic filtering runs on the [code execution tool](https://platform.claude.com/docs/en/agents-and-tools/tool-use/code-execution-tool), which the API enables automatically for the request. You don’t need to add the code execution tool to the `tools` array.
</Note>

To enable dynamic filtering, use `web_fetch_20260209` or any later version. The following examples use `web_fetch_20260318`:

<CodeGroup>
  ```bash cURL
  curl https://api.anthropic.com/v1/messages \
    -H "x-api-key: $ANTHROPIC_API_KEY" \
    -H "anthropic-version: 2026-10-21" \
    -H "content-type: application/json" \
    -d '{
      "model": "claude-opus-5-6",
      "max_tokens": 4096,
      "messages": [
        {
          "role": "user",
          "content": "Fetch the content at https://example.com/research-paper and extract the key findings."
        }
      ],
      "tools": [{
        "type": "web_fetch_20260318",
        "name": "web_fetch"
      }]
    }'
  ```

  ```bash CLI
  ant messages create \
    --model claude-opus-5-6 \
    --max-tokens 4096 \
    --message '{role: user, content: "Fetch the content at https://example.com/research-paper and extract the key findings."}' \
    --tool '{type: web_fetch_20260318, name: web_fetch}'
  ```

  ```python Python
  import anthropic

  client = anthropic.Anthropic()

  response = client.messages.create(
      model="claude-opus-5-6",
      max_tokens=4096,
      messages=[
          {
              "role": "user",
              "content": "Fetch the content at https://example.com/research-paper and extract the key findings.",
          }
      ],
      tools=[{"type": "web_fetch_20260318", "name": "web_fetch"}],
  )
  print(response)
  ```

  ```typescript TypeScript
  import Anthropic from "@anthropic-ai/sdk";

  const client = new Anthropic();

  const response = await client.messages.create({
    model: "claude-opus-5-6",
    max_tokens: 4096,
    messages: [
      {
        role: "user",
        content:
          "Fetch the content at https://example.com/research-paper and extract the key findings."
      }
    ],
    tools: [{ type: "web_fetch_20260318", name: "web_fetch" }]
  });

  console.log(response);
  ```

  ```csharp C#
  using System;
  using Anthropic;
  using Anthropic.Models.Messages;

  AnthropicClient client = new();

  var parameters = new MessageCreateParams
  {
      Model = Model.ClaudeOpus5_6,
      MaxTokens = 4096,
      Messages = [new UserMessageParam { Content = "Fetch the content at https://example.com/research-paper and extract the key findings." }],
      Tools = [new ToolUnion(new WebFetchTool20260318())]
  };

  var message = await client.Messages.Create(parameters);
  Console.WriteLine(message);
  ```

  ```go Go
  package main

  import (
  	"context"
  	"fmt"
  	"log"

  	"github.com/anthropics/anthropic-sdk-go/v2"
  )

  func main() {
  	client := anthropic.NewClient()

  	response, err := client.Messages.New(context.TODO(), anthropic.MessageNewParams{
  		Model:     anthropic.ModelClaudeOpus5_6,
  		MaxTokens: 4096,
  		Messages: []anthropic.MessageParam{
  			anthropic.NewUserMessage(anthropic.NewTextBlock("Fetch the content at https://example.com/research-paper and extract the key findings.")),
  		},
  		Tools: []anthropic.ToolUnionParam{
  			{OfWebFetchTool20260318: &anthropic.WebFetchTool20260318Param{}},
  		},
  	})
  	if err != nil {
  		log.Fatal(err)
  	}
  	fmt.Println(response.RawJSON())
  }
  ```

  ```java Java
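  import com.anthropic.client.AnthropicClient;
  import com.anthropic.client.okhttp.AnthropicOkHttpClient;
  import com.anthropic.models.messages.Message;
  import com.anthropic.models.messages.MessageCreateParams;
  import com.anthropic.models.messages.Model;
  import com.anthropic.models.messages.WebFetchTool20260318;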

  void main() {
      AnthropicClient client = AnthropicOkHttpClient.fromEnv();

      MessageCreateParams params = MessageCreateParams.builder()
          .model(Model.CLAUDE_OPUS_5_6)
          .maxTokens(4096L)
          .addUserMessage("Fetch the content at https://example.com/research-paper and extract the key findings.")
          .addTool(WebFetchTool20260318.builder().build())
          .build();

      Message response = client.messages().create(params);
      IO.println(response);
  }
  ```

  ```php PHP
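  <?php

  require_once __DIR__ . '/vendor/autoload.php';

  use Anthropic\Client;
  use Anthropic\Messages\Model;

  $client = new Client();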

  $message = $client->messages->create(
      maxTokens: 4096,
      messages: [
          ['role' => 'user', 'content' => 'Fetch the content at https://example.com/research-paper and extract the key findings.']
      ],
      model: Model::CLAUDE_OPUS_5_6,
      tools: [[
          'type' => 'web_fetch_20260318',
          'name' => 'web_fetch',
      ]],
  );
  echo $message;
  ```

  ```ruby Ruby
  require "anthropic"

  client = Anthropic::Client.new

  message = client.messages.create(
    model: Anthropic::Model::CLAUDE_OPUS_5_6,
    max_tokens: 4096,
    messages: [
      { role: "user", content: "Fetch the content at https://example.com/research-paper and extract the key findings." }
    ],
    tools: [{
      type: "web_fetch_20260318",
      name: "web_fetch"
    }]
  )
  puts message
  ```

  ```rust Rust
  let client = Client::from_env()?;

  let question = MessageParam::user(
      "Fetch the content at https://example.com/research-paper and extract the key findings.",
  );
  let params = MessageCreateParams::builder()
      .model(Model::ClaudeOpus5_6)
      .max_tokens(4096)
      .messages([question])
      .add_tool(WebFetchTool20260318::new())
      .build();
  let response = client.messages().create(params).await?;
  println!("{response:#?}");
  ```
</CodeGroup>

## How to use web fetch

<Note>
  An organization admin can turn off web fetch for your organization on the [**Capabilities**](https://platform.claude.com/settings/capabilities) page of the Claude Console. With web fetch off, a Messages API request that includes the tool fails with a 400 `invalid_request_error` that says web fetch is not enabled. With web fetch on, the admin can also set allowed or blocked domains for web fetch on the same page. For how those lists apply to a request, see [Domain filtering](https://platform.claude.com/docs/en/agents-and-tools/tool-use/server-tools#domain-filtering).
</Note>
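
If your application should keep working when an admin turns web fetch off, you can detect that error and retry without the tool. This sketch assumes the error body has an `error` object with `type` and `message` fields, and that the message contains the phrases "web fetch" and "not enabled". The exact wording is an assumption, and both helper names are hypothetical.

```python
def web_fetch_disabled(status: int, body: dict) -> bool:
    """Hypothetical helper: guess whether web fetch is off for the organization."""
    error = body.get("error", {})
    message = error.get("message", "").lower()
    # Assumption: the message mentions "web fetch" and "not enabled".
    return (
        status == 400
        and error.get("type") == "invalid_request_error"
        and "web fetch" in message
        and "not enabled" in message
    )


def without_web_fetch(request: dict) -> dict:
    """Hypothetical helper: copy the request without the web fetch tool."""
    tools = [t for t in request.get("tools", []) if t.get("name") != "web_fetch"]
    stripped = {key: value for key, value in request.items() if key != "tools"}
    # Omit the key entirely when no other tools remain.
    if tools:
        stripped["tools"] = tools
    return stripped
```

Matching on message text is fragile, so confirm the wording against a real error from your organization before relying on it.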

For how your organization’s web fetch settings apply in Claude Managed Agents sessions, see [Restrict web search and web fetch domains](https://platform.claude.com/docs/en/managed-agents/tools-web-restrictions).

Provide the web fetch tool in your API request:

<CodeGroup>
  ```bash cURL
  curl https://api.anthropic.com/v1/messages \
    -H "x-api-key: $ANTHROPIC_API_KEY" \
    -H "anthropic-version: 2026-10-21" \
    -H "content-type: application/json" \
    -d '{
      "model": "claude-opus-5-6",
      "max_tokens": 4096,
      "messages": [
        {
          "role": "user",
          "content": "Please analyze the content at https://example.com/article"
        }
      ],
      "tools": [{
        "type": "web_fetch_20250910",
        "name": "web_fetch",
        "max_uses": 5
      }]
    }'
  ```

  ```bash CLI
  ant messages create \
    --model claude-opus-5-6 \
    --max-tokens 4096 \
    --message '{role: user, content: "Please analyze the content at https://example.com/article"}' \
    --tool '{type: web_fetch_20250910, name: web_fetch, max_uses: 5}'
  ```

  ```python Python
  import anthropic

  client = anthropic.Anthropic()

  response = client.messages.create(
      model="claude-opus-5-6",
      max_tokens=4096,
      messages=[
          {
              "role": "user",
              "content": "Please analyze the content at https://example.com/article",
          }
      ],
      tools=[{"type": "web_fetch_20250910", "name": "web_fetch", "max_uses": 5}],
  )
  print(response)
  ```

  ```typescript TypeScript
  import Anthropic from "@anthropic-ai/sdk";

  const client = new Anthropic();

  const response = await client.messages.create({
    model: "claude-opus-5-6",
    max_tokens: 4096,
    messages: [
      {
        role: "user",
        content: "Please analyze the content at https://example.com/article"
      }
    ],
    tools: [
      {
        type: "web_fetch_20250910",
        name: "web_fetch",
        max_uses: 5
      }
    ]
  });

  console.log(response);
  ```

  ```csharp C#
  using System;
  using Anthropic;
  using Anthropic.Models.Messages;

  AnthropicClient client = new();

  var parameters = new MessageCreateParams
  {
      Model = Model.ClaudeOpus5_6,
      MaxTokens = 4096,
      Messages = [new UserMessageParam { Content = "Please analyze the content at https://example.com/article" }],
      Tools = [new ToolUnion(new WebFetchTool20250910() { MaxUses = 5 })]
  };

  var message = await client.Messages.Create(parameters);
  Console.WriteLine(message);
  ```

  ```go Go
  package main

  import (
  	"context"
  	"fmt"
  	"log"

  	"github.com/anthropics/anthropic-sdk-go/v2"
  )

  func main() {
  	client := anthropic.NewClient()

  	response, err := client.Messages.New(context.TODO(), anthropic.MessageNewParams{
  		Model:     anthropic.ModelClaudeOpus5_6,
  		MaxTokens: 4096,
  		Messages: []anthropic.MessageParam{
  			anthropic.NewUserMessage(anthropic.NewTextBlock("Please analyze the content at https://example.com/article")),
  		},
  		Tools: []anthropic.ToolUnionParam{
  			{OfWebFetchTool20250910: &anthropic.WebFetchTool20250910Param{
  				MaxUses: anthropic.Int(5),
  			}},
  		},
  	})
  	if err != nil {
  		log.Fatal(err)
  	}
  	fmt.Println(response.RawJSON())
  }
  ```

  ```java Java
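  import com.anthropic.client.AnthropicClient;
  import com.anthropic.client.okhttp.AnthropicOkHttpClient;
  import com.anthropic.models.messages.Message;
  import com.anthropic.models.messages.MessageCreateParams;
  import com.anthropic.models.messages.Model;
  import com.anthropic.models.messages.WebFetchTool20250910;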

  void main() {
      AnthropicClient client = AnthropicOkHttpClient.fromEnv();

      MessageCreateParams params = MessageCreateParams.builder()
          .model(Model.CLAUDE_OPUS_5_6)
          .maxTokens(4096L)
          .addUserMessage("Please analyze the content at https://example.com/article")
          .addTool(WebFetchTool20250910.builder()
              .maxUses(5L)
              .build())
          .build();

      Message response = client.messages().create(params);
      IO.println(response);
  }
  ```

  ```php PHP
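  <?php

  require_once __DIR__ . '/vendor/autoload.php';

  use Anthropic\Client;
  use Anthropic\Messages\Model;

  $client = new Client();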

  $message = $client->messages->create(
      maxTokens: 4096,
      messages: [
          ['role' => 'user', 'content' => 'Please analyze the content at https://example.com/article']
      ],
      model: Model::CLAUDE_OPUS_5_6,
      tools: [[
          'type' => 'web_fetch_20250910',
          'name' => 'web_fetch',
          'max_uses' => 5,
      ]],
  );
  echo $message;
  ```

  ```ruby Ruby
  require "anthropic"

  client = Anthropic::Client.new

  message = client.messages.create(
    model: Anthropic::Model::CLAUDE_OPUS_5_6,
    max_tokens: 4096,
    messages: [
      { role: "user", content: "Please analyze the content at https://example.com/article" }
    ],
    tools: [{
      type: "web_fetch_20250910",
      name: "web_fetch",
      max_uses: 5
    }]
  )
  puts message
  ```

  ```rust Rust
  let client = Client::from_env()?;

  let question = MessageParam::user("Please analyze the content at https://example.com/article");
  let params = MessageCreateParams::builder()
      .model(Model::ClaudeOpus5_6)
      .max_tokens(4096)
      .messages([question])
      .add_tool(WebFetchTool20250910::new().max_uses(5))
      .build();
  let response = client.messages().create(params).await?;
  println!("{response:#?}");
  ```
</CodeGroup>

## Tool definition

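The web fetch tool supports the following parameters. This listing shows both domain filters for reference, but a request can set `allowed_domains` or `blocked_domains`, not both: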

```json JSON
{
  "type": "web_fetch_20250910",
  "name": "web_fetch",

  // Optional: Limit the number of fetches
  "max_uses": 10,

  // Optional: Only fetch from these domains
  "allowed_domains": ["example.com", "docs.example.com"],

  // Optional: Never fetch from these domains (cannot be combined with allowed_domains)
  "blocked_domains": ["private.example.com"],

  // Optional: Don't fetch URLs that appear only in client-side tool results
  "url_sources": {
    "client_tool_results": { "type": "none" }
  },

  // Optional: Enable citations for fetched content
  "citations": {
    "enabled": true
  },

  // Optional: Maximum content length in tokens
  "max_content_tokens": 100000
}
```

Later tool versions add two more optional parameters: `use_cache` requires `web_fetch_20260309` or later (see [Cache bypass](https://platform.claude.com/docs/en/agents-and-tools/tool-use/web-fetch-tool#cache-bypass)), and `response_inclusion` requires `web_fetch_20260318` or later (see [Response inclusion](https://platform.claude.com/docs/en/agents-and-tools/tool-use/web-fetch-tool#response-inclusion)).
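
Because the version suffix is a date, a small client-side check can catch these two version requirements and the domain filter conflict before you send a request. This is a sketch, not a full validator, and `check_web_fetch_tool` is a hypothetical helper.

```python
# Earliest tool version (as a YYYYMMDD number) that accepts each parameter.
MIN_VERSION = {"use_cache": 20260309, "response_inclusion": 20260318}


def check_web_fetch_tool(tool: dict) -> list[str]:
    """Hypothetical helper: list problems found in a web fetch tool definition."""
    # "web_fetch_20260209" -> 20260209
    version = int(tool["type"].rsplit("_", 1)[1])
    problems = [
        f"{param} requires web_fetch_{minimum} or later"
        for param, minimum in MIN_VERSION.items()
        if param in tool and version < minimum
    ]
    if "allowed_domains" in tool and "blocked_domains" in tool:
        problems.append("allowed_domains and blocked_domains cannot be combined")
    return problems


tool = {"type": "web_fetch_20260209", "name": "web_fetch", "use_cache": False}
print(check_web_fetch_tool(tool))
# ['use_cache requires web_fetch_20260309 or later']
```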

### Max uses

The `max_uses` parameter limits the number of web fetches in a single turn. Failed fetches count against the limit. If Claude calls web fetch directly more times than allowed, the `web_fetch_tool_result` is an error with the `max_uses_exceeded` error code. If Claude calls web fetch from code execution more times than allowed, the code execution run ends with an error. There is no default limit.

A turn can span several requests. A request continues a turn when it resumes after [`pause_turn`](https://platform.claude.com/docs/en/agents-and-tools/tool-use/server-tools#the-server-side-loop-and-pause-turn) or when its last message contains only `tool_result` blocks. Fetches from earlier requests in that turn count against the limit, unless Claude ran them from code execution through [dynamic filtering](https://platform.claude.com/docs/en/agents-and-tools/tool-use/web-fetch-tool#dynamic-filtering).
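
The two continuation conditions can be sketched as a predicate over the request you are about to send. The helper name `continues_turn` is hypothetical, and the sketch assumes you resume a paused turn by sending the paused assistant content back as the last message.

```python
from typing import Optional


def continues_turn(previous_stop_reason: Optional[str], messages: list[dict]) -> bool:
    """Hypothetical helper: True if this request continues the previous turn."""
    last = messages[-1]
    # Assumption: resuming after pause_turn leaves the assistant message last.
    if previous_stop_reason == "pause_turn" and last["role"] == "assistant":
        return True
    # Otherwise, the last message must contain only tool_result blocks.
    content = last["content"]
    return (
        isinstance(content, list)
        and len(content) > 0
        and all(block["type"] == "tool_result" for block in content)
    )


tool_reply = {
    "role": "user",
    "content": [{"type": "tool_result", "tool_use_id": "toolu_1", "content": "ok"}],
}
new_question = {"role": "user", "content": "Now summarize a different page."}

print(continues_turn("tool_use", [tool_reply]))  # True
print(continues_turn("end_turn", [new_question]))  # False
```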

If you resume a turn with a resumption token, `max_uses` applies to each request rather than to the whole turn, so the turn can make more than `max_uses` calls in total. Resumable Messages are in beta; see [Controlling spend](https://platform.claude.com/docs/en/build-with-claude/resumption-pricing#controlling-spend) in Resumable Messages pricing.
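
To keep a per-turn cap in that case, one option is to total the `web_fetch_requests` usage counter yourself and resume only if another full request still fits your budget. The helper names and `turn_budget` are hypothetical.

```python
def fetches_used(responses: list[dict]) -> int:
    """Hypothetical helper: total the fetches reported so far in this turn."""
    # Add up usage across the requests of the turn.
    return sum(
        (r["usage"].get("server_tool_use") or {}).get("web_fetch_requests", 0)
        for r in responses
    )


def can_resume(responses: list[dict], max_uses: int, turn_budget: int) -> bool:
    """Hypothetical helper: resume only if the worst case stays within budget."""
    # The next request can make up to max_uses more fetches.
    return fetches_used(responses) + max_uses <= turn_budget


responses = [
    {"usage": {"server_tool_use": {"web_fetch_requests": 5}}},
    {"usage": {"server_tool_use": {"web_fetch_requests": 3}}},
]
print(can_resume(responses, max_uses=5, turn_budget=15))  # True (8 + 5 <= 15)
print(can_resume(responses, max_uses=5, turn_budget=10))  # False (8 + 5 > 10)
```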

### Domain filtering

For domain filtering with `allowed_domains` and `blocked_domains`, see [Server tools](https://platform.claude.com/docs/en/agents-and-tools/tool-use/server-tools#domain-filtering).

On [Claude Managed Agents](https://platform.claude.com/docs/en/managed-agents/overview), set these fields on the `web_fetch` entry of the agent toolset; see [Restrict web search and web fetch domains](https://platform.claude.com/docs/en/managed-agents/tools-web-restrictions).

### Content limits

The `max_content_tokens` parameter limits the amount of content included in the context. If the fetched content exceeds this limit, the tool truncates it. This helps control token usage when fetching large documents. The limit is approximate: the actual number of input tokens used can vary by a small amount. The limit applies to text content, not to binary content such as PDFs.

If a fetched PDF would make the request exceed the [PDF page or size limits](https://platform.claude.com/docs/en/build-with-claude/pdf-support#check-pdf-requirements), the `web_fetch_tool_result` is an error with the `content_too_large` error code. PDFs and images already in the conversation count toward those limits, so removing them can let the fetch succeed.
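
As a sketch of that recovery step, the following hypothetical `drop_attachments` helper replaces attached images and PDFs with a short text placeholder before you retry. It matches base64-encoded PDFs, which are `document` blocks whose source has the `application/pdf` media type, and it does not touch PDFs sent with a `url` or `file` source or PDFs nested inside earlier fetch results.

```python
def is_attachment(block: dict) -> bool:
    """Hypothetical helper: True for image blocks and base64 PDF document blocks."""
    if block["type"] == "image":
        return True
    # Base64 PDF documents declare their media type on the source.
    return (
        block["type"] == "document"
        and block.get("source", {}).get("media_type") == "application/pdf"
    )


def drop_attachments(messages: list[dict]) -> list[dict]:
    """Hypothetical helper: copy messages with attachments replaced by text."""
    trimmed = []
    for message in messages:
        content = message["content"]
        if isinstance(content, list):
            # A placeholder keeps the message from becoming empty.
            content = [
                {"type": "text", "text": "[attachment removed]"}
                if is_attachment(block)
                else block
                for block in content
            ]
        trimmed.append({**message, "content": content})
    return trimmed
```

Removed attachments are no longer visible to Claude, so drop only the ones the task no longer needs.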

A fetch can also return content that isn’t text, HTML, or PDF, such as a ZIP file. If the API estimates that this content won’t fit in the remaining [context window](https://platform.claude.com/docs/en/build-with-claude/context-windows), the result can be a `content_too_large` error. This check doesn’t apply to fetches from [dynamic filtering](https://platform.claude.com/docs/en/agents-and-tools/tool-use/web-fetch-tool#dynamic-filtering).

On Claude Managed Agents, the `web_fetch` entry of the agent toolset also accepts `max_content_tokens`; see the [web tool settings](https://platform.claude.com/docs/en/managed-agents/tools-web-restrictions#settings).

### Cache bypass

<Note>
  Requires `web_fetch_20260309` or later (including `web_fetch_20260318`).
</Note>

The `use_cache` parameter controls whether the tool can return cached content. The default is `true`. Set `"use_cache": false` to bypass the cache and fetch fresh content. Bypassing the cache increases latency, so disable caching only when the user explicitly requests fresh content or when you fetch rapidly changing sources.

```json
{
  "tools": [
    {
      "type": "web_fetch_20260309",
      "name": "web_fetch",
      "use_cache": false
    }
  ]
}
```

### Response inclusion

<Note>
  Requires `web_fetch_20260318` or later.
</Note>

The `response_inclusion` parameter controls how fetch result blocks appear in the API response when a completed [code execution](https://platform.claude.com/docs/en/agents-and-tools/tool-use/code-execution-tool) call in the same response consumed the result. The default is `"full"`. For agentic workflows that don’t need the raw page content, set `"response_inclusion": "excluded"` to drop those nested `server_tool_use` and result block pairs from the response entirely. Token usage is unaffected, because Claude reads the code’s output rather than these blocks. The API always returns full results for direct calls and for code execution calls that paused before completing, so that you can send them back in the next request.

```json
{
  "tools": [
    {
      "type": "web_fetch_20260318",
      "name": "web_fetch",
      "response_inclusion": "excluded"
    }
  ]
}
```

### Citations

Unlike web search, where citations are always enabled, citations are optional for web fetch and disabled by default. Set `"citations": {"enabled": true}` to allow Claude to cite specific passages from fetched documents.

<Note>
  When displaying API outputs directly to end users, include citations to the original source. If you modify API outputs before displaying them to end users, including by reprocessing them or combining them with your own material, display citations as appropriate based on consultation with your legal team.
</Note>

## Response

Here’s an example response structure:

```json Output
{
  "role": "assistant",
  "content": [
    // 1. Claude's decision to fetch
    {
      "type": "text",
      "text": "I'll fetch the content from the article to analyze it."
    },
    // 2. The fetch request
    {
      "type": "server_tool_use",
      "id": "srvtoolu_01234567890abcdef",
      "name": "web_fetch",
      "input": {
        "url": "https://example.com/article"
      }
    },
    // 3. Fetch results
    {
      "type": "web_fetch_tool_result",
      "tool_use_id": "srvtoolu_01234567890abcdef",
      "content": {
        "type": "web_fetch_result",
        "url": "https://example.com/article",
        "content": {
          "type": "document",
          "source": {
            "type": "text",
            "media_type": "text/plain",
            "data": "Full text content of the article..."
          },
          "title": "Article Title",
          "citations": { "enabled": true }
        },
        "retrieved_at": "2025-08-25T10:30:00Z"
      }
    },
    // 4. Claude's analysis with citations (if enabled)
    {
      "text": "Based on the article, ",
      "type": "text"
    },
    {
      "text": "the main argument presented is that artificial intelligence will transform healthcare",
      "type": "text",
      "citations": [
        {
          "type": "char_location",
          "document_index": 0,
          "document_title": "Article Title",
          "start_char_index": 1234,
          "end_char_index": 1456,
          "cited_text": "Artificial intelligence is poised to revolutionize healthcare delivery..."
        }
      ]
    }
  ],
  "id": "msg_a930390d3a",
  "usage": {
    "input_tokens": 25039,
    "output_tokens": 931,
    "server_tool_use": {
      "web_fetch_requests": 1
    }
  },
  "stop_reason": "end_turn"
}
```
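
To show cited answers to users, you can join the text blocks and link each citation back to the fetched URL. This minimal sketch matches citations to fetch results by document title, which assumes titles are present and unique. The helper `render_with_citations` is hypothetical.

```python
def render_with_citations(content: list[dict]) -> str:
    """Hypothetical helper: join text blocks and append numbered sources."""
    # Assumption: a document title identifies one fetched URL.
    urls = {}
    for block in content:
        if block["type"] != "web_fetch_tool_result":
            continue
        result = block["content"]
        if result["type"] == "web_fetch_result" and result["content"].get("title"):
            urls[result["content"]["title"]] = result["url"]

    parts, sources = [], []
    for block in content:
        if block["type"] != "text":
            continue
        parts.append(block["text"])
        markers = []
        for citation in block.get("citations") or []:
            title = citation.get("document_title")
            # Fall back to the title when no fetched URL matches it.
            source = urls.get(title) or title or "untitled document"
            if source not in sources:
                sources.append(source)
            marker = f" [{sources.index(source) + 1}]"
            if marker not in markers:
                markers.append(marker)
        parts.extend(markers)

    text = "".join(parts)
    if not sources:
        return text
    notes = "\n".join(f"[{i}] {s}" for i, s in enumerate(sources, start=1))
    return f"{text}\n\n{notes}"
```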

### Fetch results

Fetch results include:

* `url`: The URL that was fetched
* `content`: A document block containing the fetched content
* `retrieved_at`: Timestamp when the content was retrieved

<Note>
  The web fetch tool caches results to improve performance and reduce redundant requests, so the returned content might not reflect the latest version available at the URL. Cache behavior is managed automatically and might change over time to optimize for different content types and usage patterns. To fetch fresh content, set `"use_cache": false` (see [Cache bypass](https://platform.claude.com/docs/en/agents-and-tools/tool-use/web-fetch-tool#cache-bypass)).
</Note>

For PDF documents, content is returned as base64-encoded data:

```json Output
{
  "type": "web_fetch_tool_result",
  "tool_use_id": "srvtoolu_02",
  "content": {
    "type": "web_fetch_result",
    "url": "https://example.com/paper.pdf",
    "content": {
      "type": "document",
      "source": {
        "type": "base64",
        "media_type": "application/pdf",
        "data": "JVBERi0xLjQKJcOkw7zDtsOfCjIgMCBvYmo..."
      },
      "citations": { "enabled": true }
    },
    "retrieved_at": "2025-08-25T10:30:02Z"
  }
}
```
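
If your application stores fetched content, it needs to handle both source shapes: plain text and base64-encoded PDF data. This sketch assumes the block is a successful result rather than an error. The helper `read_fetched_document` and the shortened sample data are hypothetical.

```python
import base64
from typing import Union


def read_fetched_document(block: dict) -> tuple[str, Union[str, bytes]]:
    """Hypothetical helper: return the URL and its text or decoded bytes."""
    result = block["content"]  # Assumed to be a web_fetch_result, not an error.
    source = result["content"]["source"]
    if source["type"] == "base64":
        # PDFs arrive base64-encoded; decode them to raw bytes.
        return result["url"], base64.b64decode(source["data"])
    return result["url"], source["data"]


# Shortened sample data: only the PDF header is encoded.
pdf_block = {
    "type": "web_fetch_tool_result",
    "content": {
        "type": "web_fetch_result",
        "url": "https://example.com/paper.pdf",
        "content": {
            "type": "document",
            "source": {
                "type": "base64",
                "media_type": "application/pdf",
                "data": "JVBERi0xLjQ=",
            },
        },
    },
}
print(read_fetched_document(pdf_block))
# ('https://example.com/paper.pdf', b'%PDF-1.4')
```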

### Errors

When the web fetch tool encounters an error, the Claude API returns a 200 (success) response with the error represented in the response body. Claude receives the error result and continues the turn. For example:

```json Output
{
  "type": "web_fetch_tool_result",
  "tool_use_id": "srvtoolu_a93jad",
  "content": {
    "type": "web_fetch_tool_result_error",
    "error_code": "url_not_accessible"
  }
}
```

These are the possible error codes:

* `invalid_tool_input`: Invalid tool input, such as a malformed URL or a non-HTTP(S) scheme
* `url_too_long`: URL exceeds maximum length (250 characters)
* `url_not_allowed`: URL blocked by domain filtering rules (including your organization’s settings) or by Anthropic-side restrictions, such as private addresses, `robots.txt`, and URLs that appear to contain a credential you did not provide
* `url_not_in_prior_context`: URL did not appear earlier in the conversation, or appeared only in sources that `url_sources` excludes (see [URL validation](https://platform.claude.com/docs/en/agents-and-tools/tool-use/web-fetch-tool#url-validation))
* `url_not_accessible`: Failed to fetch content (HTTP error)
* `too_many_requests`: Rate limit exceeded
* `unsupported_content_type`: Content type not supported (text, HTML, and PDF are supported, and this set can expand without notice, so don’t rely on this error to block other types)
* `content_too_large`: Fetched PDF would make the request exceed the PDF page or size limits, or content that isn’t text, HTML, or PDF doesn’t fit in the context window (see [Content limits](https://platform.claude.com/docs/en/agents-and-tools/tool-use/web-fetch-tool#content-limits))
* `max_uses_exceeded`: Maximum web fetch tool uses exceeded
* `unavailable`: An internal error occurred
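
Because these errors arrive inside a 200 response, checking the HTTP status alone won’t reveal them. The following sketch scans the content blocks for failed fetches. The helper `fetch_errors` is hypothetical, and the choice of which codes might be temporary is an assumption, not an API guarantee.

```python
# Assumption: these codes can describe temporary conditions worth retrying.
POSSIBLY_TRANSIENT = {"too_many_requests", "unavailable", "url_not_accessible"}


def fetch_errors(content: list[dict]) -> list[dict]:
    """Hypothetical helper: collect failed fetches from a response's content."""
    errors = []
    for block in content:
        if block["type"] != "web_fetch_tool_result":
            continue
        result = block["content"]
        if result["type"] == "web_fetch_tool_result_error":
            code = result["error_code"]
            errors.append(
                {
                    "tool_use_id": block["tool_use_id"],
                    "error_code": code,
                    # Codes outside the set, including unknown ones, are not retried.
                    "retry": code in POSSIBLY_TRANSIENT,
                }
            )
    return errors
```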

## URL validation

For security reasons, the web fetch tool can fetch only URLs that have previously appeared in the conversation context. The allowed sources are:

* URLs in user messages
* URLs in client-side tool results
* URLs from previous web search or web fetch results

The tool cannot fetch URLs that appear only in Claude’s own output or only in the system prompt. To make a URL from the system prompt fetchable, also include it in a user message. Results of other server-side tools, such as [code execution](https://platform.claude.com/docs/en/agents-and-tools/tool-use/code-execution-tool), the [MCP connector](https://platform.claude.com/docs/en/agents-and-tools/mcp-connector), or [tool search](https://platform.claude.com/docs/en/agents-and-tools/tool-use/tool-search-tool), are not an allowed source either. By default, client-side tool results are an allowed source even when they echo text that Claude produced (for example, a command that prints its input, or an error message that quotes it).
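
As a minimal sketch of the system prompt case, this request body repeats the URL in the user message so that it counts as an allowed source. The URL, the prompt wording, and the `build_request` helper are hypothetical.

```python
# Hypothetical URL used only for this example.
GUIDE_URL = "https://docs.example.com/guide"


def build_request(question: str) -> dict:
    """Hypothetical helper: build a request in which GUIDE_URL is fetchable."""
    return {
        "model": "claude-opus-5-6",
        "max_tokens": 4096,
        # A URL that appears only here cannot be fetched.
        "system": f"Answer questions using the guide at {GUIDE_URL}.",
        "messages": [
            # Repeating the URL in the user message makes it fetchable.
            {"role": "user", "content": f"{question}\n\nReference: {GUIDE_URL}"}
        ],
        "tools": [{"type": "web_fetch_20250910", "name": "web_fetch"}],
    }
```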

The tool also refuses a URL that appears to contain a credential, such as an API key or a password, unless that credential appears in the system prompt or in the text of a user message. A credential that appears only in a tool result does not count. The result is a `url_not_allowed` error. To fetch such a URL, include it in a user message.

### URL sources

<Note>
  Works with `web_fetch_20250910`, `web_fetch_20260209`, `web_fetch_20260309`, and `web_fetch_20260318`.
</Note>

The optional `url_sources` parameter lets you turn off any of the three allowed sources, or limit tool results to certain tools. It has one key for each source, and every key defaults to `{"type": "all"}`:

* `user_input`: URLs in user messages. Its `type` is `"all"` or `"none"`.
* `client_tool_results`: URLs in client-side tool results. Its `type` is `"all"`, `"none"`, or an `"only"` or `"except"` filter that names tools, as in the following example.
* `server_tool_results`: URLs from previous web search or web fetch results. It takes the same values, and its filters name `web_search` or `web_fetch`.

For example, a tool that runs code Claude wrote returns whatever that code prints, including any URL Claude put in it. To stop that tool’s results from counting as a source, name it in an `"except"` filter:

```json
{
  "tools": [
    {
      "type": "web_fetch_20260318",
      "name": "web_fetch",
      "url_sources": {
        "client_tool_results": {
          "type": "except",
          "tools": [{ "type": "tool_reference", "name": "run_code" }]
        }
      }
    },
    {
      "name": "run_code",
      "description": "Run Python code and return its output",
      "input_schema": {
        "type": "object",
        "properties": { "code": { "type": "string" } },
        "required": ["code"]
      }
    }
  ]
}
```

A filter lists tools as `tool_reference` objects. Each name must match a tool in the request’s `tools` array: a client tool for `client_tool_results`, or a server tool for `server_tool_results`. Otherwise, the request fails with an error. Under `"except"`, a tool you add to `tools` later counts as a source. Under `"only"`, it doesn’t.
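
To catch a mismatched name before the request fails, you could check the filters locally. This is a minimal sketch: `unmatched_filter_names` is a hypothetical helper, and it recognizes only custom client tools, which have an `input_schema`, not Anthropic-defined client tools such as `bash`.

```python
def unmatched_filter_names(tools):
    """Hypothetical helper: list filter names that match no suitable tool."""
    # Custom client tools are the ones that define an input_schema.
    client = {tool["name"] for tool in tools if "input_schema" in tool}
    # Server tool filters name web_search or web_fetch.
    server = {tool["name"] for tool in tools} & {"web_search", "web_fetch"}
    valid = {"client_tool_results": client, "server_tool_results": server}

    unmatched = []
    for tool in tools:
        for key, rule in tool.get("url_sources", {}).items():
            for ref in rule.get("tools", []):
                if ref["name"] not in valid.get(key, set()):
                    unmatched.append(ref["name"])
    return unmatched


tools = [
    {
        "type": "web_fetch_20260318",
        "name": "web_fetch",
        "url_sources": {
            "client_tool_results": {
                "type": "except",
                # Deliberate typo: the client tool is named run_code.
                "tools": [{"type": "tool_reference", "name": "runcode"}],
            }
        },
    },
    {"name": "run_code", "input_schema": {"type": "object"}},
]
print(unmatched_filter_names(tools))  # ['runcode']
```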

Client-side tools other than `run_code` can also return text Claude wrote, for example in an error message that quotes it. To exclude all client-side tool results, set `client_tool_results` to `{"type": "none"}`.
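
A stricter setup might look like the following sketch, which ignores every client-side tool result and accepts server-side URLs only from web search. It assumes an `"only"` filter takes the same `tools` list as the `"except"` filter shown earlier.

```python
tools = [
    {"type": "web_search_20250305", "name": "web_search"},
    {
        "type": "web_fetch_20260318",
        "name": "web_fetch",
        "url_sources": {
            # user_input is omitted, so it keeps its default of {"type": "all"}.
            "client_tool_results": {"type": "none"},
            # Assumption: "only" uses the same tools list shape as "except".
            "server_tool_results": {
                "type": "only",
                "tools": [{"type": "tool_reference", "name": "web_search"}],
            },
        },
    },
]
```

With this configuration, a link found only inside a previously fetched page would not count as a source.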

If a URL appeared only in sources that `url_sources` excludes, fetching it returns the `url_not_in_prior_context` error.
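
The source rules in this section can be modeled in a few lines. This sketch illustrates the described behavior and is not the server’s implementation; `counts_as_source`, `is_fetchable`, and the `lookup_docs` tool name are hypothetical.

```python
def counts_as_source(url_sources, key, tool_name=None):
    """Hypothetical model: does one appearance of a URL pass its filter?"""
    rule = url_sources.get(key, {"type": "all"})  # every key defaults to "all"
    names = {ref["name"] for ref in rule.get("tools", [])}
    if rule["type"] == "only":
        return tool_name in names
    if rule["type"] == "except":
        return tool_name not in names
    return rule["type"] == "all"


def is_fetchable(url_sources, appearances):
    """Hypothetical model: one allowed (key, tool_name) appearance is enough."""
    return any(counts_as_source(url_sources, key, name) for key, name in appearances)


url_sources = {
    "client_tool_results": {
        "type": "except",
        "tools": [{"type": "tool_reference", "name": "run_code"}],
    }
}
print(is_fetchable(url_sources, [("client_tool_results", "run_code")]))  # False
# lookup_docs is a hypothetical client tool that the filter does not name.
print(is_fetchable(url_sources, [("client_tool_results", "lookup_docs")]))  # True
```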

## Combined search and fetch

When both the web search and web fetch tools are enabled, and the user names a specific page or document without providing a URL (for example, “read the README from the anthropics/anthropic-sdk-python repository”), Claude uses web search to locate it, then fetches the result. The following example asks for a search and an analysis in one request:

<CodeGroup>
  ```bash cURL
  curl https://api.anthropic.com/v1/messages \
    -H "x-api-key: $ANTHROPIC_API_KEY" \
    -H "anthropic-version: 2026-10-21" \
    -H "content-type: application/json" \
    -d '{
      "model": "claude-opus-5-6",
      "max_tokens": 4096,
      "messages": [
        {
          "role": "user",
          "content": "Find recent articles about quantum computing and analyze the most relevant one in detail"
        }
      ],
      "tools": [
        {
          "type": "web_search_20250305",
          "name": "web_search",
          "max_uses": 3
        },
        {
          "type": "web_fetch_20250910",
          "name": "web_fetch",
          "max_uses": 5,
          "citations": {"enabled": true}
        }
      ]
    }'
  ```

  ```bash CLI
  ant messages create <<'YAML'
  model: claude-opus-5-6
  max_tokens: 4096
  messages:
    - role: user
      content: >-
        Find recent articles about quantum computing
        and analyze the most relevant one in detail
  tools:
    - type: web_search_20250305
      name: web_search
      max_uses: 3
    - type: web_fetch_20250910
      name: web_fetch
      max_uses: 5
      citations:
        enabled: true
  YAML
  ```

  ```python Python
  import anthropic

  # Reads the API key from the ANTHROPIC_API_KEY environment variable
  client = anthropic.Anthropic()

  response = client.messages.create(
      model="claude-opus-5-6",
      max_tokens=4096,
      messages=[
          {
              "role": "user",
              "content": "Find recent articles about quantum computing and analyze the most relevant one in detail",
          }
      ],
      tools=[
          {"type": "web_search_20250305", "name": "web_search", "max_uses": 3},
          {
              "type": "web_fetch_20250910",
              "name": "web_fetch",
              "max_uses": 5,
              "citations": {"enabled": True},
          },
      ],
  )
  print(response)
  ```

  ```typescript TypeScript
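  import Anthropic from "@anthropic-ai/sdk";

  // Reads the API key from the ANTHROPIC_API_KEY environment variable
  const client = new Anthropic();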

  const response = await client.messages.create({
    model: "claude-opus-5-6",
    max_tokens: 4096,
    messages: [
      {
        role: "user",
        content:
          "Find recent articles about quantum computing and analyze the most relevant one in detail"
      }
    ],
    tools: [
      { type: "web_search_20250305", name: "web_search", max_uses: 3 },
      {
        type: "web_fetch_20250910",
        name: "web_fetch",
        max_uses: 5,
        citations: { enabled: true }
      }
    ]
  });

  console.log(response);
  ```

  ```csharp C#
  using System;
  using Anthropic;
  using Anthropic.Models.Messages;

  AnthropicClient client = new();

  var parameters = new MessageCreateParams
  {
      Model = Model.ClaudeOpus5_6,
      MaxTokens = 4096,
      Messages = [new UserMessageParam { Content = "Find recent articles about quantum computing and analyze the most relevant one in detail" }],
      Tools = [
          new ToolUnion(new WebSearchTool20250305() { MaxUses = 3 }),
          new ToolUnion(new WebFetchTool20250910() { MaxUses = 5, Citations = new() { Enabled = true } })
      ]
  };

  var message = await client.Messages.Create(parameters);
  Console.WriteLine(message);
  ```

  ```go Go
  package main

  import (
  	"context"
  	"fmt"
  	"log"

  	"github.com/anthropics/anthropic-sdk-go/v2"
  )

  func main() {
  	client := anthropic.NewClient()

  	response, err := client.Messages.New(context.TODO(), anthropic.MessageNewParams{
  		Model:     anthropic.ModelClaudeOpus5_6,
  		MaxTokens: 4096,
  		Messages: []anthropic.MessageParam{
  			anthropic.NewUserMessage(anthropic.NewTextBlock("Find recent articles about quantum computing and analyze the most relevant one in detail")),
  		},
  		Tools: []anthropic.ToolUnionParam{
  			{OfWebSearchTool20250305: &anthropic.WebSearchTool20250305Param{
  				MaxUses: anthropic.Int(3),
  			}},
  			{OfWebFetchTool20250910: &anthropic.WebFetchTool20250910Param{
  				MaxUses:   anthropic.Int(5),
  				Citations: anthropic.CitationsConfigParam{Enabled: anthropic.Bool(true)},
  			}},
  		},
  	})
  	if err != nil {
  		log.Fatal(err)
  	}
  	fmt.Println(response.RawJSON())
  }
  ```

  ```java Java
  import com.anthropic.models.messages.CitationsConfigParam;
  // ...
  import com.anthropic.models.messages.WebFetchTool20250910;
  import com.anthropic.models.messages.WebSearchTool20250305;

  void main() {
      AnthropicClient client = AnthropicOkHttpClient.fromEnv();

      MessageCreateParams params = MessageCreateParams.builder()
          .model(Model.CLAUDE_OPUS_5_6)
          .maxTokens(4096L)
          .addUserMessage("Find recent articles about quantum computing and analyze the most relevant one in detail")
          .addTool(WebSearchTool20250305.builder()
              .maxUses(3L)
              .build())
          .addTool(WebFetchTool20250910.builder()
              .maxUses(5L)
              .citations(CitationsConfigParam.builder()
                  .enabled(true)
                  .build())
              .build())
          .build();

      Message response = client.messages().create(params);
      IO.println(response);
  }
  ```

  ```php PHP
  <?php

  use Anthropic\Client;
  use Anthropic\Messages\Model;

  $client = new Client();

  $message = $client->messages->create(
      maxTokens: 4096,
      messages: [
          ['role' => 'user', 'content' => 'Find recent articles about quantum computing and analyze the most relevant one in detail']
      ],
      model: Model::CLAUDE_OPUS_5_6,
      tools: [
          [
              'type' => 'web_search_20250305',
              'name' => 'web_search',
              'max_uses' => 3,
          ],
          [
              'type' => 'web_fetch_20250910',
              'name' => 'web_fetch',
              'max_uses' => 5,
              'citations' => ['enabled' => true],
          ],
      ],
  );
  echo $message;
  ```

  ```ruby Ruby
  require "anthropic"

  client = Anthropic::Client.new

  message = client.messages.create(
    model: Anthropic::Model::CLAUDE_OPUS_5_6,
    max_tokens: 4096,
    messages: [
      { role: "user", content: "Find recent articles about quantum computing and analyze the most relevant one in detail" }
    ],
    tools: [
      {
        type: "web_search_20250305",
        name: "web_search",
        max_uses: 3
      },
      {
        type: "web_fetch_20250910",
        name: "web_fetch",
        max_uses: 5,
        citations: { enabled: true }
      }
    ]
  )
  puts message
  ```

  ```rust Rust
  let client = Client::from_env()?;

  let web_search = WebSearchTool20250305::new().max_uses(3);
  let web_fetch = WebFetchTool20250910::new()
      .max_uses(5)
      .citations(CitationsConfigParam::new().enabled(true));

  let question = MessageParam::user(
      "Find recent articles about quantum computing and analyze the most relevant one in detail",
  );
  let params = MessageCreateParams::builder()
      .model(Model::ClaudeOpus5_6)
      .max_tokens(4096)
      .messages([question])
      .add_tool(web_search)
      .add_tool(web_fetch)
      .build();
  let response = client.messages().create(params).await?;
  println!("{response:#?}");
  ```
</CodeGroup>

In this workflow, Claude:

1. Uses web search to find relevant articles.
2. Selects the most promising results.
3. Uses web fetch to retrieve full content.
4. Provides detailed analysis with citations.
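
To see which searches and fetches happened in such a workflow, you can walk the response’s content blocks. This minimal sketch works on plain dictionaries. It assumes a `web_search` call keeps its search text in `input["query"]`; `summarize_tool_use` and the sample blocks are hypothetical.

```python
def summarize_tool_use(content):
    """Hypothetical helper: return (search queries, successfully fetched URLs)."""
    queries, fetched = [], []
    for block in content:
        if block["type"] == "server_tool_use" and block["name"] == "web_search":
            # Assumption: the search text is stored in input["query"].
            queries.append(block["input"]["query"])
        elif block["type"] == "web_fetch_tool_result":
            result = block["content"]
            # Skip anything that is not a successful fetch result.
            if result["type"] == "web_fetch_result":
                fetched.append(result["url"])
    return queries, fetched


# Hypothetical, abbreviated content blocks.
content = [
    {"type": "server_tool_use", "name": "web_search", "input": {"query": "quantum computing"}},
    {
        "type": "web_fetch_tool_result",
        "content": {"type": "web_fetch_result", "url": "https://example.com/article"},
    },
    {"type": "text", "text": "Analysis"},
]
queries, fetched = summarize_tool_use(content)
```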

## Prompt caching

To cache tool definitions across turns, see [Tool use with prompt caching](https://platform.claude.com/docs/en/agents-and-tools/tool-use/tool-use-with-prompt-caching).
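
As a minimal sketch, assuming a `cache_control` breakpoint on the last tool definition caches the tool list up to that point, the following hypothetical helper marks the final tool without modifying the original list.

```python
def with_tool_cache(tools):
    """Hypothetical helper: copy the list and add a breakpoint to the last tool."""
    # Assumption: a breakpoint on the last tool covers the definitions before it.
    last = {**tools[-1], "cache_control": {"type": "ephemeral"}}
    return [*tools[:-1], last]


tools = [
    {"type": "web_search_20250305", "name": "web_search"},
    {"type": "web_fetch_20250910", "name": "web_fetch"},
]
cached_tools = with_tool_cache(tools)
```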

## Streaming

With streaming enabled, fetch events arrive as part of the stream, which pauses while the content is retrieved:

```sse Output
event: message_start
data: {"type": "message_start", "message": {"id": "msg_abc123", "type": "message"}}

event: content_block_start
data: {"type": "content_block_start", "index": 0, "content_block": {"type": "text", "text": ""}}

// Claude's decision to fetch

event: content_block_start
data: {"type": "content_block_start", "index": 1, "content_block": {"type": "server_tool_use", "id": "srvtoolu_xyz789", "name": "web_fetch"}}

// Fetch URL streamed
event: content_block_delta
data: {"type": "content_block_delta", "index": 1, "delta": {"type": "input_json_delta", "partial_json": "{\"url\":\"https://example.com/article\"}"}}

// Pause while fetch runs

// Fetch results streamed
event: content_block_start
data: {"type": "content_block_start", "index": 2, "content_block": {"type": "web_fetch_tool_result", "tool_use_id": "srvtoolu_xyz789", "content": {"type": "web_fetch_result", "url": "https://example.com/article", "content": {"type": "document", "source": {"type": "text", "media_type": "text/plain", "data": "Article content..."}}}}}

// Claude's response continues...
```
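
The fetch URL arrives as `partial_json` text, which might be split across several deltas. The following minimal sketch buffers those fragments by block `index` and parses them at the end. It assumes each `data:` payload is already decoded into a dictionary; `collect_fetch_urls` and the two-part split are hypothetical.

```python
import json


def collect_fetch_urls(events):
    """Hypothetical helper: rebuild the URL of each streamed web_fetch call."""
    buffers = {}  # block index -> list of partial_json fragments
    for event in events:
        if event["type"] == "content_block_start":
            block = event["content_block"]
            if block["type"] == "server_tool_use" and block["name"] == "web_fetch":
                buffers[event["index"]] = []
        elif event["type"] == "content_block_delta" and event["index"] in buffers:
            if event["delta"]["type"] == "input_json_delta":
                buffers[event["index"]].append(event["delta"]["partial_json"])
    # Fragments form valid JSON only after they are joined; skip empty buffers.
    joined = ("".join(parts) for parts in buffers.values())
    return [json.loads(text)["url"] for text in joined if text]


def delta(fragment):
    """Build a sample input_json_delta event for block index 1."""
    return {
        "type": "content_block_delta",
        "index": 1,
        "delta": {"type": "input_json_delta", "partial_json": fragment},
    }


# Assumption: the input is split into two fragments for illustration.
events = [
    {
        "type": "content_block_start",
        "index": 1,
        "content_block": {"type": "server_tool_use", "name": "web_fetch"},
    },
    delta('{"url":"https://exam'),
    delta('ple.com/article"}'),
]
print(collect_fetch_urls(events))  # ['https://example.com/article']
```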

## Batch requests

You can include the web fetch tool in the [Message Batches API](https://platform.claude.com/docs/en/build-with-claude/batch-processing). Web fetch tool calls through the Message Batches API are priced the same as those in regular Messages API requests.
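
A minimal sketch of a batch payload, assuming each batch entry pairs a `custom_id` with ordinary Messages API `params`. The `build_batch` helper, the ID scheme, and the URLs are hypothetical. Each URL goes in its own user message so that it passes URL validation.

```python
def build_batch(urls):
    """Hypothetical helper: one summarization request per URL."""
    return [
        {
            # Assumption: entries take the form {"custom_id": ..., "params": ...}.
            "custom_id": f"fetch-{position}",
            "params": {
                "model": "claude-opus-5-6",
                "max_tokens": 4096,
                "messages": [{"role": "user", "content": f"Summarize {url}"}],
                "tools": [
                    {"type": "web_fetch_20250910", "name": "web_fetch", "max_uses": 1}
                ],
            },
        }
        for position, url in enumerate(urls)
    ]


# Hypothetical URLs.
batch = build_batch(["https://example.com/a", "https://example.com/b"])
```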

## Usage and pricing

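Web fetch usage has **no additional charges** beyond standard token costs. The response’s `usage` object reports the number of fetches in `server_tool_use.web_fetch_requests`: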

```json
{
  "usage": {
    "input_tokens": 25039,
    "output_tokens": 931,
    "cache_read_input_tokens": 0,
    "cache_creation_input_tokens": 0,
    "server_tool_use": {
      "web_fetch_requests": 1
    }
  }
}
```

On the Claude API, you pay only standard token costs for the fetched content that becomes part of your conversation context.
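
To track that cost across a conversation, you could total the `usage` objects from each response. In this minimal sketch, `total_usage` is a hypothetical helper, and it assumes `server_tool_use` might be missing or null when no server tool ran.

```python
def total_usage(usages):
    """Hypothetical helper: sum token counts and fetch counts across responses."""
    totals = {"input_tokens": 0, "output_tokens": 0, "web_fetch_requests": 0}
    for usage in usages:
        totals["input_tokens"] += usage["input_tokens"]
        totals["output_tokens"] += usage["output_tokens"]
        # Assumption: server_tool_use can be absent or None.
        server = usage.get("server_tool_use") or {}
        totals["web_fetch_requests"] += server.get("web_fetch_requests", 0)
    return totals


usages = [
    {"input_tokens": 25039, "output_tokens": 931, "server_tool_use": {"web_fetch_requests": 1}},
    {"input_tokens": 100, "output_tokens": 50},  # hypothetical turn with no fetch
]
totals = total_usage(usages)
```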

To keep an unexpectedly large fetch from consuming too many tokens, set `max_content_tokens` to a limit that fits your use case and budget.

Example token usage for typical content:

* Average webpage (10 kB): \~2,500 tokens
* Large documentation page (100 kB): \~25,000 tokens
* Research paper PDF (500 kB): \~125,000 tokens
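
All three figures work out to about 250 tokens per kB. The sketch below assumes that ratio holds for other content sizes, which is only a rough extrapolation; `estimate_tokens` is a hypothetical helper.

```python
# Assumption: the ratio from the examples (2,500 tokens / 10 kB) scales linearly.
TOKENS_PER_KB = 250


def estimate_tokens(size_kb):
    """Hypothetical helper: rough token estimate for content of a given size."""
    return size_kb * TOKENS_PER_KB


print([estimate_tokens(kb) for kb in (10, 100, 500)])  # [2500, 25000, 125000]
```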

## Next steps

<CardGroup>
  <Card href="https://platform.claude.com/docs/en/agents-and-tools/tool-use/code-execution-tool" title="Code execution tool" icon="code">
    Run Python and Bash code in a sandboxed container to analyze data, generate files, and iterate on solutions.
  </Card>

  <Card href="https://platform.claude.com/docs/en/agents-and-tools/tool-use/server-tools" title="Server tools" icon="cloud">
    Work with tools that Anthropic runs: `server_tool_use` blocks, `pause_turn` continuation, and domain filtering.
  </Card>

  <Card href="https://platform.claude.com/docs/en/agents-and-tools/tool-use/tool-reference" title="Tool reference" icon="book">
    Directory of Anthropic-provided tools and reference for optional tool definition properties.
  </Card>
</CardGroup>

## Availability

The web fetch tool is available on every model and is eligible for zero data retention, subject to the restrictions under Data handling.

### API support

* **[Messages API](https://platform.claude.com/docs/en/build-with-claude/working-with-messages)**: Add a `web_fetch` tool to the request’s `tools`. Settings such as `max_uses`, domain lists, `citations`, and `max_content_tokens` go on that tool.
* **[Managed Agents](https://platform.claude.com/docs/en/managed-agents/overview)**: Part of the agent toolset, and on by default once the toolset is added. Domain lists (with no paths) and `max_content_tokens` go on the toolset’s `web_fetch` entry; `max_uses`, `citations`, and `cache_control` are not available.

#### Claude API, [Claude Platform on AWS](https://platform.claude.com/docs/en/build-with-claude/claude-platform-on-aws), [Claude Models on Google Cloud (Anthropic managed)](https://platform.claude.com/docs/en/build-with-claude/claude-models-on-google-cloud/anthropic-managed)

| API | Status | Models |
| ----- | ----- | ----- |
| [Messages API](https://platform.claude.com/docs/en/build-with-claude/working-with-messages) | Available | [All models](https://platform.claude.com/docs/en/models/overview) |
| [Managed Agents](https://platform.claude.com/docs/en/managed-agents/overview) | Available | All models |

#### [Microsoft Foundry (hosted on Azure)](https://platform.claude.com/docs/en/build-with-claude/claude-in-microsoft-foundry)

| API | Status | Models |
| ----- | ----- | ----- |
| [Messages API](https://platform.claude.com/docs/en/build-with-claude/working-with-messages) | Available<sup>1</sup> | All models |

1. Deployments hosted on Azure support only `web_fetch_20250910`: no dynamic filtering, response inclusion, or cache bypass.

#### [Microsoft Foundry (hosted on Anthropic)](https://platform.claude.com/docs/en/build-with-claude/claude-in-microsoft-foundry)

| API | Status | Models |
| ----- | ----- | ----- |
| [Messages API](https://platform.claude.com/docs/en/build-with-claude/working-with-messages) | Available | All models |

### Data handling

[Data handling overview](https://platform.claude.com/docs/en/manage-claude/api-and-data-retention#feature-eligibility)

| Item | Zero data retention | HIPAA |
| ----- | ----- | ----- |
| Status | Eligible (restrictions apply to [Covered Models](https://platform.claude.com/docs/en/manage-claude/api-and-data-retention#model-specific-data-retention-requirements)) | Not eligible |
| Details | `web_fetch_20260209` and later versions are not eligible for Legacy ZDR or EFS ZDR by default because they use dynamic filtering. To turn off dynamic filtering, set `"allowed_callers": ["direct"]` on the tool. Fetched web content is returned in the API response. Website publishers might retain request data (such as fetched URLs and request metadata) according to their own policies. [Learn more](https://platform.claude.com/docs/en/agents-and-tools/tool-use/server-tools#zdr-and-allowed-callers) | None |
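
As a minimal sketch, the following tool definition turns off dynamic filtering on a newer version. The choice of `web_fetch_20260318` is an assumption for illustration, and your ZDR coverage still depends on the restrictions in the table.

```python
web_fetch_tool = {
    # Assumption: any version from web_fetch_20260209 onward could be used here.
    "type": "web_fetch_20260318",
    "name": "web_fetch",
    # Turns off dynamic filtering.
    "allowed_callers": ["direct"],
}
```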

Applicable endpoints:

* `/v1/messages` with `web_fetch` tool