---
title: Web search tool
url: https://platform.claude.com/docs/en/agents-and-tools/tool-use/web-search-tool
description: Give Claude access to current web content with cited sources, optional dynamic filtering, and domain controls.
featureMetadata:
  status: stable
  zdr:
    eligibility: eligible
    note: 'Restrictions apply to [Covered Models](https://platform.claude.com/docs/en/manage-claude/api-and-data-retention#model-specific-data-retention-requirements). `web_search_20260209` and later versions are not eligible for Legacy ZDR, EFS ZDR, or HIPAA readiness by default because they use dynamic filtering. To turn off dynamic filtering, set `"allowed_callers": ["direct"]` on the tool. Real-time web search results are returned in the API response.'
  supportedModels:
    - claude-fable-5-2
    - claude-mythos-5-2
    - claude-fable-5-1
    - claude-mythos-5-1
    - claude-fable-5
    - claude-mythos-5
    - claude-mythos-preview
    - claude-opus-5-6
    - claude-opus-5-5
    - claude-opus-5
    - claude-sonnet-5-6
    - claude-sonnet-5-5
    - claude-sonnet-5
    - claude-haiku-5-5
    - claude-haiku-4-5-20251001
    - claude-opus-4-8
    - claude-opus-4-7
    - claude-opus-4-6
    - claude-sonnet-4-6
    - claude-opus-4-5-20251101
  supportedPlatforms:
    Claude API: stable
    Claude Platform on AWS: stable
    Claude Models on Google Cloud (Anthropic managed): stable
    Claude Models on Google Cloud (Google managed):
      availability: stable
      note: Only the basic web search tool (`web_search_20250305`), without dynamic filtering.
    Microsoft Foundry:
      availability: stable
      note: Deployments hosted on Azure support only the basic web search tool (`web_search_20250305`), without dynamic filtering.
---

**API support**: Usage differs by product.

* **Messages API**: Add a `web_search` tool to the request’s `tools`. Settings such as `max_uses`, domain lists, and `user_location` go on that tool.
* **Managed Agents**: On by default in the agent toolset, without `max_uses`, `citations`, or `cache_control`.

The web search tool gives Claude direct access to real-time web content, so it can answer questions with information published after its knowledge cutoff. The response includes citations for the search results Claude drew on.

With `web_search_20260209` and later versions, Claude can write and run code that filters the search results before they reach the context window (**dynamic filtering**), keeping only relevant information. Dynamic filtering is available with Claude 4.6 and later models and [Claude Mythos Preview](https://anthropic.com/glasswing).

Three versions of the web search tool are available:

* `web_search_20250305`: basic web search
* `web_search_20260209`: adds [dynamic filtering](https://platform.claude.com/docs/en/agents-and-tools/tool-use/web-search-tool#dynamic-filtering)
* `web_search_20260318`: adds [response inclusion](https://platform.claude.com/docs/en/agents-and-tools/tool-use/web-search-tool#response-inclusion) control for agentic workflows

The examples on this page use `web_search_20250305` for basic search and `web_search_20260318` for dynamic filtering.

<Note>
  For [Claude Mythos Preview](https://anthropic.com/glasswing), web search is supported on the Claude API, Claude Models on Google Cloud (Google managed), and Microsoft Foundry.
</Note>

For web search’s Zero Data Retention eligibility and the related `allowed_callers` configuration, see [Server tools](https://platform.claude.com/docs/en/agents-and-tools/tool-use/server-tools#zdr-and-allowed-callers).

For model support, see the [Tool reference](https://platform.claude.com/docs/en/agents-and-tools/tool-use/tool-reference).

To check whether a model accepts web search before you send a request, read its `capabilities.server_tools.web_search.supported` value from the Models API. [Using the Models API](https://platform.claude.com/docs/en/models/overview#using-the-models-api) describes the field.
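
As a minimal sketch, the check can be a guarded lookup on the parsed JSON model object. The helper name `supports_web_search` and the trimmed sample object are hypothetical, and the helper returns `False` when a field is missing.

```python Python
def supports_web_search(model_info: dict) -> bool:
    """Hypothetical helper: True only if the model reports web search support."""
    node = model_info
    for key in ("capabilities", "server_tools", "web_search", "supported"):
        # Return False if a level is missing.
        if not isinstance(node, dict):
            return False
        node = node.get(key)
    return node is True


# Hypothetical model object, trimmed to the field of interest.
model_info = {
    "id": "claude-opus-5-6",
    "capabilities": {"server_tools": {"web_search": {"supported": True}}},
}
print(supports_web_search(model_info))
```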

## How web search works

When you add the web search tool to your API request:

1. Claude determines when to search based on the prompt.
2. The API runs the searches and provides Claude with the results. This process can repeat multiple times throughout a single request.
3. At the end of its turn, Claude provides a final response with cited sources.

### When Claude searches

Claude searches when the request depends on information that is current, changing, or outside its training data:

* Recent events, news, or announcements
* Current prices, rates, scores, or statistics
* Information about specific organizations, people, or products that might have changed
* Explicit requests to search or look something up

Claude answers directly without searching when the request draws on stable knowledge:

* Established facts, math, science fundamentals, or coding concepts
* Creative writing or brainstorming
* Analysis of content already provided in the conversation
* Conversational turns and greetings

Triggering is steerable through your system prompt: you can encourage Claude to search more readily or to prefer answering directly. To enforce a limit, use [`max_uses`](https://platform.claude.com/docs/en/agents-and-tools/tool-use/web-search-tool#max-uses) to cap the number of searches in a turn.
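
The following sketch combines both controls in one request body. The system prompt wording, the user question, and the limit of 3 are illustrative assumptions, not recommended values.

```python Python
import json

request = {
    "model": "claude-opus-5-6",
    "max_tokens": 4096,
    # Illustrative wording: nudges Claude toward answering directly.
    "system": (
        "Answer from your own knowledge when the topic is stable. "
        "Search only for recent events or values that change over time."
    ),
    "messages": [{"role": "user", "content": "What's the weather in NYC?"}],
    # Illustrative cap: the API enforces this limit, unlike the prompt.
    "tools": [{"type": "web_search_20250305", "name": "web_search", "max_uses": 3}],
}
print(json.dumps(request, indent=2))
```

The system prompt only influences Claude’s decision to search, while `max_uses` sets the upper bound.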

### Dynamic filtering

With basic web search, every search result is loaded into Claude’s context window, and much of that content can be irrelevant to the request. With `web_search_20260209` or later, Claude instead writes and runs code that filters the results first, so only relevant content reaches the context window. This reduces token use on search-heavy requests.

Dynamic filtering runs web search from inside [code execution](https://platform.claude.com/docs/en/agents-and-tools/tool-use/code-execution-tool): on `web_search_20260209` and later, the tool’s `allowed_callers` field defaults to `["code_execution_20260120"]`, and when dynamic filtering runs, the API provisions the code execution it needs for the request automatically. You don’t need to add the code execution tool to `tools` yourself. There are no additional charges for code execution calls made this way beyond the standard token costs.

To call web search directly, without dynamic filtering, set `allowed_callers: ["direct"]`. Models that don’t support programmatic tool calling require this setting. If you omit it for one of those models, the API returns a 400 error that tells you to set it.
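
As a minimal sketch, a tool definition can switch between the two modes by setting or omitting `allowed_callers`. The helper `web_search_tool` and its `dynamic_filtering` parameter are hypothetical and not part of any SDK.

```python Python
def web_search_tool(dynamic_filtering: bool = True) -> dict:
    """Hypothetical helper: build a web_search_20260318 tool definition."""
    tool = {"type": "web_search_20260318", "name": "web_search"}
    if not dynamic_filtering:
        # Override the default of ["code_execution_20260120"].
        tool["allowed_callers"] = ["direct"]
    return tool


print(web_search_tool())
print(web_search_tool(dynamic_filtering=False))
```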

Dynamic filtering is available on the Claude API, [Claude Platform on AWS](https://platform.claude.com/docs/en/build-with-claude/claude-platform-on-aws), [Claude Models on Google Cloud (Anthropic managed)](https://platform.claude.com/docs/en/build-with-claude/claude-models-on-google-cloud/anthropic-managed), and [Microsoft Foundry](https://platform.claude.com/docs/en/build-with-claude/claude-in-microsoft-foundry) deployments hosted on Anthropic. For every platform that supports web search, see [Availability](https://platform.claude.com/docs/en/agents-and-tools/tool-use/web-search-tool#feature-availability).

The following examples use `web_search_20260318`:

<CodeGroup>
  ```bash cURL
  curl https://api.anthropic.com/v1/messages \
    -H "x-api-key: $ANTHROPIC_API_KEY" \
    -H "anthropic-version: 2026-10-21" \
    -H "content-type: application/json" \
    -d '{
      "model": "claude-opus-5-6",
      "max_tokens": 4096,
      "messages": [
        {
          "role": "user",
          "content": "Search for the current prices of AAPL and GOOGL, then calculate which has a better P/E ratio."
        }
      ],
      "tools": [{
        "type": "web_search_20260318",
        "name": "web_search"
      }]
    }'
  ```

  ```bash CLI
  ant messages create <<'YAML'
  model: claude-opus-5-6
  max_tokens: 4096
  messages:
    - role: user
      content: >-
        Search for the current prices of AAPL and GOOGL, then calculate
        which has a better P/E ratio.
  tools:
    - type: web_search_20260318
      name: web_search
  YAML
  ```

  ```python Python
  import anthropic

  client = anthropic.Anthropic()

  response = client.messages.create(
      model="claude-opus-5-6",
      max_tokens=4096,
      messages=[
          {
              "role": "user",
              "content": "Search for the current prices of AAPL and GOOGL, then calculate which has a better P/E ratio.",
          }
      ],
      tools=[{"type": "web_search_20260318", "name": "web_search"}],
  )
  print(response)
  ```

  ```typescript TypeScript
  import Anthropic from "@anthropic-ai/sdk";

  const client = new Anthropic();

  const response = await client.messages.create({
    model: "claude-opus-5-6",
    max_tokens: 4096,
    messages: [
      {
        role: "user",
        content:
          "Search for the current prices of AAPL and GOOGL, then calculate which has a better P/E ratio."
      }
    ],
    tools: [{ type: "web_search_20260318", name: "web_search" }]
  });

  console.log(response);
  ```

  ```csharp C#
  using System;
  using Anthropic;
  using Anthropic.Models.Messages;

  AnthropicClient client = new();

  var parameters = new MessageCreateParams
  {
      Model = Model.ClaudeOpus5_6,
      MaxTokens = 4096,
      Messages = [new UserMessageParam { Content = "Search for the current prices of AAPL and GOOGL, then calculate which has a better P/E ratio." }],
      Tools = [new ToolUnion(new WebSearchTool20260318())]
  };

  var message = await client.Messages.Create(parameters);
  Console.WriteLine(message);
  ```

  ```go Go
  package main

  import (
  	"context"
  	"fmt"
  	"log"

  	"github.com/anthropics/anthropic-sdk-go/v2"
  )

  func main() {
  	client := anthropic.NewClient()

  	response, err := client.Messages.New(context.TODO(), anthropic.MessageNewParams{
  		Model:     anthropic.ModelClaudeOpus5_6,
  		MaxTokens: 4096,
  		Messages: []anthropic.MessageParam{
  			anthropic.NewUserMessage(anthropic.NewTextBlock("Search for the current prices of AAPL and GOOGL, then calculate which has a better P/E ratio.")),
  		},
  		Tools: []anthropic.ToolUnionParam{
  			{OfWebSearchTool20260318: &anthropic.WebSearchTool20260318Param{}},
  		},
  	})
  	if err != nil {
  		log.Fatal(err)
  	}
  	fmt.Println(response)
  }
  ```

  ```java Java
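  import com.anthropic.client.AnthropicClient;
  import com.anthropic.client.okhttp.AnthropicOkHttpClient;
  import com.anthropic.models.messages.Message;
  import com.anthropic.models.messages.MessageCreateParams;
  import com.anthropic.models.messages.Model;
  import com.anthropic.models.messages.WebSearchTool20260318;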

  void main() {
      AnthropicClient client = AnthropicOkHttpClient.fromEnv();

      MessageCreateParams params = MessageCreateParams.builder()
          .model(Model.CLAUDE_OPUS_5_6)
          .maxTokens(4096L)
          .addUserMessage("Search for the current prices of AAPL and GOOGL, then calculate which has a better P/E ratio.")
          .addTool(WebSearchTool20260318.builder().build())
          .build();

      Message response = client.messages().create(params);
      IO.println(response);
  }
  ```

  ```php PHP
  $client = new Client();

  $message = $client->messages->create(
      maxTokens: 4096,
      messages: [
          ['role' => 'user', 'content' => 'Search for the current prices of AAPL and GOOGL, then calculate which has a better P/E ratio.'],
      ],
      model: Model::CLAUDE_OPUS_5_6,
      tools: [
          [
              'type' => 'web_search_20260318',
              'name' => 'web_search',
          ],
      ],
  );

  echo $message;
  ```

  ```ruby Ruby
  require "anthropic"

  client = Anthropic::Client.new

  message = client.messages.create(
    model: Anthropic::Model::CLAUDE_OPUS_5_6,
    max_tokens: 4096,
    messages: [
      { role: "user", content: "Search for the current prices of AAPL and GOOGL, then calculate which has a better P/E ratio." }
    ],
    tools: [{
      type: "web_search_20260318",
      name: "web_search"
    }]
  )
  puts message
  ```

  ```rust Rust
  let client = Client::from_env()?;

  let prompt = "Search for the current prices of AAPL and GOOGL, then calculate which has a \
      better P/E ratio.";
  let question = MessageParam::user(prompt);
  let params = MessageCreateParams::builder()
      .model(Model::ClaudeOpus5_6)
      .max_tokens(4096)
      .messages([question])
      .add_tool(WebSearchTool20260318::new())
      .build();
  let response = client.messages().create(params).await?;
  println!("{response:#?}");
  ```
</CodeGroup>

## How to use web search

<Note>
  Web search is enabled for your organization unless an administrator has disabled it in the [Claude Console](https://platform.claude.com/settings/capabilities), where they can also restrict which domains it searches. If it’s disabled, a Messages API request that includes the tool fails with a 400 `invalid_request_error` that says web search is not enabled, rather than an [error code](https://platform.claude.com/docs/en/agents-and-tools/tool-use/web-search-tool#errors) inside a search result.
</Note>

For how your organization’s web search settings apply in Claude Managed Agents sessions, see [Restrict web search and web fetch domains](https://platform.claude.com/docs/en/managed-agents/tools-web-restrictions).

Provide the web search tool in your API request:

<CodeGroup>
  ```bash cURL
  curl https://api.anthropic.com/v1/messages \
    -H "x-api-key: $ANTHROPIC_API_KEY" \
    -H "anthropic-version: 2026-10-21" \
    -H "content-type: application/json" \
    -d '{
      "model": "claude-opus-5-6",
      "max_tokens": 4096,
      "messages": [
        {
          "role": "user",
          "content": "What is the weather in NYC?"
        }
      ],
      "tools": [{
        "type": "web_search_20250305",
        "name": "web_search",
        "max_uses": 5
      }]
    }'
  ```

  ```bash CLI
  ant messages create \
    --model claude-opus-5-6 \
    --max-tokens 4096 \
    --message '{role: user, content: What is the weather in NYC?}' \
    --tool '{type: web_search_20250305, name: web_search, max_uses: 5}'
  ```

  ```python Python
  import anthropic

  client = anthropic.Anthropic()

  response = client.messages.create(
      model="claude-opus-5-6",
      max_tokens=4096,
      messages=[{"role": "user", "content": "What's the weather in NYC?"}],
      tools=[{"type": "web_search_20250305", "name": "web_search", "max_uses": 5}],
  )
  print(response)
  ```

  ```typescript TypeScript
  import Anthropic from "@anthropic-ai/sdk";

  const client = new Anthropic();

  const response = await client.messages.create({
    model: "claude-opus-5-6",
    max_tokens: 4096,
    messages: [
      {
        role: "user",
        content: "What's the weather in NYC?"
      }
    ],
    tools: [
      {
        type: "web_search_20250305",
        name: "web_search",
        max_uses: 5
      }
    ]
  });

  console.log(response);
  ```

  ```csharp C#
  using System;
  using Anthropic;
  using Anthropic.Models.Messages;

  AnthropicClient client = new();

  var parameters = new MessageCreateParams
  {
      Model = Model.ClaudeOpus5_6,
      MaxTokens = 4096,
      Messages = [new UserMessageParam { Content = "What's the weather in NYC?" }],
      Tools = [new ToolUnion(new WebSearchTool20250305() { MaxUses = 5 })]
  };

  var message = await client.Messages.Create(parameters);
  Console.WriteLine(message);
  ```

  ```go Go
  package main

  import (
  	"context"
  	"fmt"
  	"log"

  	"github.com/anthropics/anthropic-sdk-go/v2"
  )

  func main() {
  	client := anthropic.NewClient()

  	response, err := client.Messages.New(context.TODO(), anthropic.MessageNewParams{
  		Model:     anthropic.ModelClaudeOpus5_6,
  		MaxTokens: 4096,
  		Messages: []anthropic.MessageParam{
  			anthropic.NewUserMessage(anthropic.NewTextBlock("What's the weather in NYC?")),
  		},
  		Tools: []anthropic.ToolUnionParam{
  			{OfWebSearchTool20250305: &anthropic.WebSearchTool20250305Param{
  				MaxUses: anthropic.Int(5),
  			}},
  		},
  	})
  	if err != nil {
  		log.Fatal(err)
  	}
  	fmt.Println(response)
  }
  ```

  ```java Java
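  import com.anthropic.client.AnthropicClient;
  import com.anthropic.client.okhttp.AnthropicOkHttpClient;
  import com.anthropic.models.messages.Message;
  import com.anthropic.models.messages.MessageCreateParams;
  import com.anthropic.models.messages.Model;
  import com.anthropic.models.messages.WebSearchTool20250305;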

  void main() {
      AnthropicClient client = AnthropicOkHttpClient.fromEnv();

      MessageCreateParams params = MessageCreateParams.builder()
          .model(Model.CLAUDE_OPUS_5_6)
          .maxTokens(4096L)
          .addUserMessage("What's the weather in NYC?")
          .addTool(WebSearchTool20250305.builder()
              .maxUses(5L)
              .build())
          .build();

      Message response = client.messages().create(params);
      IO.println(response);
  }
  ```

  ```php PHP
  $client = new Client();

  $message = $client->messages->create(
      maxTokens: 4096,
      messages: [
          ['role' => 'user', 'content' => "What's the weather in NYC?"],
      ],
      model: Model::CLAUDE_OPUS_5_6,
      tools: [
          [
              'type' => 'web_search_20250305',
              'name' => 'web_search',
              'max_uses' => 5,
          ],
      ],
  );

  echo $message;
  ```

  ```ruby Ruby
  require "anthropic"

  client = Anthropic::Client.new

  message = client.messages.create(
    model: Anthropic::Model::CLAUDE_OPUS_5_6,
    max_tokens: 4096,
    messages: [
      { role: "user", content: "What's the weather in NYC?" }
    ],
    tools: [{
      type: "web_search_20250305",
      name: "web_search",
      max_uses: 5
    }]
  )
  puts message
  ```

  ```rust Rust
  let client = Client::from_env()?;

  let question = MessageParam::user("What's the weather in NYC?");
  let params = MessageCreateParams::builder()
      .model(Model::ClaudeOpus5_6)
      .max_tokens(4096)
      .messages([question])
      .add_tool(WebSearchTool20250305::new().max_uses(5))
      .build();
  let response = client.messages().create(params).await?;
  println!("{response:#?}");
  ```
</CodeGroup>

## Tool definition

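The web search tool supports the following parameters. This listing is for reference only: before you send it, remove the comments and keep at most one of the two domain lists.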

```json JSON
{
  "type": "web_search_20250305",
  "name": "web_search",

  // Optional: Limit the number of searches
  "max_uses": 5,

  // Optional: Only include results from these domains.
  // Use allowed_domains or blocked_domains, not both.
  "allowed_domains": ["example.com", "trusteddomain.org"],

  // Optional: Never include results from these domains
  "blocked_domains": ["untrustedsource.com"],

  // Optional: Localize search results
  "user_location": {
    "type": "approximate",
    "city": "San Francisco",
    "region": "California",
    "country": "US",
    "timezone": "America/Los_Angeles"
  }
}
```

All web search tool versions accept `allowed_callers`, which controls whether Claude calls web search directly or from code execution through [dynamic filtering](https://platform.claude.com/docs/en/agents-and-tools/tool-use/web-search-tool#dynamic-filtering). On `web_search_20260209` and later it defaults to `["code_execution_20260120"]` instead of `["direct"]`. See [ZDR and allowed\_callers](https://platform.claude.com/docs/en/agents-and-tools/tool-use/server-tools#zdr-and-allowed-callers) for how to configure it. `web_search_20260318` and later also accept [`response_inclusion`](https://platform.claude.com/docs/en/agents-and-tools/tool-use/web-search-tool#response-inclusion).

### Max uses

The `max_uses` parameter limits the number of searches in a single turn. Single-fact queries typically use 1–3 searches; comparative or multi-entity research can use 10 or more.

Failed searches count against the limit. If Claude calls web search directly more times than allowed, the `web_search_tool_result` is an error with the `max_uses_exceeded` error code. If Claude calls web search from code execution more times than allowed, the code execution run ends with an error.

A turn can span several requests. A request continues a turn when it resumes after [`pause_turn`](https://platform.claude.com/docs/en/agents-and-tools/tool-use/server-tools#the-server-side-loop-and-pause-turn) or when its last message contains only `tool_result` blocks. Searches from earlier requests in that turn count against the limit, unless Claude ran them from code execution through [dynamic filtering](https://platform.claude.com/docs/en/agents-and-tools/tool-use/web-search-tool#dynamic-filtering).
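
The carry-over rule can be sketched as a client-side tally over the earlier responses in a turn. The helper `carried_over_searches` and the sample blocks are hypothetical. The sketch assumes that a direct call has no `caller` field or has `caller.type` set to `"direct"`.

```python Python
def carried_over_searches(earlier_responses: list[dict]) -> int:
    """Hypothetical helper: count earlier searches that use up max_uses."""
    count = 0
    for response in earlier_responses:
        for block in response["content"]:
            if block["type"] != "server_tool_use" or block["name"] != "web_search":
                continue
            # Assumption: no caller, or caller type "direct", means a direct call.
            caller = block.get("caller") or {"type": "direct"}
            if caller.get("type") == "direct":
                count += 1
    return count


# Hypothetical responses, trimmed to the fields the helper reads.
earlier = [
    {"content": [{"type": "server_tool_use", "name": "web_search"}]},
    {
        "content": [
            {"type": "server_tool_use", "name": "web_search"},
            {
                "type": "server_tool_use",
                "name": "web_search",
                "caller": {"type": "code_execution_20260120"},  # assumed shape
            },
        ]
    },
]
max_uses = 5
remaining = max(0, max_uses - carried_over_searches(earlier))
print(remaining)  # 3
```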

If you resume a turn with a resumption token, `max_uses` applies to each request, not to the whole turn. The turn can then make more than `max_uses` calls. For Resumable Messages, which are in beta, see [Controlling spend](https://platform.claude.com/docs/en/build-with-claude/resumption-pricing#controlling-spend) in Resumable Messages pricing.

### Domain filtering

Provide `allowed_domains` or `blocked_domains`, not both. If a request includes both, the API returns a 400 error. Entries are bare domains with an optional path, for example `example.com` or `example.com/blog`, without a scheme.
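
As a minimal sketch, you can check these two rules before you send the request. The helper `domain_filter` is hypothetical and covers only the rules stated in this section.

```python Python
def domain_filter(allowed=None, blocked=None) -> dict:
    """Hypothetical helper: return the domain field to merge into the tool."""
    if allowed is not None and blocked is not None:
        raise ValueError("Use allowed_domains or blocked_domains, not both")
    for entry in allowed or blocked or []:
        # Entries are bare domains with an optional path, without a scheme.
        if "://" in entry:
            raise ValueError(f"Remove the scheme from {entry!r}")
    if allowed is not None:
        return {"allowed_domains": list(allowed)}
    if blocked is not None:
        return {"blocked_domains": list(blocked)}
    return {}


tool = {
    "type": "web_search_20250305",
    "name": "web_search",
    **domain_filter(allowed=["example.com/blog"]),
}
print(tool)
```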

For the full domain filtering rules, see [Domain filtering](https://platform.claude.com/docs/en/agents-and-tools/tool-use/server-tools#domain-filtering) in the Server tools guide.

On [Claude Managed Agents](https://platform.claude.com/docs/en/managed-agents/overview), set these fields on the `web_search` entry of the agent toolset; see [Restrict web search and web fetch domains](https://platform.claude.com/docs/en/managed-agents/tools-web-restrictions).

### Localization

The `user_location` parameter localizes search results to a user’s approximate location. Provide at least one of `city`, `region`, `country`, or `timezone`.

* `type`: The type of location (must be `approximate`)
* `city`: The city name
* `region`: The region or state
* `country`: The two-letter [ISO 3166-1 alpha-2](https://en.wikipedia.org/wiki/ISO_3166-1_alpha-2) country code (the API rejects an unsupported code with a 400 error)
* `timezone`: The [IANA time zone ID](https://en.wikipedia.org/wiki/List_of_tz_database_time_zones)
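
These fields can be assembled with a small builder, sketched here with a hypothetical helper named `user_location`. It checks only that the country code looks like two uppercase letters; the API decides whether the code is supported.

```python Python
import re


def user_location(city=None, region=None, country=None, timezone=None) -> dict:
    """Hypothetical helper: build the user_location object."""
    fields = {"city": city, "region": region, "country": country, "timezone": timezone}
    location = {name: value for name, value in fields.items() if value}
    if not location:
        raise ValueError("Provide at least one of city, region, country, or timezone")
    # Shape check only: this doesn't confirm that the code is assigned or supported.
    if country and not re.fullmatch(r"[A-Z]{2}", country):
        raise ValueError("country must be a two-letter ISO 3166-1 alpha-2 code")
    return {"type": "approximate", **location}


print(user_location(country="US", timezone="America/Los_Angeles"))
```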

On Claude Managed Agents, the `web_search` entry of the agent toolset also accepts `user_location`; see the [web tool settings](https://platform.claude.com/docs/en/managed-agents/tools-web-restrictions#settings).

### Response inclusion

<Note>
  Requires `web_search_20260318` or later.
</Note>

The `response_inclusion` parameter controls how search result blocks appear in the API response when a completed [code execution](https://platform.claude.com/docs/en/agents-and-tools/tool-use/code-execution-tool) call in the same response consumed the result. The default is `"full"`. For agentic workflows that don’t need the raw search content, set `"response_inclusion": "excluded"` to drop those nested `server_tool_use` and result block pairs from the response. Token usage is unaffected, because Claude reads the code’s output rather than these blocks. The API always returns full results for direct calls and for code execution calls that paused before completing, so that you can send them back in the next request.

```json JSON
{
  "tools": [
    {
      "type": "web_search_20260318",
      "name": "web_search",
      "response_inclusion": "excluded"
    }
  ]
}
```

## Response

Here’s an example response structure:

```json Output
{
  "role": "assistant",
  "content": [
    // 1. Claude's decision to search
    {
      "type": "text",
      "text": "I'll search for when Claude Shannon was born."
    },
    // 2. The search query used
    {
      "type": "server_tool_use",
      "id": "srvtoolu_01WYG3ziw53XMcoyKL4XcZmE",
      "name": "web_search",
      "input": {
        "query": "claude shannon birth date"
      }
    },
    // 3. Search results
    {
      "type": "web_search_tool_result",
      "tool_use_id": "srvtoolu_01WYG3ziw53XMcoyKL4XcZmE",
      "content": [
        {
          "type": "web_search_result",
          "url": "https://en.wikipedia.org/wiki/Claude_Shannon",
          "title": "Claude Shannon - Wikipedia",
          "encrypted_content": "EqgfCioIARgBIiQ3YTAwMjY1Mi1mZjM5LTQ1NGUtODgxNC1kNjNjNTk1ZWI3Y...",
          "page_age": "April 30, 2025"
        }
      ]
    },
    {
      "text": "Based on the search results, ",
      "type": "text"
    },
    // 4. Claude's response with citations
    {
      "text": "Claude Shannon was born on April 30, 1916, in Petoskey, Michigan",
      "type": "text",
      "citations": [
        {
          "type": "web_search_result_location",
          "url": "https://en.wikipedia.org/wiki/Claude_Shannon",
          "title": "Claude Shannon - Wikipedia",
          "encrypted_index": "Eo8BCioIAhgBIiQyYjQ0OWJmZi1lNm..",
          "cited_text": "Claude Elwood Shannon (April 30, 1916 – February 24, 2001) was an American mathematician, electrical engineer, computer scientist, cryptographer and i..."
        }
      ]
    }
  ],
  "id": "msg_a930390d3a",
  "usage": {
    "input_tokens": 6039,
    "output_tokens": 931,
    "server_tool_use": {
      "web_search_requests": 1
    }
  },
  "stop_reason": "end_turn"
}
```

This example shows a direct search. When a search runs through [dynamic filtering](https://platform.claude.com/docs/en/agents-and-tools/tool-use/web-search-tool#dynamic-filtering), the response also contains the result blocks of the [code execution tool](https://platform.claude.com/docs/en/agents-and-tools/tool-use/code-execution-tool), and each nested `server_tool_use` and `web_search_tool_result` pair carries a `caller` field identifying the code execution call that made it.
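
Each result block points back to its query through `tool_use_id`. The following sketch uses that link to list what Claude searched for and which URLs came back. The helper `list_searches` is hypothetical, and the sample blocks are trimmed from the example response with a shortened ID.

```python Python
def list_searches(content: list[dict]) -> list[tuple]:
    """Hypothetical helper: pair each search query with its result URLs."""
    queries = {
        block["id"]: block["input"]["query"]
        for block in content
        if block["type"] == "server_tool_use" and block["name"] == "web_search"
    }
    pairs = []
    for block in content:
        # Successful results hold a list; error results are skipped here.
        if block["type"] == "web_search_tool_result" and isinstance(block["content"], list):
            urls = [result["url"] for result in block["content"]]
            pairs.append((queries.get(block["tool_use_id"]), urls))
    return pairs


content = [
    {
        "type": "server_tool_use",
        "id": "srvtoolu_1",  # hypothetical ID
        "name": "web_search",
        "input": {"query": "claude shannon birth date"},
    },
    {
        "type": "web_search_tool_result",
        "tool_use_id": "srvtoolu_1",
        "content": [{"url": "https://en.wikipedia.org/wiki/Claude_Shannon"}],
    },
]
print(list_searches(content))
```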

### Search results

Search results include:

* `url`: The URL of the source page
* `title`: The title of the source page
* `page_age`: When the site was last updated
* `encrypted_content`: Encrypted content that you must pass back in multi-turn conversations

To continue a conversation that contains search results, send the assistant’s content blocks back exactly as you received them, including each result’s `encrypted_content`. The API decrypts that content in later requests to restore the search results in Claude’s context. If `encrypted_content` is missing or modified, the request fails with a 400 validation error.
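
As a minimal sketch, the next request’s `messages` list can reuse the assistant’s `content` without filtering or rebuilding it. The helper `next_messages`, the sample response, and the placeholder ciphertext are hypothetical.

```python Python
def next_messages(messages: list[dict], response: dict, user_text: str) -> list[dict]:
    """Hypothetical helper: build the messages list for a follow-up request."""
    return [
        *messages,
        # Pass every block through unchanged so encrypted_content stays intact.
        {"role": "assistant", "content": response["content"]},
        {"role": "user", "content": user_text},
    ]


history = [{"role": "user", "content": "When was Claude Shannon born?"}]
response = {
    "content": [
        {
            "type": "web_search_tool_result",
            "tool_use_id": "srvtoolu_1",  # hypothetical ID
            "content": [{"type": "web_search_result", "encrypted_content": "PLACEHOLDER"}],
        },
        {"type": "text", "text": "April 30, 1916."},
    ]
}
messages = next_messages(history, response, "Where was he born?")
print([message["role"] for message in messages])  # ['user', 'assistant', 'user']
```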

### Citations

Citations are always enabled for web search, and each `web_search_result_location` includes:

* `url`: The URL of the cited source
* `title`: The title of the cited source
* `encrypted_index`: A reference that you must pass back in multi-turn conversations
* `cited_text`: Up to 150 characters of the cited content

The web search citation fields `cited_text`, `title`, and `url` do not count toward input or output token usage.

<Note>
  When you display API outputs directly to end users, you must include citations to the original source. If you modify API outputs before displaying them to end users, including by reprocessing them or combining them with your own material, display citations as appropriate based on consultation with your legal team.
</Note>
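
One possible way to display citations is to number each source and place a marker after the cited text. The helper `render_with_citations` and the `[n]` format are assumptions for illustration, not a required format.

```python Python
def render_with_citations(content: list[dict]) -> tuple[str, list[str]]:
    """Hypothetical helper: return the text with [n] markers and a source list."""
    numbers: dict[str, int] = {}  # URL -> source number
    sources: list[str] = []
    parts: list[str] = []
    for block in content:
        if block["type"] != "text":
            continue
        parts.append(block["text"])
        marked = set()  # avoids repeating a marker after the same text block
        for citation in block.get("citations") or []:
            url = citation["url"]
            if url not in numbers:
                numbers[url] = len(numbers) + 1
                sources.append(f"[{numbers[url]}] {citation['title']}: {url}")
            if url not in marked:
                marked.add(url)
                parts.append(f"[{numbers[url]}]")
    return "".join(parts), sources


content = [
    {"type": "text", "text": "Based on the search results, "},
    {
        "type": "text",
        "text": "Claude Shannon was born on April 30, 1916",
        "citations": [
            {
                "url": "https://en.wikipedia.org/wiki/Claude_Shannon",
                "title": "Claude Shannon - Wikipedia",
            }
        ],
    },
]
text, sources = render_with_citations(content)
print(text)
print("\n".join(sources))
```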

### Errors

When the web search tool encounters an error (such as hitting a rate limit), the Claude API still returns a 200 (success) response. The error appears in the response body with the following structure:

```json Output
{
  "type": "web_search_tool_result",
  "tool_use_id": "srvtoolu_a93jad",
  "content": {
    "type": "web_search_tool_result_error",
    "error_code": "max_uses_exceeded"
  }
}
```

On an error, `content` is a single error object rather than a list of result blocks. A search that succeeds but matches no results returns an empty `content` list, not an error.

These are the possible error codes:

* `too_many_requests`: Rate limit exceeded
* `invalid_tool_input`: Invalid search query parameter
* `max_uses_exceeded`: Maximum web search tool uses exceeded
* `query_too_long`: Query exceeds maximum length
* `request_too_large`: The search request is too large, typically because of a long domain filter list
* `unavailable`: An internal error occurred
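
Because these errors arrive with a 200 status, your code has to inspect each result block. The following sketch branches on the shape of `content`. The helper `classify_result`, its labels, and the choice of which codes to treat as transient are assumptions.

```python Python
# Assumption: these codes might succeed if the request is sent again later.
TRANSIENT_CODES = {"too_many_requests", "unavailable"}


def classify_result(block: dict) -> str:
    """Hypothetical helper: label a web_search_tool_result block."""
    content = block["content"]
    if isinstance(content, list):
        # An empty list is a successful search with no matches.
        return "ok" if content else "no_results"
    # Otherwise content is a single error object.
    return "transient_error" if content["error_code"] in TRANSIENT_CODES else "error"


block = {
    "type": "web_search_tool_result",
    "tool_use_id": "srvtoolu_a93jad",
    "content": {
        "type": "web_search_tool_result_error",
        "error_code": "max_uses_exceeded",
    },
}
print(classify_result(block))  # error
```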

### `pause_turn` stop reason

The API can pause a long-running search turn and return `stop_reason: "pause_turn"`. To continue, send the paused assistant message back unchanged in a new request.
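
A continuation loop might look like the following sketch. Here `send` is a hypothetical callable that posts `messages` (with the same tools) to the Messages API and returns the parsed JSON, and `max_requests` is an assumed safety cap. The sketch assumes that repeated pauses can be sent back as consecutive assistant messages.

```python Python
from typing import Callable


def run_turn(
    send: Callable[[list], dict], messages: list, max_requests: int = 5
) -> list:
    """Hypothetical helper: resend until the turn stops for another reason."""
    messages = list(messages)
    for _ in range(max_requests):
        response = send(messages)
        # Append the assistant content unchanged.
        # Assumption: consecutive assistant messages are accepted after repeated pauses.
        messages.append({"role": "assistant", "content": response["content"]})
        if response["stop_reason"] != "pause_turn":
            return messages
    raise RuntimeError("Turn still paused after max_requests requests")


# Stub replies stand in for the API so the sketch runs offline.
replies = iter(
    [
        {"stop_reason": "pause_turn", "content": [{"type": "text", "text": "Searching"}]},
        {"stop_reason": "end_turn", "content": [{"type": "text", "text": "Done"}]},
    ]
)
result = run_turn(lambda messages: next(replies), [{"role": "user", "content": "Hi"}])
print(len(result))  # 3
```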

If Claude calls web search and one of your client tools in the same group of parallel tool calls, the API returns `stop_reason: "tool_use"` instead and does not run the search yet. To continue, return the client tool results, and the API runs the search in the next request. See [Mixing server tools and client tools in one turn](https://platform.claude.com/docs/en/agents-and-tools/tool-use/server-tools#mixing-server-tools-and-client-tools-in-one-turn).
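
In that case, you answer only the client `tool_use` blocks and leave the `server_tool_use` block for the API to run. In this sketch, the helper `client_tool_results`, the `get_time` tool, and the IDs are hypothetical.

```python Python
def client_tool_results(content: list[dict], handlers: dict) -> dict:
    """Hypothetical helper: build the user message that answers client tool calls."""
    results = [
        {
            "type": "tool_result",
            "tool_use_id": block["id"],
            "content": handlers[block["name"]](**block["input"]),
        }
        for block in content
        # server_tool_use blocks are skipped: the API runs the search itself.
        if block["type"] == "tool_use"
    ]
    return {"role": "user", "content": results}


# Hypothetical assistant content with one server call and one client call.
content = [
    {"type": "server_tool_use", "id": "srvtoolu_1", "name": "web_search", "input": {"query": "NYC weather"}},
    {"type": "tool_use", "id": "toolu_1", "name": "get_time", "input": {"city": "NYC"}},
]
handlers = {"get_time": lambda city: f"12:00 in {city}"}  # stub tool
message = client_tool_results(content, handlers)
print(message)
```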

For the server-side loop and `pause_turn` handling, see [The server-side loop and pause\_turn](https://platform.claude.com/docs/en/agents-and-tools/tool-use/server-tools#the-server-side-loop-and-pause-turn) in the Server tools guide.

If the request enables Resumable Messages, which are in beta, continue a `pause_turn` response with its resumption token. A continuation request that enables Resumable Messages and has no token can return a 400 error. For the steps, see [Server tools](https://platform.claude.com/docs/en/build-with-claude/resumption-special-cases#server-tools) in Resumable Messages with other features.

## Prompt caching

To cache tool definitions across turns, see [Tool use with prompt caching](https://platform.claude.com/docs/en/agents-and-tools/tool-use/tool-use-with-prompt-caching).

## Streaming

With streaming enabled, you receive search events as part of the stream. There is a pause while the search runs:

```sse Output
event: message_start
data: {"type": "message_start", "message": {"id": "msg_abc123", "type": "message"}}

event: content_block_start
data: {"type": "content_block_start", "index": 0, "content_block": {"type": "text", "text": ""}}

// Claude's decision to search

event: content_block_start
data: {"type": "content_block_start", "index": 1, "content_block": {"type": "server_tool_use", "id": "srvtoolu_xyz789", "name": "web_search"}}

// Search query streamed
event: content_block_delta
data: {"type": "content_block_delta", "index": 1, "delta": {"type": "input_json_delta", "partial_json": "{\"query\":\"latest quantum computing breakthroughs 2025\"}"}}

// Pause while search runs

// Search results streamed
event: content_block_start
data: {"type": "content_block_start", "index": 2, "content_block": {"type": "web_search_tool_result", "tool_use_id": "srvtoolu_xyz789", "content": [{"type": "web_search_result", "title": "Quantum Computing Breakthroughs in 2025", "url": "https://example.com"}]}}

// Claude's response with citations (omitted in this example)
```
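
The query arrives as `input_json_delta` fragments, so a client that reads the raw stream joins them by block `index` before parsing. The helper `streamed_queries` is hypothetical, and the sample splits the query across two deltas as an assumption for illustration.

```python Python
import json


def streamed_queries(sse_lines: list[str]) -> list[str]:
    """Hypothetical helper: recover web search queries from raw SSE lines."""
    buffers: dict[int, str] = {}  # block index -> accumulated JSON text
    for line in sse_lines:
        if not line.startswith("data: "):
            continue
        event = json.loads(line[len("data: "):])
        if event["type"] == "content_block_start":
            block = event["content_block"]
            if block["type"] == "server_tool_use" and block["name"] == "web_search":
                buffers[event["index"]] = ""
        elif event["type"] == "content_block_delta" and event["index"] in buffers:
            if event["delta"]["type"] == "input_json_delta":
                buffers[event["index"]] += event["delta"]["partial_json"]
    # Parse only after all fragments are joined; a single fragment may be invalid JSON.
    return [json.loads(text)["query"] for text in buffers.values() if text]


def delta(fragment: str) -> dict:
    """Build a sample input_json_delta event for block index 1."""
    return {
        "type": "content_block_delta",
        "index": 1,
        "delta": {"type": "input_json_delta", "partial_json": fragment},
    }


events = [
    {
        "type": "content_block_start",
        "index": 1,
        "content_block": {"type": "server_tool_use", "id": "srvtoolu_xyz789", "name": "web_search"},
    },
    delta('{"query":"latest quantum '),  # assumed split point
    delta('computing breakthroughs 2025"}'),
]
lines = [f"data: {json.dumps(event)}" for event in events]
print(streamed_queries(lines))  # ['latest quantum computing breakthroughs 2025']
```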

## Batch requests

You can include the web search tool in the [Message Batches API](https://platform.claude.com/docs/en/build-with-claude/batch-processing). Web search tool calls through the Message Batches API are priced the same as those in regular Messages API requests.
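
As a minimal sketch, each batch entry wraps an ordinary Messages API request in `params` and includes the tool there. The questions, the `custom_id` pattern, and the `max_uses` value are illustrative assumptions.

```python Python
import json

# Illustrative questions.
questions = ["What's the weather in NYC?", "What's the weather in San Francisco?"]

batch = {
    "requests": [
        {
            "custom_id": f"search-{i}",  # illustrative ID for matching results
            "params": {
                "model": "claude-opus-5-6",
                "max_tokens": 4096,
                "messages": [{"role": "user", "content": question}],
                # The tool goes on each request, as in a regular Messages API call.
                "tools": [
                    {"type": "web_search_20250305", "name": "web_search", "max_uses": 5}
                ],
            },
        }
        for i, question in enumerate(questions)
    ]
}
print(json.dumps(batch, indent=2))
```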

To protect shared capacity, the Batches API throttles web search requests for each organization, so large batches with many searches might take longer to complete. You can see your organization’s web search rate limit on the [Rate limits](https://platform.claude.com/spending/rate-limits) page in the Claude Console. To request a higher limit, contact sales from that page.

## Usage and pricing

Web search usage is charged in addition to token usage:

```json
{
  "usage": {
    "input_tokens": 105,
    "output_tokens": 6039,
    "cache_read_input_tokens": 7123,
    "cache_creation_input_tokens": 7345,
    "server_tool_use": {
      "web_search_requests": 1
    }
  }
}
```

On the Claude API, web search costs **$10 USD per 1,000 searches**, plus standard token costs for search-generated content. Search results count as input tokens, both while Claude keeps searching within a turn and in later conversation turns.

Each web search counts as one use, regardless of the number of results returned. A web search that fails with an error is not billed.
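
At $10 USD per 1,000 searches, each search costs $0.01 USD. The following sketch totals the search fee across responses and excludes token costs. The helper `search_fee_usd` and the sample counts are hypothetical, and the sketch assumes that `web_search_requests` counts billable searches.

```python Python
from decimal import Decimal

PRICE_PER_SEARCH_USD = Decimal("10") / 1000


def search_fee_usd(usages: list[dict]) -> Decimal:
    """Hypothetical helper: sum the search fee, excluding token costs."""
    # Assumption: web_search_requests counts billable searches.
    searches = sum(
        (usage.get("server_tool_use") or {}).get("web_search_requests", 0)
        for usage in usages
    )
    return searches * PRICE_PER_SEARCH_USD


# Hypothetical usage objects; the last response ran no searches.
usages = [
    {"server_tool_use": {"web_search_requests": 1}},
    {"server_tool_use": {"web_search_requests": 2}},
    {},
]
print(search_fee_usd(usages))  # 0.03
```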

## Next steps

<CardGroup cols={3}>
  <Card title="Web fetch tool" icon="link" href="https://platform.claude.com/docs/en/agents-and-tools/tool-use/web-fetch-tool">
    Fetch and read content from specific URLs to augment Claude’s context with live web content.
  </Card>

  <Card title="Server tools" icon="tool" href="https://platform.claude.com/docs/en/agents-and-tools/tool-use/server-tools">
    Work with tools that Anthropic runs: `server_tool_use` blocks, `pause_turn` continuation, and domain filtering.
  </Card>

  <Card title="Tool reference" icon="book" href="https://platform.claude.com/docs/en/agents-and-tools/tool-use/tool-reference">
    Directory of Anthropic-provided tools and reference for optional tool definition properties.
  </Card>
</CardGroup>

## Availability

The web search tool is available on every model and is eligible for zero data retention and HIPAA readiness, subject to the restrictions listed under Data handling.

### API support

* **[Messages API](https://platform.claude.com/docs/en/build-with-claude/working-with-messages)**: Add a `web_search` tool to the request’s `tools`. Settings such as `max_uses`, domain lists, and `user_location` go on that tool.
* **[Managed Agents](https://platform.claude.com/docs/en/managed-agents/overview)**: Part of the agent toolset, and on by default once the toolset is added. Domain lists and `user_location` go on the toolset’s `web_search` entry; `max_uses`, `citations`, and `cache_control` are not available.

#### Claude API, [Claude Platform on AWS](https://platform.claude.com/docs/en/build-with-claude/claude-platform-on-aws), [Claude Models on Google Cloud (Anthropic managed)](https://platform.claude.com/docs/en/build-with-claude/claude-models-on-google-cloud/anthropic-managed)

| API | Status | Models |
| ----- | ----- | ----- |
| [Messages API](https://platform.claude.com/docs/en/build-with-claude/working-with-messages) | Available | [All models](https://platform.claude.com/docs/en/models/overview) |
| [Managed Agents](https://platform.claude.com/docs/en/managed-agents/overview) | Available | All models |

#### [Claude Models on Google Cloud (Google managed)](https://platform.claude.com/docs/en/build-with-claude/claude-models-on-google-cloud/google-managed), [Microsoft Foundry (hosted on Azure)](https://platform.claude.com/docs/en/build-with-claude/claude-in-microsoft-foundry)

| API | Status | Models |
| ----- | ----- | ----- |
| [Messages API](https://platform.claude.com/docs/en/build-with-claude/working-with-messages) | Available<sup>1</sup> | All models |

1. Only the basic web search tool (`web_search_20250305`), without dynamic filtering.

#### [Microsoft Foundry (hosted on Anthropic)](https://platform.claude.com/docs/en/build-with-claude/claude-in-microsoft-foundry)

| API | Status | Models |
| ----- | ----- | ----- |
| [Messages API](https://platform.claude.com/docs/en/build-with-claude/working-with-messages) | Available | All models |

### Data handling

[Data handling overview](https://platform.claude.com/docs/en/manage-claude/api-and-data-retention#feature-eligibility)

| Item | Zero data retention | HIPAA |
| ----- | ----- | ----- |
| Status | Eligible (restrictions apply to [Covered Models](https://platform.claude.com/docs/en/manage-claude/api-and-data-retention#model-specific-data-retention-requirements)) | Eligible |
| Details | `web_search_20260209` and later versions are not eligible for Legacy ZDR, EFS ZDR, or HIPAA readiness by default because they use dynamic filtering. To turn off dynamic filtering, set `"allowed_callers": ["direct"]` on the tool. Real-time web search results are returned in the API response. [Learn more](https://platform.claude.com/docs/en/agents-and-tools/tool-use/server-tools#zdr-and-allowed-callers) | `web_search_20260209` and later versions are not eligible for Legacy ZDR, EFS ZDR, or HIPAA readiness by default because they use dynamic filtering. To turn off dynamic filtering, set `"allowed_callers": ["direct"]` on the tool. |

Applicable endpoints:

* `/v1/messages` with `web_search` tool
