---
title: Async tool errors
url: https://platform.claude.com/docs/en/agents-and-tools/tool-use/async-tool-errors
description: Find the fix and the cause of 400 errors that a Messages API request with async tools can return.
---

This page lists errors that the Messages API returns for a request that uses [async tools](https://platform.claude.com/docs/en/agents-and-tools/tool-use/async-tools).

For a Claude Managed Agents session, see [Errors in sessions with async tools](https://platform.claude.com/docs/en/managed-agents/async-tools-errors).

## What the errors have in common

Keep these points in mind when you look up an error:

* Each error that has a heading on this page is a 400 `invalid_request_error`. The API returns it before it calls Claude.
* Each heading quotes part of the error’s message.
* Most messages start with the path of the block or field that caused the error. Indexes in the path start at 0, so the path in this example points to the first block of the third message:

```text wrap
messages.2.content.0: a `tool_result` can set `status: "running"`, or follow an earlier result of the same call, only when the call's tool is a custom tool that the request defines.
```
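To find the block in your own code, you can follow the path through the request body. This minimal sketch assumes that the request is a plain `dict` and that the path’s indexes match the `messages` that you sent. The function name is hypothetical.

```python
import re


def value_at_error_path(request: dict, error_message: str):
    """Hypothetical helper: return the value that the path points to, or None."""
    # Match a dotted path such as "messages.2.content.0" before the first colon.
    match = re.match(r"([A-Za-z_]\w*(?:\.\w+)*): ", error_message)
    if match is None:
        return None  # This message doesn't start with a path.

    value = request
    try:
        for part in match.group(1).split("."):
            # Numeric parts index a list. Other parts are object keys.
            value = value[int(part)] if part.isdigit() else value[part]
    except (KeyError, IndexError, TypeError):
        return None  # The assumption failed: the path isn't in this request.
    return value
```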

On a [message thread](https://platform.claude.com/docs/en/build-with-claude/message-threads), a request that sends a result can also get a 404 error, `thread_not_found`. See [Async tools on a message thread](https://platform.claude.com/docs/en/agents-and-tools/tool-use/async-tools-with-other-features#async-tools-on-a-message-thread).

[Batch processing](https://platform.claude.com/docs/en/build-with-claude/batch-processing) doesn’t support async tools. In a batch, a request that has the wait tool or that sets `status` on a `tool_result` block ends with an `errored` result instead of a 400 error. Send such a request outside a batch.

### Terms

For definitions of the terms on this page, see [Terms](https://platform.claude.com/docs/en/agents-and-tools/tool-use/async-tools#terms) in Async tools. A request uses async tools if it has the wait tool, a running result, or a late result.
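Several errors on this page depend on whether `messages` contain a running result or a late result. This minimal sketch checks for both. It assumes that a late result is any result that follows an earlier result of the same call, and the function name is hypothetical.

```python
def has_running_or_late_result(messages: list[dict]) -> bool:
    """Hypothetical helper: detect a running result or a late result."""
    answered = set()  # IDs of calls that already have a result.
    for message in messages:
        if isinstance(message["content"], str):
            continue  # Plain text has no tool_result blocks.
        for block in message["content"]:
            if block.get("type") != "tool_result":
                continue
            # Assumption: a second result for the same call is a late result.
            if block.get("status") == "running" or block["tool_use_id"] in answered:
                return True
            answered.add(block["tool_use_id"])
    return False
```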

### Turn async calls into ordinary calls

Some fixes on this page ask you to turn a conversation’s async calls into ordinary calls that each have one final result. If a fix names one call, apply the steps to that call alone. On a [message thread](https://platform.claude.com/docs/en/build-with-claude/message-threads), edit your own copy and [replay the conversation](https://platform.claude.com/docs/en/build-with-claude/message-threads#recover) in a new create request.

The following edits invalidate the prompt cache from the first edited message on. If you remove the wait tool, they invalidate it from the start. If responses have thinking blocks, the edits can also fail the prefix check: see [Preserved thinking](https://platform.claude.com/docs/en/agents-and-tools/tool-use/async-tools-with-other-features#preserved-thinking) in Async tools with other features.

To turn the calls into ordinary calls, follow these steps:

1. End each running call. Wait for its final result or [end the call yourself](https://platform.claude.com/docs/en/agents-and-tools/tool-use/manage-async-tool-calls#end-a-call-early).
2. In `messages`, replace each async call’s first result with one final result that contains the output that Claude should keep. Leave out text that says that the call is running.
3. Remove the call’s late results from `messages` and drop any `user` message that this leaves empty. If `messages` then end with a response from Claude, add a `user` message after it.
4. If the fix says so, remove the wait tool from `tools`. In that case, also remove any `tool_addition` or `tool_removal` block that refers to it. Earlier wait calls and their results can stay in `messages`.
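Steps 2 and 3 can be sketched as follows. The sketch assumes that every call has already ended and that `final_output` maps each async call’s ID to the text that Claude should keep. The function name, `final_output`, and the `"Continue."` text are hypothetical.

```python
import copy


def make_calls_ordinary(messages: list[dict], final_output: dict[str, str]) -> list[dict]:
    """Hypothetical helper: leave each listed call with one final result."""
    replaced = set()  # Calls whose first result has been replaced.
    edited = []
    for message in copy.deepcopy(messages):
        if message["role"] == "user" and isinstance(message["content"], list):
            kept = []
            for block in message["content"]:
                is_result = block.get("type") == "tool_result"
                call_id = block["tool_use_id"] if is_result else None
                if call_id not in final_output:
                    kept.append(block)  # Not a result of a listed call.
                elif call_id not in replaced:
                    # Step 2: a result with no status is final.
                    replaced.add(call_id)
                    kept.append({
                        "type": "tool_result",
                        "tool_use_id": call_id,
                        "content": final_output[call_id],
                    })
                # Step 3: later results of a listed call are left out.
            if not kept:
                continue  # Drop a user message that is now empty.
            message["content"] = kept
        edited.append(message)

    if edited and edited[-1]["role"] == "assistant":
        # Placeholder text: use whatever fits your conversation.
        edited.append({"role": "user", "content": "Continue."})
    return edited
```

To apply the steps to one call, put only that call’s ID in `final_output`.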

## Tools, models, and parameters

### `a request with a running or late result needs an entry for the wait tool`

Add the wait tool to `tools`: see [Declare the wait tool](https://platform.claude.com/docs/en/agents-and-tools/tool-use/make-tool-calls-async#declare-the-wait-tool). A custom tool named `wait` doesn’t count as the wait tool. If `tools` has one, first rename that tool and its earlier calls in `messages`. On a message thread, a continue request can’t send `tools`, so [replay the conversation](https://platform.claude.com/docs/en/build-with-claude/message-threads#recover) in a new create request that declares the wait tool.

**Cause:** `messages` contain a running result or a late result, and `tools` has no entry for the wait tool.

### `must leave the wait tool available after its last message`

The fix depends on which [mid-conversation tool change](https://platform.claude.com/docs/en/build-with-claude/mid-conversation-system-messages#mid-conversation-tool-changes) took the wait tool away.

If a `tool_removal` block withdrew the wait tool, add the tool back with a `tool_addition` block as in this section’s example. On a message thread, send the block in the continue request that sends the result.

If a `tool_addition` block defined a custom tool named `wait`, which replaced the wait tool, the fix edits a `system` message. If you have already sent that message, the edit [invalidates the prompt cache](https://platform.claude.com/docs/en/build-with-claude/mid-conversation-system-messages#combining-with-prompt-caching) from that point on. The edit can also fail the [prefix check](https://platform.claude.com/docs/en/build-with-claude/preserved-thinking/prefix-checks) for later thinking blocks. Follow these steps:

1. Give the custom tool another name in every block that defines it and rename its earlier calls in `messages`. If Claude never called that tool, you can remove the block instead. The error message names that fix. Until you rename the tool or remove the block, a later reference to `wait` doesn’t bring the wait tool back.
2. If a `tool_removal` block also withdrew the wait tool, add the wait tool back too.
3. On a message thread, [replay the conversation](https://platform.claude.com/docs/en/build-with-claude/message-threads#recover) in a new create request.

To add the wait tool back, put the block in a `system` message at the end of `messages` after the last `user` message:

```json
{
  "role": "system",
  "content": [
    {
      "type": "tool_addition",
      "tool": { "type": "tool_reference", "name": "wait" }
    }
  ]
}
```

The reference names the wait tool’s entry in `tools`, so keep that entry: a `tool_addition` block can’t define the wait tool. Without a thread, keep this message in `messages` on later requests too. [Limitations of mid-conversation system messages](https://platform.claude.com/docs/en/build-with-claude/mid-conversation-system-messages#limitations) lists where a `system` message can go.

**Cause:** The wait tool has to be available after the last message for as long as `messages` contain a running result or a late result. This applies even after every call has ended.

### `Tool names must be unique`

Give each custom tool its own name. The wait tool’s name is always `wait`, so rename a custom tool that has that name. If you rename a tool, rename its earlier calls in `messages` too.
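This minimal sketch renames one entry in `tools` and its earlier calls. Because two tools share the name, the name alone can’t tell their calls apart, so the sketch assumes that your application knows the IDs of the calls that went to the renamed tool. The function and parameter names are hypothetical.

```python
import copy


def rename_tool(request: dict, tool_index: int, new_name: str, call_ids: set[str]) -> dict:
    """Hypothetical helper: rename tools[tool_index] and the calls in call_ids."""
    edited = copy.deepcopy(request)
    edited["tools"][tool_index]["name"] = new_name
    for message in edited["messages"]:
        if isinstance(message["content"], str):
            continue
        for block in message["content"]:
            # Assumption: call_ids lists every earlier call to this tool.
            if block.get("type") == "tool_use" and block["id"] in call_ids:
                block["name"] = new_name
    return edited
```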

**Cause:** Two tools in `tools` share a name, for example, the wait tool and a custom tool named `wait`.

### `does not support async tools`

Use a [model that supports async tools](https://platform.claude.com/docs/en/agents-and-tools/tool-use/async-tools#availability-feature-support).

To keep the model, [turn the async calls into ordinary calls](https://platform.claude.com/docs/en/agents-and-tools/tool-use/async-tool-errors#turn-async-calls-into-ordinary-calls) and remove the wait tool from `tools`.

**Cause:** The request uses async tools, and its model doesn’t support them.

### `not available for HIPAA-configured organizations`

[Turn the async calls into ordinary calls](https://platform.claude.com/docs/en/agents-and-tools/tool-use/async-tool-errors#turn-async-calls-into-ordinary-calls) and remove the wait tool from `tools`.

**Cause:** The request uses async tools, and its organization has HIPAA readiness enabled. Async tools aren’t available to such an organization.

### `uses async tools, which that model does not support`

Find each model in the [`fallbacks` list](https://platform.claude.com/docs/en/build-with-claude/refusals-and-fallback/server-side-fallback#name-your-own-fallback-models) that doesn’t support async tools. Remove it or replace it with a [model that supports async tools](https://platform.claude.com/docs/en/agents-and-tools/tool-use/async-tools#availability-feature-support). If no fallback model is left, leave `fallbacks` out.
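This minimal sketch removes the unsupported entries. It assumes that `fallbacks` is a top-level list in the request and that you supply `supports_async`, a hypothetical check that you keep in step with the list of supported models.

```python
from typing import Any, Callable


def prune_fallbacks(request: dict, supports_async: Callable[[Any], bool]) -> dict:
    """Hypothetical helper: keep only fallback entries that pass the check."""
    edited = dict(request)
    # Assumption: supports_async receives one entry of the fallbacks list.
    kept = [entry for entry in edited.pop("fallbacks", []) if supports_async(entry)]
    if kept:
        edited["fallbacks"] = kept  # With no entry left, the field stays out.
    return edited
```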

**Cause:** The request uses async tools, and one of its fallback models doesn’t support them.

### `cannot be used as an advisor in a request that uses async tools`

Set the [advisor tool](https://platform.claude.com/docs/en/agents-and-tools/tool-use/advisor-tool)’s `model` to an advisor model that [supports async tools](https://platform.claude.com/docs/en/agents-and-tools/tool-use/async-tools#availability-feature-support) or remove the advisor tool from `tools`. If `messages` have thinking blocks, either change can fail the [prefix check](https://platform.claude.com/docs/en/build-with-claude/preserved-thinking/prefix-checks). Removing the tool also has conditions of its own. Read [Multi-turn conversations](https://platform.claude.com/docs/en/agents-and-tools/tool-use/advisor-tool#multi-turn-conversations) on the advisor tool page first.

**Cause:** The request uses async tools, and the advisor tool’s `model` doesn’t support them.

### `` `compaction` cannot be used with a running or late `tool_result` ``

Leave the `compaction` parameter out. How you can still shorten the conversation depends on whether `messages` contain a `compaction` block that [compaction on demand](https://platform.claude.com/docs/en/build-with-claude/compaction-on-demand) returned:

* **`messages` contain no such block:** Use [compaction at a token threshold](https://platform.claude.com/docs/en/build-with-claude/compaction-threshold). It’s a `context_management` edit, and it works with async tools.
* **`messages` contain such a block:** The API rejects compaction at a token threshold on such a request. To use the `compaction` parameter again, [turn the async calls into ordinary calls](https://platform.claude.com/docs/en/agents-and-tools/tool-use/async-tool-errors#turn-async-calls-into-ordinary-calls).

**Cause:** The request sets the `compaction` parameter, which belongs to compaction on demand, and `messages` contain a running result or a late result. This applies even after every call has ended.

## Results

### `only when the call's tool is a custom tool that the request defines`

The fix depends on the call’s tool:

* **The tool isn’t a custom tool (for example, it’s the wait tool or the bash tool):** In `messages`, replace the call’s results with one final result. As for any tool call, send it once the tool has finished. Such a tool’s calls [can’t be async](https://platform.claude.com/docs/en/agents-and-tools/tool-use/make-tool-calls-async#which-calls-can-be-async).
* **You removed the custom tool’s definition from the request:** Put the definition back. Keep it in every later request even after the call has ended. The running result needs the definition too, so dropping only a late result doesn’t help.

The path points to the call’s running result. That result can be an old one, so even a request that sends no new result can return this error.
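To catch this before you send a request, you can list the tools that have a running result but no custom definition. This minimal sketch looks only at `tools`, not at `tool_addition` blocks, and it assumes that a custom tool has no `type` or has the type `"custom"`. The function name is hypothetical.

```python
def tools_missing_a_custom_definition(request: dict) -> list[str]:
    """Hypothetical helper: name the tools that a running result still needs."""
    # Assumption: a custom tool omits "type" or sets it to "custom".
    custom = {
        tool["name"]
        for tool in request.get("tools", [])
        if tool.get("type", "custom") == "custom"
    }
    tool_of_call = {}  # Maps a call's ID to its tool's name.
    missing = set()
    for message in request["messages"]:
        if isinstance(message["content"], str):
            continue
        for block in message["content"]:
            if block.get("type") == "tool_use":
                tool_of_call[block["id"]] = block["name"]
            elif block.get("type") == "tool_result" and block.get("status") == "running":
                name = tool_of_call.get(block["tool_use_id"])
                if name is not None and name not in custom:
                    missing.add(name)
    return sorted(missing)
```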

**Cause:** A call that has a running result needs its tool defined as a custom tool for as long as that result is in `messages`.

To stop Claude from calling a custom tool, see [how to withdraw a tool](https://platform.claude.com/docs/en/agents-and-tools/tool-use/async-tools-with-other-features#mid-conversation-tool-changes) in Async tools with other features.

### ``a `tool_result` for a call made by a program``

Send a final result in place of the running result. Code that Claude wrote made this call ([programmatic tool calling](https://platform.claude.com/docs/en/agents-and-tools/tool-use/programmatic-tool-calling)). The code waits about 4 minutes for the result: see [Container expiration during tool call](https://platform.claude.com/docs/en/agents-and-tools/tool-use/programmatic-tool-calling#container-expiration-during-tool-call) on that page. What to send depends on the work:

* **It ends within that time:** Send one final result when the work is done.
* **It takes longer:** Send one final result within that time and say in it that the work continues. Claude can get the output from a later tool call, for example, a call to a tool that reports the work’s status.
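Both cases can be sketched with one time budget. The sketch assumes that the work runs as a `concurrent.futures.Future` that returns text and isn’t cancelled. The 180-second budget, `job_id`, and the `get_job_status` tool are hypothetical.

```python
from concurrent.futures import Future, wait as wait_for_futures


def final_result_within_budget(
    call_id: str, job: Future, job_id: str, budget_seconds: float = 180
) -> dict:
    """Hypothetical helper: always return one final result in time."""
    # Assumption: 180 seconds leaves a margin under the roughly 4-minute wait.
    done, _ = wait_for_futures([job], timeout=budget_seconds)
    if not done:
        # get_job_status is a hypothetical tool that reports the work's status.
        text = f"The work continues as job {job_id}. Call get_job_status for its output."
    elif job.exception() is not None:
        text = f"The work failed: {job.exception()}"
    else:
        text = job.result()
    # The block has no status field, so it's a final result.
    return {"type": "tool_result", "tool_use_id": call_id, "content": text}
```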

**Cause:** The call’s result has `status: "running"`. A call that code makes [can’t be async](https://platform.claude.com/docs/en/agents-and-tools/tool-use/make-tool-calls-async#which-calls-can-be-async).

To avoid the error with a slow tool, set the tool’s [`allowed_callers` field](https://platform.claude.com/docs/en/agents-and-tools/tool-use/programmatic-tool-calling#the-allowed-callers-field) to `["direct"]` or leave the field out. Claude then calls the tool directly, and a direct call can be async.

### ``a `tool_result` that holds a `tool_reference` block``

The fix depends on which result has the [`tool_reference` blocks](https://platform.claude.com/docs/en/agents-and-tools/tool-use/tool-search-tool#custom-tool-search-implementation):

* **A call’s first result:** Send one final result in its place once the tool has finished. Put only the `tool_reference` blocks in it. With other content beside them, the request returns the [`cannot be mixed with other content`](https://platform.claude.com/docs/en/agents-and-tools/tool-use/async-tool-errors#cannot-be-mixed-with-other-content) error.
* **A progress update:** Remove the `tool_reference` blocks. If the result has no other content, remove the result too. If that leaves the `user` message empty, don’t send the request. Send the call’s next result when it’s ready.
* **A late result that ends the call:** Remove the `tool_reference` blocks. If that leaves the result with no `content`, add short text to its `content` that says how the call ended.

In the last two cases, Claude might need the blocks. If so, [turn the call into an ordinary call](https://platform.claude.com/docs/en/agents-and-tools/tool-use/async-tool-errors#turn-async-calls-into-ordinary-calls) instead and put only those blocks in its one final result. Other calls can stay async, and the wait tool stays in `tools`.

Claude doesn’t receive what you remove. [`was sent after the call ended`](https://platform.claude.com/docs/en/agents-and-tools/tool-use/async-tool-errors#was-sent-after-the-call-ended) says how Claude can still get the output.
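This minimal sketch covers the last two cases when Claude doesn’t need the blocks. It assumes that the result is a late result whose `content` is a list of blocks. The function name and the added text are hypothetical.

```python
from typing import Optional


def strip_tool_references(result: dict) -> Optional[dict]:
    """Hypothetical helper: return the fixed late result, or None to remove it."""
    kept = [b for b in result["content"] if b.get("type") != "tool_reference"]
    if kept:
        return {**result, "content": kept}
    if result.get("status") == "running":
        return None  # A progress update with no other content is removed.
    # A result that ends the call needs short text that says how it ended.
    failed = result.get("status") == "failed" or result.get("is_error", False)
    text = "The call failed." if failed else "The call completed."
    return {**result, "content": [{"type": "text", "text": text}]}
```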

**Cause:** A running result or a late result has a `tool_reference` block in its `content`. This applies even if it’s the only block. A call that returns `tool_reference` blocks accepts one result only.

### `cannot be mixed with other content`

Remove the other blocks from the result’s `content` so that it has only the [`tool_reference` blocks](https://platform.claude.com/docs/en/agents-and-tools/tool-use/tool-search-tool#custom-tool-search-implementation).

[`was sent after the call ended`](https://platform.claude.com/docs/en/agents-and-tools/tool-use/async-tool-errors#was-sent-after-the-call-ended) says how Claude can still get the output that you remove.

**Cause:** A tool result can’t have text, an image, or a document beside `tool_reference` blocks. For a running result or a late result, the request returns the [``a `tool_result` that holds a `tool_reference` block``](https://platform.claude.com/docs/en/agents-and-tools/tool-use/async-tool-errors#a-tool-result-that-holds-a-tool-reference-block) error instead.

To avoid the error, answer each call to a tool that can return `tool_reference` blocks with one final result once the tool has finished. Keep other blocks out of that result.

### `` `status` and `is_error` cannot be sent together ``

Keep `status` and remove `is_error` from the block. For a result that failed, set `status` to `"failed"`. [The values of `status`](https://platform.claude.com/docs/en/agents-and-tools/tool-use/make-tool-calls-async#the-values-of-status) says what each value means.

If an SDK helper sets `is_error` for you, build the `tool_result` block yourself without the helper.
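This minimal sketch applies the fix to a block that you hold as a plain `dict`. It assumes that `is_error: true` means that the call failed, so it overrides the block’s `status`. The function name is hypothetical.

```python
def keep_status_only(block: dict) -> dict:
    """Hypothetical helper: remove is_error from a block that also has status."""
    if "status" not in block or "is_error" not in block:
        return block  # The block has at most one of the fields.
    fixed = {key: value for key, value in block.items() if key != "is_error"}
    if block["is_error"]:
        # Assumption: is_error true means that the call failed.
        fixed["status"] = "failed"
    return fixed
```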

**Cause:** One block has both fields. This applies even if `is_error` is `false`.

### ``content cannot be empty if `is_error` is true``

Say what failed in `content`.

**Cause:** A result with `status: "failed"` or `is_error: true` has no `content`, or its `content` is empty.

### ``all content must be type `text` if `is_error` is true``

Send only text in the result’s `content`.

**Cause:** A result with `status: "failed"` or `is_error: true` has a block of another type in `content`, such as an image.

### `Input should be 'running', 'completed' or 'failed'`

Set `status` to one of those three values. [The values of `status`](https://platform.claude.com/docs/en/agents-and-tools/tool-use/make-tool-calls-async#the-values-of-status) says what each means.
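A local check can catch this error and the three before it before you send the request. This minimal sketch covers only those four rules and isn’t the API’s full validation. The function name and the problem descriptions are hypothetical.

```python
STATUSES = {"running", "completed", "failed"}


def result_problems(block: dict) -> list[str]:
    """Hypothetical helper: list status and is_error problems in one tool_result."""
    problems = []
    if "status" in block and "is_error" in block:
        problems.append("status and is_error are both set")
    if "status" in block and block["status"] not in STATUSES:
        problems.append("status has an unknown value")
    if block.get("status") == "failed" or block.get("is_error"):
        content = block.get("content")
        if not content:
            problems.append("a failed result has no content")
        elif isinstance(content, list) and any(b.get("type") != "text" for b in content):
            problems.append("a failed result has content other than text")
    return problems
```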

**Cause:** The block’s `status` has another value.

### `` `tool_use` ids were found without `tool_result` blocks immediately after ``

In the message right after Claude’s response, answer every call of that response ahead of any other content. A wait call needs an answer too. See [Answer a wait call](https://platform.claude.com/docs/en/agents-and-tools/tool-use/make-tool-calls-async#answer-a-wait-call).
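This minimal sketch lists the calls that lack an answer in the right place. It assumes that one `user` message follows each response from Claude, and the function name is hypothetical.

```python
from itertools import takewhile


def unanswered_calls(messages: list[dict]) -> list[str]:
    """Hypothetical helper: return IDs of calls with no result right after them."""
    missing = []
    for index, message in enumerate(messages):
        if message["role"] != "assistant" or isinstance(message["content"], str):
            continue
        calls = [b["id"] for b in message["content"] if b.get("type") == "tool_use"]
        # Assumption: the next message is the user message with the answers.
        reply = messages[index + 1]["content"] if index + 1 < len(messages) else []
        blocks = [] if isinstance(reply, str) else reply
        # Only results ahead of any other content count as answers.
        leading = takewhile(lambda b: b.get("type") == "tool_result", blocks)
        answered = {b["tool_use_id"] for b in leading}
        missing.extend(call for call in calls if call not in answered)
    return missing
```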

**Cause:** A call in one of Claude’s responses has no result in the message right after it or has other content ahead of its result. That call can be the wait call in the last response.

## Late results

Most of the [errors under Results](https://platform.claude.com/docs/en/agents-and-tools/tool-use/async-tool-errors#results) apply to a late result too.

### `each tool_use must have a single result`

Find the two results for one call that have no response from Claude between them in `messages`. The fix depends on the older of the two:

* **It’s the call’s first running result:** If the newer result is final, replace the two results with the newer one alone. If the newer one is running too, remove the newer one and send its output after Claude’s next response.
* **It’s a progress update:** Replace the two results with one block that has the output of both and the `status` of the newer result.
* **It’s a final result:** Drop the newer one. A call accepts no more results after its final result.

[After a response that you leave out](https://platform.claude.com/docs/en/agents-and-tools/tool-use/manage-async-tool-calls#after-a-response-that-you-leave-out) in Manage async tool calls has more detail.
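The three cases can be sketched as one function. It returns the block to keep in place of the two results and, if there is one, the result to send after Claude’s next response. It assumes that you know whether the older result is the call’s first. The function and parameter names are hypothetical.

```python
from typing import Optional


def as_blocks(result: dict) -> list[dict]:
    """Return a result's content as a list of blocks."""
    content = result.get("content") or []
    return [{"type": "text", "text": content}] if isinstance(content, str) else list(content)


def resolve_pair(older: dict, newer: dict, older_is_first: bool) -> tuple[dict, Optional[dict]]:
    """Hypothetical helper: return (block to keep, block to send later)."""
    if older.get("status") != "running":
        return older, None  # The older result is final, so drop the newer one.
    if older_is_first:
        if newer.get("status") == "running":
            return older, newer  # Hold the newer result for a later request.
        return newer, None  # The final result replaces both.
    # A progress update: join the output and keep the newer result's status.
    return {**newer, "content": as_blocks(older) + as_blocks(newer)}, None
```

If the newer result has `status: "failed"`, the joined `content` has to be text only.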

**Cause:** Two results for one call have no response from Claude between them. Two progress updates in a row can cause this. So can a response that you left out because it was empty or because `max_tokens` cut it off.

### `was sent after the call ended`

Drop the result that came after the call’s final result.

Claude doesn’t receive the dropped output. If Claude still needs it, return it from a later tool call, for example, a call to a tool that reports the work’s status.
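This minimal sketch drops every result that follows a call’s final result. It treats any result whose `status` isn’t `"running"` as final, and it assumes that a `user` message left empty should be dropped too. The function name is hypothetical.

```python
def drop_results_after_final(messages: list[dict]) -> list[dict]:
    """Hypothetical helper: remove results that arrive after a call ended."""
    ended = set()  # IDs of calls that have a final result.
    edited = []
    for message in messages:
        if isinstance(message["content"], str):
            edited.append(message)
            continue
        kept = []
        for block in message["content"]:
            if block.get("type") == "tool_result":
                if block["tool_use_id"] in ended:
                    continue  # The call accepts no more results.
                if block.get("status") != "running":
                    ended.add(block["tool_use_id"])
            kept.append(block)
        # Assumption: a user message with no blocks left is dropped.
        if kept or message["role"] != "user":
            edited.append({**message, "content": kept})
    return edited
```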

**Cause:** The call had a running result and then a final result, and this result followed the final one. A call accepts no more results after its final result.

### ``unexpected `tool_use_id` found in `tool_result` blocks``

Search the request’s `messages` for a `tool_use` block whose `id` is the result’s `tool_use_id`:

* **You find one:** The call’s first result was final, so the call was never async, and this is a second result for it. A result with no `status` is final even if its `content` says that the work has only started. Drop the late result. To send more than one result for a call, answer the call with a running result first.
* **You find none because the `tool_use_id` is wrong:** Correct it.
* **You find none because a message thread contains the call:** In the continue request’s first message, put the late result before any text.
* **You find none because the messages that contained the call are gone:** Put them back from your own copy. They have to include the call and its results. With no copy, drop every result of that call. Messages go missing, for example, when you trim the history or drop the messages before a `compaction` block. [Send a late result](https://platform.claude.com/docs/en/agents-and-tools/tool-use/make-tool-calls-async#send-a-late-result) says what to keep.

[`was sent after the call ended`](https://platform.claude.com/docs/en/agents-and-tools/tool-use/async-tool-errors#was-sent-after-the-call-ended) says how Claude can still get the output of a result that you drop.
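The search can be sketched as follows. The sketch assumes that `messages` hold the whole conversation, which isn’t the case for a continue request on a message thread. It can’t tell a wrong ID from a missing message, so check those two causes yourself. The function name and the labels are hypothetical.

```python
def unexpected_results(messages: list[dict]) -> list[tuple[str, str]]:
    """Hypothetical helper: return (tool_use_id, reason) for each unexpected result."""
    calls = set()
    first_status = {}  # Maps a call's ID to the status of its first result.
    found = []
    # Assumption: messages hold the whole conversation.
    for message in messages:
        if isinstance(message["content"], str):
            continue
        for block in message["content"]:
            if block.get("type") == "tool_use":
                calls.add(block["id"])
            elif block.get("type") == "tool_result":
                call_id = block["tool_use_id"]
                if call_id not in calls:
                    found.append((call_id, "no such call"))
                elif call_id not in first_status:
                    first_status[call_id] = block.get("status")
                elif first_status[call_id] != "running":
                    found.append((call_id, "call was never async"))
    return found
```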

**Cause:** The result isn’t a call’s first result, and no async call in `messages` has its `tool_use_id`.

### `` `tool_result` blocks must come before other content ``

The fix depends on where the other content is:

* **In the same `user` message as the late result:** Move that message’s `tool_result` blocks ahead of the other content.
* **In its own `user` message right before the late result:** Move that content after the results or drop it.
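One way to handle both cases is to join consecutive `user` messages and then move the results to the front. This minimal sketch assumes that you want to keep the other content instead of dropping it. The function name is hypothetical.

```python
def results_first(messages: list[dict]) -> list[dict]:
    """Hypothetical helper: put tool_result blocks ahead of other user content."""
    merged = []
    for message in messages:
        if message["role"] != "user":
            merged.append(message)
            continue
        content = message["content"]
        blocks = [{"type": "text", "text": content}] if isinstance(content, str) else list(content)
        if merged and merged[-1]["role"] == "user":
            merged[-1]["content"].extend(blocks)  # Join consecutive user messages.
        else:
            merged.append({**message, "content": blocks})

    for message in merged:
        if message["role"] == "user":
            # False sorts before True, and the stable sort keeps the order in each group.
            message["content"].sort(key=lambda b: b.get("type") != "tool_result")
    return merged
```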

**Cause:** Other content, such as text or an image, comes before a late result. The API merges consecutive `user` messages, so content in the message before counts too.

## Next steps

<CardGroup cols={2}>
  <Card title="Claude API errors" icon="info" href="https://platform.claude.com/docs/en/api/errors">
    Look up an error that isn’t on this page and see which errors to retry.
  </Card>
</CardGroup>