---
title: Async tools
url: https://platform.claude.com/docs/en/agents-and-tools/tool-use/async-tools
description: Answer a slow tool call on the Messages API right away, let Claude keep working, and send the tool's result when it's ready.
featureMetadata:
  status: stable
  zdr:
    eligibility: eligible
    note: Restrictions apply to [Covered Models](https://platform.claude.com/docs/en/manage-claude/api-and-data-retention#model-specific-data-retention-requirements). Without a message thread, async tools add no storage of their own. On a message thread, which isn't ZDR eligible, the thread's own retention applies to the whole conversation, running calls included.
  supportedModels:
    - claude-fable-5-2
    - claude-mythos-5-2
    - claude-fable-5-1
    - claude-mythos-5-1
    - claude-fable-5
    - claude-mythos-5
    - claude-opus-5-6
    - claude-opus-5-5
    - claude-opus-5
    - claude-sonnet-5-6
    - claude-sonnet-5-5
    - claude-sonnet-5
    - claude-haiku-5-5
    - claude-opus-4-8
  supportedPlatforms:
    Claude API: stable
    Amazon Bedrock: stable
    Amazon Bedrock (bedrock-runtime):
      availability: stable
      note: Through InvokeModel only (not Converse). Not available in AWS GovCloud.
    Claude Platform on AWS: stable
    Claude Models on Google Cloud (Anthropic managed): stable
    Claude Models on Google Cloud (Google managed): stable
    Microsoft Foundry: stable
---

Your coding agent starts a long test run, and a moment later the user asks a quick question. Claude can’t answer or do other work until the tests finish, so the user stares at a spinner for minutes.

With async tools on the Messages API, your application answers the slow call right away, and Claude keeps working. You send the tool’s result when it’s ready. While the tool runs, Claude can call your other tools, tell the user what’s happening, and answer the user’s next message. See [Show Claude’s text to the user](https://platform.claude.com/docs/en/agents-and-tools/tool-use/manage-async-tool-calls#show-claudes-text-to-the-user).

Async tools are for [custom tools](https://platform.claude.com/docs/en/agents-and-tools/tool-use/define-tools) that take minutes, such as a test run, a build, or a job on another system. Without async tools, Claude gets no results until the slow tool returns, not even from quicker tools that it called at the same time. For a tool that returns in seconds, an ordinary result is simpler, because sending the result later usually costs an extra request and response.

To have Anthropic run the tool loop for you, see [Async tools in Claude Managed Agents](https://platform.claude.com/docs/en/managed-agents/async-tools).

Read [Handle async tool output safely](https://platform.claude.com/docs/en/agents-and-tools/tool-use/handle-async-tool-output-safely) before you build. That matters most if a tool takes a risky step, such as a deploy or a payment.

## How async tools work

An ordinary tool call gets one result, and the conversation stops until that result arrives. An async call gets more than one result. The first says that the call is still running, so the conversation goes on while the tool runs.

![Claude calls a slow tool, your app reports that it's running, and the conversation goes on until the outcome arrives.](https://platform.claude.com/docs/images/async-tool-call.svg)

The diagram shows a sequence between a slow tool, your app, and Claude. Claude calls the slow tool with a `tool_use` block. Your app starts the work, which runs for minutes, and sends Claude a `tool_result` block that says the call is still running. The conversation goes on: Claude can make other calls and reply to the user, and then it waits or ends its turn. When the tool returns its output, your app sends the outcome in another `tool_result` block, and Claude answers.
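A minimal sketch of that sequence as a `messages` list, for the case where Claude ends its turn instead of waiting. The tool name `run_tests`, its input, the call ID, and all message text are hypothetical. The sketch assumes that both results point to the call through the same `tool_use_id`.

```python
# Hypothetical call ID, tool name, input, and text, for illustration only.
CALL_ID = "toolu_example_01"

messages = [
    {"role": "user", "content": "Run the test suite."},
    # Claude calls the slow tool.
    {
        "role": "assistant",
        "content": [
            {
                "type": "tool_use",
                "id": CALL_ID,
                "name": "run_tests",
                "input": {"path": "tests/"},
            }
        ],
    },
    # Your app starts the work and answers right away: the call stays open.
    {
        "role": "user",
        "content": [
            {
                "type": "tool_result",
                "tool_use_id": CALL_ID,
                "status": "running",
                "content": "Test run started.",
            }
        ],
    },
    # Claude replies to the user and ends its turn while the tests run.
    {
        "role": "assistant",
        "content": [{"type": "text", "text": "The tests are running."}],
    },
    # Minutes later, a result without status "running" ends the call.
    # Assumption: it reuses the same tool_use_id.
    {
        "role": "user",
        "content": [
            {
                "type": "tool_result",
                "tool_use_id": CALL_ID,
                "content": "All tests passed.",
            }
        ],
    },
]
```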

When Claude has nothing else to do or say until a result arrives, it calls the [wait tool](https://platform.claude.com/docs/en/agents-and-tools/tool-use/make-tool-calls-async#declare-the-wait-tool), which your application declares and answers. Claude can also end its turn, for example, to answer the user. Either way, the slow tool’s call keeps running until its outcome arrives in a later message.
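One way a tool loop could tell these cases apart is sketched here. The wait tool’s name is `"wait"`. The `next_step` helper and the step labels it returns are hypothetical. The response is treated as a plain dictionary.

```python
# The wait tool is declared as {"type": "wait_20261101", "name": "wait"}.
WAIT_TOOL_NAME = "wait"


def next_step(response: dict, running_ids: set[str]) -> str:
    """Hypothetical helper: label what the app does after one response."""
    calls = [b for b in response["content"] if b["type"] == "tool_use"]
    if any(call["name"] != WAIT_TOOL_NAME for call in calls):
        # At least one call is to another tool, so the app has tools to run.
        return "run_tools"
    if calls:
        # Only the wait tool was called: wait for a result, then answer it.
        return "wait_for_result"
    # No tool calls: Claude ended its turn, but async calls may still run.
    return "keep_tracking" if running_ids else "done"


text_only = {"content": [{"type": "text", "text": "The tests are running."}]}
print(next_step(text_only, {"toolu_example_01"}))  # prints "keep_tracking"
```

The last branch matters because a response with no tool calls doesn’t mean the work is finished.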

The API keeps no connection open during a wait, measures no timeout, and doesn’t report which calls are running. It reads a call’s state only from the conversation. Your application runs the work, keeps track of the running calls, does the waiting, and sends each result when it’s ready.
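A minimal sketch of those application-side duties, assuming the work runs in threads inside one process. The `RunningCalls` class, its methods, and the result text are hypothetical. A job on another system would need polling or a callback in place of a thread.

```python
from concurrent.futures import FIRST_COMPLETED, Future, ThreadPoolExecutor, wait
from typing import Callable


class RunningCalls:
    """Hypothetical tracker for async calls that the app has started."""

    def __init__(self) -> None:
        self._pool = ThreadPoolExecutor()
        self._futures: dict[str, Future] = {}

    def start(self, call_id: str, work: Callable[[], object]) -> dict:
        """Start the work in a thread and return a running result."""
        self._futures[call_id] = self._pool.submit(work)
        return {
            "type": "tool_result",
            "tool_use_id": call_id,
            "status": "running",
            "content": "Started.",  # Assumed wording.
        }

    def collect(self, timeout: float) -> list[dict]:
        """Wait up to `timeout` seconds; return final results for finished calls."""
        # The API measures no timeout, so the app chooses its own.
        wait(list(self._futures.values()), timeout=timeout,
             return_when=FIRST_COMPLETED)
        results = []
        for call_id, future in list(self._futures.items()):
            if not future.done():
                continue  # Still running: keep tracking it.
            del self._futures[call_id]
            block = {"type": "tool_result", "tool_use_id": call_id}
            error = future.exception()
            if error is None:
                block["content"] = str(future.result())
            else:
                # A failure is also a final result, so the call ends.
                block["content"] = f"Tool failed: {error}"
                block["status"] = "failed"
            results.append(block)
        return results


calls = RunningCalls()
first = calls.start("toolu_example_01", lambda: "All tests passed.")
final = calls.collect(timeout=5.0)
```

If the timeout passes before any call finishes, `collect` returns an empty list and the calls stay tracked. This tracker lives in memory, so a restart would lose it.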

### Terms

Results differ in two ways: when you send them and whether they end the call. The pages about async tools use these terms:

* The **first result** of a call is the one in the `user` message right after the call. A **late result** is any later result for the same call.
* A **running result** is a `tool_result` block with `status: "running"`, and it leaves the call open. A **final result** is any other `tool_result` block, and it ends the call.
* An **async call** is a call whose first result is a running result. It’s **running** until its final result is in `messages`.
* A **progress update** is a late result that is a running result.
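These definitions can be sketched as code that reads only the conversation. The helper names, call ID, and text are hypothetical, and the sketch assumes a well-formed `messages` list in which the earliest result for each `tool_use_id` is its first result.

```python
def classify_results(messages: list[dict]) -> list[tuple[str, str, str]]:
    """Hypothetical helper: label each result as (call ID, timing, effect)."""
    seen: set[str] = set()
    labels = []
    for message in messages:
        if message["role"] != "user" or isinstance(message["content"], str):
            continue  # Plain text and assistant messages hold no results.
        for block in message["content"]:
            if block["type"] != "tool_result":
                continue
            call_id = block["tool_use_id"]
            # Assumption: the earliest result seen is the first result.
            timing = "late" if call_id in seen else "first"
            effect = "running" if block.get("status") == "running" else "final"
            seen.add(call_id)
            labels.append((call_id, timing, effect))
    return labels


def running_calls(messages: list[dict]) -> set[str]:
    """Return async calls whose final result isn't in `messages` yet."""
    labels = classify_results(messages)
    started = {c for c, t, e in labels if t == "first" and e == "running"}
    ended = {c for c, _, e in labels if e == "final"}
    return started - ended


def result(text: str, **extra: str) -> dict:
    """Build a user message that holds one result for a hypothetical call."""
    block = {"type": "tool_result", "tool_use_id": "toolu_a", "content": text}
    return {"role": "user", "content": [{**block, **extra}]}


# Assistant messages are left out to keep the example short.
history = [
    result("Started.", status="running"),    # first, running
    result("Half done.", status="running"),  # late, running: a progress update
    result("All tests passed."),             # late, final
]
print(running_calls(history[:2]))  # prints {'toolu_a'}
print(running_calls(history))      # prints set()
```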

## Choose your path

* [Make tool calls async](https://platform.claude.com/docs/en/agents-and-tools/tool-use/make-tool-calls-async): You have a tool loop and want a slow tool’s calls to run async.
* [Build an async tool loop](https://platform.claude.com/docs/en/agents-and-tools/tool-use/async-tool-loop): You want to learn by building one complete program.
* [Handle async tool output safely](https://platform.claude.com/docs/en/agents-and-tools/tool-use/handle-async-tool-output-safely): Your tools return text from outside your control, or take a risky step.
* [Manage async tool calls](https://platform.claude.com/docs/en/agents-and-tools/tool-use/manage-async-tool-calls): Your loop works, and you want to send progress updates, show Claude’s text to the user, or end a call early.
* [Async tools with other features](https://platform.claude.com/docs/en/agents-and-tools/tool-use/async-tools-with-other-features): You use another feature, such as prompt caching, compaction, or message threads, and want to check how it works with async tools.
* [Async tool errors](https://platform.claude.com/docs/en/agents-and-tools/tool-use/async-tool-errors): A request that uses async tools returned a 400 error.

## Availability

Async tools are available on select models, which vary by platform, and are eligible for zero data retention (ZDR) with restrictions.

### API support

* **[Messages API](https://platform.claude.com/docs/en/build-with-claude/working-with-messages)**: Answer a tool call with a `tool_result` block whose `status` is `"running"` and declare the wait tool in `tools`.

#### Claude API, [Claude Models on Google Cloud (Anthropic managed)](https://platform.claude.com/docs/en/build-with-claude/claude-models-on-google-cloud/anthropic-managed), [Claude Models on Google Cloud (Google managed)](https://platform.claude.com/docs/en/build-with-claude/claude-models-on-google-cloud/google-managed), [Microsoft Foundry (hosted on Anthropic)](https://platform.claude.com/docs/en/build-with-claude/claude-in-microsoft-foundry)

| API | Status | Models |
| ----- | ----- | ----- |
| [Messages API](https://platform.claude.com/docs/en/build-with-claude/working-with-messages) | Available | [Claude Fable 5.2](https://platform.claude.com/docs/en/models/fable-5-2/overview), [Claude Mythos 5.2](https://platform.claude.com/docs/en/models/mythos-5-2/overview), [Claude Fable 5.1](https://platform.claude.com/docs/en/models/fable-5-1/overview), [Claude Mythos 5.1](https://platform.claude.com/docs/en/models/mythos-5-1/overview), [Claude Fable 5](https://platform.claude.com/docs/en/models/fable-5/overview), [Claude Mythos 5](https://platform.claude.com/docs/en/models/mythos-5/overview), [Claude Opus 5.6](https://platform.claude.com/docs/en/models/opus-5-6/overview), [Claude Opus 5.5](https://platform.claude.com/docs/en/models/opus-5-5/overview), [Claude Opus 5](https://platform.claude.com/docs/en/models/opus-5/overview), [Claude Opus 4.8](https://platform.claude.com/docs/en/models/opus-4-8/overview), [Claude Sonnet 5.6](https://platform.claude.com/docs/en/models/sonnet-5-6/overview), [Claude Sonnet 5.5](https://platform.claude.com/docs/en/models/sonnet-5-5/overview), [Claude Sonnet 5](https://platform.claude.com/docs/en/models/sonnet-5/overview), [Claude Haiku 5.5](https://platform.claude.com/docs/en/models/haiku-5-5/overview) |

#### [Amazon Bedrock](https://platform.claude.com/docs/en/build-with-claude/claude-in-amazon-bedrock)

| API | Status | Models |
| ----- | ----- | ----- |
| [Messages API](https://platform.claude.com/docs/en/build-with-claude/working-with-messages) | Available | Claude Fable 5.1, Claude Mythos 5.1, Claude Fable 5, Claude Mythos 5, Claude Opus 5.5, Claude Opus 5, Claude Opus 4.8, Claude Sonnet 5.5, Claude Sonnet 5, Claude Haiku 5.5 |

#### [Amazon Bedrock (bedrock-runtime)](https://platform.claude.com/docs/en/build-with-claude/claude-on-amazon-bedrock-legacy)

| API | Status | Models |
| ----- | ----- | ----- |
| [Messages API](https://platform.claude.com/docs/en/build-with-claude/working-with-messages) | Available<sup>1</sup> | Claude Fable 5.2, Claude Mythos 5.2, Claude Fable 5.1, Claude Mythos 5.1, Claude Fable 5, Claude Opus 5.6, Claude Opus 5.5, Claude Opus 5, Claude Opus 4.8, Claude Sonnet 5.6, Claude Sonnet 5.5, Claude Sonnet 5, Claude Haiku 5.5 |

1. Through InvokeModel only (not Converse). Not available in AWS GovCloud.

#### [Claude Platform on AWS](https://platform.claude.com/docs/en/build-with-claude/claude-platform-on-aws)

| API | Status | Models |
| ----- | ----- | ----- |
| [Messages API](https://platform.claude.com/docs/en/build-with-claude/working-with-messages) | Available | Claude Fable 5.2, Claude Fable 5.1, Claude Fable 5, Claude Opus 5.6, Claude Opus 5.5, Claude Opus 5, Claude Opus 4.8, Claude Sonnet 5.6, Claude Sonnet 5.5, Claude Sonnet 5, Claude Haiku 5.5 |

#### [Microsoft Foundry (hosted on Azure)](https://platform.claude.com/docs/en/build-with-claude/claude-in-microsoft-foundry)

| API | Status | Models |
| ----- | ----- | ----- |
| [Messages API](https://platform.claude.com/docs/en/build-with-claude/working-with-messages) | Available | Claude Opus 5.5, Claude Opus 5, Claude Opus 4.8, Claude Sonnet 5.6, Claude Sonnet 5.5, Claude Sonnet 5, Claude Haiku 5.5 |

On the Claude API, you can check in code whether a model supports async tools before you send a request: read the model’s `capabilities.async_tools.supported` value from the Models API. [Using the Models API](https://platform.claude.com/docs/en/models/overview#using-the-models-api) describes the field.
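A minimal sketch of that check, using only the standard library. Both helper names are hypothetical.

```python
import json
import os
import urllib.request


def fetch_model(model_id: str) -> dict:
    """Hypothetical helper: fetch one model's record from the Models API."""
    request = urllib.request.Request(
        f"https://api.anthropic.com/v1/models/{model_id}",
        headers={
            "x-api-key": os.environ["ANTHROPIC_API_KEY"],
            "anthropic-version": "2026-10-21",
        },
    )
    with urllib.request.urlopen(request, timeout=30) as response:
        return json.load(response)


def supports_async_tools(model: dict) -> bool:
    """Read capabilities.async_tools.supported from a model record."""
    capabilities = model.get("capabilities") or {}
    async_tools = capabilities.get("async_tools") or {}
    return async_tools.get("supported") is True
```

For example, call `supports_async_tools(fetch_model("claude-opus-5-5"))` once at startup, and send ordinary results if it returns `False`.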

### Data handling

See the [Data handling overview](https://platform.claude.com/docs/en/manage-claude/api-and-data-retention#feature-eligibility).

| Item | Zero data retention | HIPAA |
| ----- | ----- | ----- |
| Status | Eligible (restrictions apply to [Covered Models](https://platform.claude.com/docs/en/manage-claude/api-and-data-retention#model-specific-data-retention-requirements)) | Not eligible |
| Details | Without a message thread, async tools add no storage of their own. On a message thread, which isn’t ZDR eligible, the thread’s own retention applies to the whole conversation, running calls included. | — |

Applicable endpoints:

* `/v1/messages` with the wait tool or `status: "running"` tool results