---
title: Async tools with other features
url: https://platform.claude.com/docs/en/agents-and-tools/tool-use/async-tools-with-other-features
description: Check whether a Messages API feature works with async tools, and which rules apply when it does.
---

This page lists how other Messages API features work with [async tools](https://platform.claude.com/docs/en/agents-and-tools/tool-use/async-tools).

## Feature support

For definitions of the terms that this page uses, see [Terms](https://platform.claude.com/docs/en/agents-and-tools/tool-use/async-tools#terms) in Async tools.

This table shows which other features work with async tools and how:

| Feature | With async tools |
| ----- | ----- |
| [Prompt caching](https://platform.claude.com/docs/en/build-with-claude/prompt-caching) | Supported: see [what affects the cache](https://platform.claude.com/docs/en/agents-and-tools/tool-use/async-tools-with-other-features#prompt-caching). |
| [Preserved thinking](https://platform.claude.com/docs/en/build-with-claude/preserved-thinking) | Supported: see [which edits fail the prefix check](https://platform.claude.com/docs/en/agents-and-tools/tool-use/async-tools-with-other-features#preserved-thinking). |
| [Forcing tool use](https://platform.claude.com/docs/en/agents-and-tools/tool-use/define-tools#forcing-tool-use) | Supported where the model and the thinking setting allow forced tool use. A forced choice [can pick the wait tool](https://platform.claude.com/docs/en/agents-and-tools/tool-use/make-tool-calls-async#declare-the-wait-tool). |
| [Structured outputs](https://platform.claude.com/docs/en/build-with-claude/structured-outputs) | Supported: see [how to tell when the work has finished](https://platform.claude.com/docs/en/agents-and-tools/tool-use/async-tools-with-other-features#structured-outputs). |
| [Token counting](https://platform.claude.com/docs/en/build-with-claude/token-counting) | Supported, by the same rules as a Messages request. A count includes the wait tool, the text that the API adds to results, and any call that Claude still receives after a compaction summary. |
| [Context editing](https://platform.claude.com/docs/en/build-with-claude/context-editing) | Supported. `clear_tool_uses_20250919` leaves every async call and all its results in place, even after the call has ended. That [affects the cache](https://platform.claude.com/docs/en/agents-and-tools/tool-use/async-tools-with-other-features#prompt-caching). |
| [Compaction on demand](https://platform.claude.com/docs/en/build-with-claude/compaction-on-demand) | Not available. With a running result or a late result in `messages`, a request that sets `compaction` returns a 400 error, even after every call has ended. |
| [Compaction at a token threshold](https://platform.claude.com/docs/en/build-with-claude/compaction-threshold) | Supported. The `compact_20260112` edit is separate from the `compaction` parameter, so the limit on compaction on demand doesn’t apply to it. See [which messages to keep](https://platform.claude.com/docs/en/agents-and-tools/tool-use/async-tools-with-other-features#compaction-at-a-token-threshold). |
| [Message threads](https://platform.claude.com/docs/en/build-with-claude/message-threads) | Supported with limits: see [Async tools on a message thread](https://platform.claude.com/docs/en/agents-and-tools/tool-use/async-tools-with-other-features#async-tools-on-a-message-thread). |
| [Mid-conversation tool changes](https://platform.claude.com/docs/en/build-with-claude/mid-conversation-system-messages#mid-conversation-tool-changes) | Supported: see [what applies to a tool that you add or withdraw](https://platform.claude.com/docs/en/agents-and-tools/tool-use/async-tools-with-other-features#mid-conversation-tool-changes). |
| [Server-side fallback](https://platform.claude.com/docs/en/build-with-claude/refusals-and-fallback/server-side-fallback) | Supported with limits: see [Fallback models](https://platform.claude.com/docs/en/agents-and-tools/tool-use/async-tools-with-other-features#fallback-models). |
| [Server tools](https://platform.claude.com/docs/en/agents-and-tools/tool-use/server-tools), the [MCP connector](https://platform.claude.com/docs/en/agents-and-tools/mcp-connector), and [programmatic tool calling](https://platform.claude.com/docs/en/agents-and-tools/tool-use/programmatic-tool-calling) | Supported with limits. Their calls [can’t be async](https://platform.claude.com/docs/en/agents-and-tools/tool-use/make-tool-calls-async#which-calls-can-be-async). For what to send beside them, see [With server tools in the request](https://platform.claude.com/docs/en/agents-and-tools/tool-use/async-tools-with-other-features#with-server-tools-in-the-request). |
| [Advisor tool](https://platform.claude.com/docs/en/agents-and-tools/tool-use/advisor-tool) | Supported. The advisor’s `model` must [support async tools](https://platform.claude.com/docs/en/agents-and-tools/tool-use/async-tools#availability-feature-support) if the request has the wait tool, a running result, or a late result. Otherwise, the request returns a 400 error. |
| [Inference hooks](https://platform.claude.com/docs/en/manage-claude/inference-hooks) | Available only to Claude Enterprise organizations: see [Current limitations](https://platform.claude.com/docs/en/manage-claude/inference-hooks#current-limitations). For what an AI security server receives, see [What the transcript contains](https://platform.claude.com/docs/en/manage-claude/inference-hooks-endpoint#what-the-transcript-contains). |
| [Batch processing](https://platform.claude.com/docs/en/build-with-claude/batch-processing) | Not available. In a batch, a request with the wait tool or `status` ends with an `errored` result. |
| [Tool runner (SDK)](https://platform.claude.com/docs/en/agents-and-tools/tool-use/tool-runner) | Not available. Call the Messages API directly as in [Build an async tool loop](https://platform.claude.com/docs/en/agents-and-tools/tool-use/async-tool-loop). |
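
Three rows in the table describe combinations that fail, and you can catch them before you send a request. The following minimal sketch assumes that your application already knows what each request contains. `RequestPlan`, its fields, and `find_conflicts` are hypothetical names, not part of the API or an SDK.

```python
from dataclasses import dataclass
from typing import Optional


@dataclass
class RequestPlan:
    """Hypothetical summary of a request, filled in by your application."""

    has_wait_tool: bool = False
    # True if such a result is anywhere in `messages`, even for a call that ended.
    has_running_or_late_result: bool = False
    has_status_field: bool = False
    sets_compaction: bool = False
    in_batch: bool = False
    # None means that the request has no advisor tool.
    advisor_supports_async: Optional[bool] = None


def find_conflicts(plan: RequestPlan) -> list:
    """Return a label for each table row that this request would violate."""
    conflicts = []
    # Compaction on demand: the request returns a 400 error.
    if plan.sets_compaction and plan.has_running_or_late_result:
        conflicts.append("compaction")
    # Advisor tool: the request returns a 400 error.
    uses_async = plan.has_wait_tool or plan.has_running_or_late_result
    if uses_async and plan.advisor_supports_async is False:
        conflicts.append("advisor")
    # Batch processing: the request ends with an `errored` result.
    if plan.in_batch and (plan.has_wait_tool or plan.has_status_field):
        conflicts.append("batch")
    return conflicts
```

An empty list means only that these three rules pass. The rows marked as supported with limits have their own rules.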

## Prompt caching

A late result goes at the end of `messages`, so it usually changes nothing that is already cached. These things affect the cache:

* **An empty or missing response.** After an empty response or [a response that you leave out](https://platform.claude.com/docs/en/agents-and-tools/tool-use/manage-async-tool-calls#after-a-response-that-you-leave-out), a late result can invalidate the cache from the previous result onward.
* **A response that ends at a `compaction` block.** A late result right after such a response can invalidate the cache, starting at the call’s latest result before the block.
* **Adding the wait tool.** It changes `tools`, which invalidates the cache. Declare it on the first request.
* **Tool result clearing.** `clear_tool_uses_20250919` leaves an async call’s results in place, so they can keep the prompt over an `input_tokens` trigger (the default trigger type). Each new ordinary result can then make the edit clear an older one, which invalidates the cache each time. Set `clear_at_least` to clear in larger batches.
* **A long wait.** A wait that outlasts the cache’s lifetime loses the cache.
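
For tool result clearing, a minimal sketch of an edit that sets `clear_at_least` might look like this. The token counts are placeholders, `tool_clearing_edit` is a hypothetical helper, and the nested `type` and `value` layout is an assumption to check against the Context editing page.

```python
def tool_clearing_edit(trigger_tokens: int, batch_tokens: int) -> dict:
    """Hypothetical helper: build a tool result clearing edit."""
    return {
        "type": "clear_tool_uses_20250919",
        # Assumed layout: clearing can start once the prompt passes this size.
        "trigger": {"type": "input_tokens", "value": trigger_tokens},
        # Assumed layout: the minimum amount that one clearing should remove.
        "clear_at_least": {"type": "input_tokens", "value": batch_tokens},
    }


# Placeholder values: tune them to the size of your tool results.
context_management = {"edits": [tool_clearing_edit(100_000, 20_000)]}
```

A larger `clear_at_least` value trades a longer prompt between clearings for fewer cache invalidations.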

To keep the cache during a long wait, resend the request that Claude answered with the wait call, with `max_tokens: 0`, before the cache expires. [Pre-warming the cache](https://platform.claude.com/docs/en/build-with-claude/prompt-caching#pre-warming-the-cache) lists the requests that can’t use `max_tokens: 0`.
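
The following sketch repeats that request until the wait is over. It assumes a hypothetical `send` function that posts a request body to the Messages API, and a `done` event that your code sets when it has a result to send. `keep_cache_warm` and `interval_s` are hypothetical names.

```python
import threading
from typing import Callable


def keep_cache_warm(
    previous_request: dict,
    send: Callable[[dict], object],  # hypothetical: posts a request body
    done: threading.Event,  # set by your code when the wait is over
    interval_s: float,  # choose a value shorter than the cache lifetime
) -> int:
    """Resend the previous request with max_tokens 0 until `done` is set."""
    # Copy the request and change only max_tokens, so the prompt stays the same.
    warm_request = {**previous_request, "max_tokens": 0}
    refreshes = 0
    # Event.wait returns False on a timeout and True once the event is set.
    while not done.wait(timeout=interval_s):
        send(warm_request)
        refreshes += 1
    return refreshes
```

Waiting on an event instead of sleeping ends the loop as soon as the result is ready.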

## Preserved thinking

Running results and late results are new content at the end of the conversation, so they pass the [prefix check](https://platform.claude.com/docs/en/build-with-claude/preserved-thinking/prefix-checks). Some edits can fail it, such as these:

* Adding the wait tool entry or editing it
* Editing a result that comes before a response with a thinking block
* Dropping or editing a call that was still running at a [compaction summary](https://platform.claude.com/docs/en/build-with-claude/compaction-threshold), or that call’s latest result before the summary

The [outcome of a failed prefix check](https://platform.claude.com/docs/en/build-with-claude/preserved-thinking/prefix-checks#outcomes) depends on the model.
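
One way to catch these edits early is to confirm that each request only appends to the previous one. This sketch is a simple local guard, not the API’s prefix check: it compares only `tools` and `messages`, and it can flag edits that the API accepts. `is_append_only` is a hypothetical name.

```python
def is_append_only(previous: dict, current: dict) -> bool:
    """Hypothetical guard: True if `current` only adds messages at the end."""
    # Adding or editing the wait tool entry changes `tools`.
    if previous.get("tools") != current.get("tools"):
        return False
    # Every earlier message must still be present, unchanged, and in order.
    earlier = previous["messages"]
    return current["messages"][: len(earlier)] == earlier
```

Store a deep copy of each request as `previous`. If both requests share the same message objects, an edit in place changes both and the guard misses it.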

## Structured outputs

With [structured outputs](https://platform.claude.com/docs/en/build-with-claude/structured-outputs), Claude can end its turn while a call is running, so a JSON response isn’t always the final answer. Give your schema a field that says whether the work has finished, or check your own running calls before you treat the response as final.
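
The following sketch combines both checks. The `finished` and `answer` fields, `ANSWER_SCHEMA`, and `is_final` are hypothetical, and it assumes that your application tracks the IDs of its running calls.

```python
import json

# Hypothetical schema: `finished` and `answer` are example field names.
ANSWER_SCHEMA = {
    "type": "object",
    "properties": {
        "finished": {
            "type": "boolean",
            "description": "True only if no tool call is still running.",
        },
        "answer": {"type": "string"},
    },
    "required": ["finished", "answer"],
    "additionalProperties": False,
}


def is_final(response_text: str, running_call_ids: set) -> bool:
    """True if Claude reports that it finished and no tracked call is running."""
    reported_finished = json.loads(response_text)["finished"]
    return reported_finished and not running_call_ids
```

The schema field reports Claude’s view of the work, while your own set of running calls is the record of what is still in progress.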

## Compaction at a token threshold

Normally, you can drop the messages that come before a `compaction` block. If an async call was still running at the block, keep those messages so that the call can still accept results, and keep them even after the call ends. For the full rules, including when you can drop the messages again, see [When an async tool call is still running](https://platform.claude.com/docs/en/build-with-claude/compaction-threshold#when-an-async-tool-call-is-still-running) in Compaction at a token threshold.
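
A conservative sketch of that choice follows. It assumes that your application sets a flag when a `compaction` block arrives while a call is running, and that the flag stays set after the call ends. `messages_to_send` and the flag are hypothetical, and the sketch leaves out the rules for dropping the messages again.

```python
def messages_to_send(messages: list, call_was_running_at_block: bool) -> list:
    """Hypothetical helper: drop messages before the last compaction block if safe."""
    # Assumed flag: set when the block arrived and not cleared when the call ends.
    if call_was_running_at_block:
        return list(messages)
    # Search from the end for the latest message that has a compaction block.
    for index in range(len(messages) - 1, -1, -1):
        content = messages[index]["content"]
        if isinstance(content, list) and any(
            block.get("type") == "compaction" for block in content
        ):
            return messages[index:]
    # Without a compaction block, there is nothing to drop.
    return list(messages)
```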

## Async tools on a message thread

A message thread is short-lived (see [How long a thread lasts](https://platform.claude.com/docs/en/build-with-claude/message-threads#lifetime)), so a call that runs for minutes can outlive the thread. The request with its late result then returns a 404 error. If that would happen to most of your late results, send the conversation without `thread`.

A thread starts with a create request, and each later request is a continue request. Follow these rules:

* **Declare the wait tool on the create request.** A continue request can’t send `tools`. If you didn’t declare it, replay the conversation in a new create request that does. That changes `tools`, so on some models you [leave out `thinking` blocks](https://platform.claude.com/docs/en/build-with-claude/message-threads#what-to-send).
* **Put a late result first.** Send a running result or a late result on a continue request like any other new message. A late result goes in the request’s first message, before any text. Anywhere else in `messages`, it can cause a 404 error or the [`unexpected tool_use_id` error](https://platform.claude.com/docs/en/agents-and-tools/tool-use/async-tool-errors#unexpected-tool-use-id-found-in-tool-result-blocks).
* **Plan for a 404 error.** A continue request that sends a result can return a 404 error with the code `thread_not_found`. Plan for it each time you send a late result. It can happen even on a thread that you have just used. Some threads don’t accept late results at all, and only this error tells you so.
* **Replay to recover.** [Replay the conversation](https://platform.claude.com/docs/en/build-with-claude/message-threads#recover) from your own copy in a new create request that includes the result. A create request accepts every result that a request without `thread` accepts. The new thread can expire too, and on some threads each request with a later result returns the error again.
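
The last three rules can be sketched as one function. `continue_thread`, `create_thread`, and `ThreadNotFound` are hypothetical wrappers around your HTTP client, not SDK names. The sketch assumes that `create_thread` declares the wait tool and that `history` is your own full copy of the conversation.

```python
from typing import Callable


class ThreadNotFound(Exception):
    """Hypothetical: raised for a 404 error with the code thread_not_found."""


def send_late_results(
    history: list,
    late_results: list,
    continue_thread: Callable[[list], dict],  # hypothetical continue request
    create_thread: Callable[[list], dict],  # hypothetical create request
    text: str = "",
) -> dict:
    """Send late results on the thread, and replay the conversation on a 404."""
    # Late results go in the first message, before any text.
    content = list(late_results)
    if text:
        content.append({"type": "text", "text": text})
    message = {"role": "user", "content": content}
    try:
        return continue_thread([message])
    except ThreadNotFound:
        # Replay from your own copy, with the result in the create request.
        return create_thread(history + [message])
```

Use the same path for every late result, because the new thread can return the error too.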

Expect the `thread_not_found` error for these results:

* A running result or a late result for a tool that a `tool_addition` block defined
* A late result on a thread that starts at a `compaction` block
* A running result or a late result after a response with an [unfinished server tool call](https://platform.claude.com/docs/en/agents-and-tools/tool-use/async-tools-with-other-features#with-server-tools-in-the-request), MCP connector call, or run of Claude’s code
* A late result after a response that ended the turn, if the thread’s `tools` includes a server tool
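
If you can tell in advance that a result matches one of these cases, you can skip the continue request and replay right away. This sketch encodes the four cases, assuming that your application tracks the facts passed in. The function name, its parameters, and the `kind` labels are hypothetical.

```python
def expect_thread_not_found(
    kind: str,  # hypothetical labels: "running" or "final" for a first result, "late" for any late result
    *,
    tool_was_added: bool = False,  # a tool_addition block defined the tool
    server_work_unfinished: bool = False,  # server tool, MCP, or code run
    starts_at_compaction: bool = False,
    turn_ended: bool = False,
    has_server_tool: bool = False,
) -> bool:
    """True if the result matches one of the listed cases."""
    if kind not in ("running", "late"):
        return False
    # These two cases apply to running results and late results.
    if tool_was_added or server_work_unfinished:
        return True
    # The other two cases apply only to late results.
    if kind == "late":
        return starts_at_compaction or (turn_ended and has_server_tool)
    return False
```

A `False` value doesn’t guarantee success, because a thread can still expire or refuse late results.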

If a call is still running at a `compaction` block, send the conversation without `thread`: see [On a message thread](https://platform.claude.com/docs/en/build-with-claude/compaction-threshold#on-a-message-thread) in Compaction at a token threshold.

## Mid-conversation tool changes

With [mid-conversation tool changes](https://platform.claude.com/docs/en/build-with-claude/mid-conversation-system-messages#mid-conversation-tool-changes), a custom tool that a `tool_addition` block defines can have async calls. A call still accepts late results after a `tool_removal` block withdraws its tool.

In a request with a running result or a late result, the wait tool must be available after the last message. Otherwise, the request returns a [400 error](https://platform.claude.com/docs/en/agents-and-tools/tool-use/async-tool-errors#must-leave-the-wait-tool-available-after-its-last-message).
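
To check this rule locally, apply the tool changes in order and see whether the wait tool remains. This sketch assumes that you reduce each change to a `(block type, tool name)` pair, which isn’t the shape of the API’s blocks. `tool_is_available` is hypothetical. The check doesn’t cover a `tool_addition` block that defines a custom tool named `wait`: that tool replaces the wait tool, and a later reference to `wait` doesn’t bring the wait tool back.

```python
def tool_is_available(initially_available: set, changes: list, name: str) -> bool:
    """Hypothetical check: is `name` available after the last message?"""
    available = set(initially_available)
    # Assumed shape: (block type, tool name) pairs in conversation order.
    for block_type, tool_name in changes:
        if block_type == "tool_addition":
            available.add(tool_name)
        elif block_type == "tool_removal":
            available.discard(tool_name)
    return name in available


# "wait" is the name of the wait tool.
changes = [("tool_removal", "wait"), ("tool_addition", "wait")]
wait_is_available = tool_is_available({"wait"}, changes, "wait")
```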

To stop Claude from calling a custom tool, keep its definition and withdraw the tool with a `tool_removal` block. [Mid-conversation tool changes](https://platform.claude.com/docs/en/build-with-claude/mid-conversation-system-messages#mid-conversation-tool-changes) are in beta. On a model that doesn’t support them, answer further calls to the tool with a `failed` result that says the tool is no longer available.
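
A minimal sketch of that fallback follows. It assumes that a `failed` result is a `tool_result` block with `status` set to `"failed"`, so confirm the exact shape in the async tools pages. `answer_tool_call`, `withdrawn`, and `run_tool` are hypothetical.

```python
from typing import Callable


def answer_tool_call(
    tool_use: dict,
    withdrawn: set,  # hypothetical: names of tools that you stopped offering
    run_tool: Callable[[dict], dict],  # hypothetical: returns a tool_result block
) -> dict:
    """Refuse calls to withdrawn tools and run all others."""
    if tool_use["name"] in withdrawn:
        return {
            "type": "tool_result",
            "tool_use_id": tool_use["id"],
            "status": "failed",  # assumed encoding of a `failed` result
            "content": f"The tool {tool_use['name']} is no longer available.",
        }
    return run_tool(tool_use)
```

The tool’s definition stays in `tools`, so this approach doesn’t invalidate the cache through a change to `tools`.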

## Fallback models

These rules apply to a request with the wait tool, a running result, or a late result:

* Each model that you list in `fallbacks` must [support async tools](https://platform.claude.com/docs/en/agents-and-tools/tool-use/async-tools#availability-feature-support), or the request returns a 400 error.
* With `fallbacks: "default"`, the API skips fallback models that don’t support async tools. If that leaves no fallback model for the refusal’s category, the refusal stands.
* A model that you [fall back to on the client side](https://platform.claude.com/docs/en/build-with-claude/refusals-and-fallback/client-side-fallback) must support async tools too.
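
The first and third rules are yours to enforce. This sketch assumes that you keep your own set of models that support async tools, based on the availability page. The model names, `ASYNC_MODELS`, and both functions are hypothetical.

```python
from typing import Optional

# Placeholder names: fill this set from the availability page.
ASYNC_MODELS = {"model-a", "model-c"}


def unsupported_fallbacks(listed: list) -> list:
    """Return listed fallback models that would cause a 400 error."""
    return [model for model in listed if model not in ASYNC_MODELS]


def next_client_fallback(candidates: list) -> Optional[str]:
    """Return the first candidate that supports async tools, or None."""
    return next((model for model in candidates if model in ASYNC_MODELS), None)
```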

## With server tools in the request

A response can have a `server_tool_use` or `mcp_tool_use` block with no result: no later block in the response has its `id` as `tool_use_id`. The API runs that call when you send the next request. What you send depends on the response’s `stop_reason`:

* **`pause_turn`:** Send the response back with no `user` message after it (see [`pause_turn`](https://platform.claude.com/docs/en/build-with-claude/handling-stop-reasons#pause-turn) in Stop reasons and fallback). Send a late result after the next response that isn’t paused. The API accepts a late result that you send with the paused response, but Claude might treat it as text in the other tool’s output, tell the user, and wait.
* **`tool_use`:** As usual, answer the response’s `tool_use` blocks in one `user` message. A first result can be a running result, and late results of earlier calls can go in the same message. Don’t [hold a wait call](https://platform.claude.com/docs/en/agents-and-tools/tool-use/make-tool-calls-async#answer-a-wait-call).
* **Another value, such as `max_tokens`:** Leave the response out of `messages`. See [After a response that you leave out](https://platform.claude.com/docs/en/agents-and-tools/tool-use/manage-async-tool-calls#after-a-response-that-you-leave-out).
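
The test for an unfinished call and the three cases can be sketched as follows. It assumes responses as plain dictionaries and results that your code has already built, including an answer to any wait call. Both function names are hypothetical, and the order of results within the `user` message is an assumption.

```python
SERVER_CALL_TYPES = {"server_tool_use", "mcp_tool_use"}


def unfinished_server_calls(content: list) -> list:
    """Return IDs of server-side calls that no later block answers."""
    unfinished = []
    for index, block in enumerate(content):
        if block["type"] not in SERVER_CALL_TYPES:
            continue
        later = content[index + 1 :]
        if not any(other.get("tool_use_id") == block["id"] for other in later):
            unfinished.append(block["id"])
    return unfinished


def next_messages(history: list, response: dict, results: list, late: list) -> tuple:
    """Hypothetical: return (messages to send, late results still to send)."""
    if not unfinished_server_calls(response["content"]):
        raise ValueError("These rules cover only an unfinished server-side call.")
    assistant = {"role": "assistant", "content": response["content"]}
    if response["stop_reason"] == "pause_turn":
        # No user message follows, and late results wait for an unpaused response.
        return history + [assistant], late
    if response["stop_reason"] == "tool_use":
        # One user message; the order of results in it is an assumption.
        user = {"role": "user", "content": results + late}
        return history + [assistant, user], []
    # Any other stop reason: leave the response out of messages.
    return list(history), late
```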

With programmatic tool calling, a `tool_use` block whose [`caller` field](https://platform.claude.com/docs/en/agents-and-tools/tool-use/programmatic-tool-calling#the-caller-field-in-responses) names code execution is a call that Claude’s code made. It can’t be async, so answer it with a final result. A late result of another call can go in the same message.
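
A small check can pick out these calls. This sketch assumes that `caller` is an object whose `type` starts with `code_execution` when Claude’s code made the call, so confirm the exact values on the programmatic tool calling page. `called_from_code` is a hypothetical name.

```python
def called_from_code(tool_use: dict) -> bool:
    """Hypothetical check: True if the call needs a final result, not a running one."""
    # A missing caller is treated as a direct call.
    caller = tool_use.get("caller") or {}
    # Assumption: the caller type for code execution starts with this prefix.
    return caller.get("type", "").startswith("code_execution")
```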

While a server tool call, an MCP connector call, or a run of Claude’s code is unfinished, the `user` message can contain only `tool_result` blocks. Hold back the user’s text until a response leaves none of them unfinished. See [When a server tool is still waiting](https://platform.claude.com/docs/en/build-with-claude/handling-stop-reasons#when-a-server-tool-is-still-waiting) in Stop reasons and fallback.
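
One way to follow this rule is to queue the user’s text and add it only when no server-side work is unfinished. This is a minimal sketch, assuming that your application decides `server_work_unfinished` from the latest response. The function and its parameters are hypothetical.

```python
def build_user_message(
    results: list, held_text: list, server_work_unfinished: bool
) -> tuple:
    """Hypothetical: return (user message, text that is still held back)."""
    content = list(results)
    if server_work_unfinished:
        # Only tool_result blocks are allowed, so the text stays in the queue.
        return {"role": "user", "content": content}, list(held_text)
    # Nothing is unfinished: add the queued text after the results.
    content.extend({"type": "text", "text": text} for text in held_text)
    return {"role": "user", "content": content}, []
```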