---
title: Build an async tool loop
url: https://platform.claude.com/docs/en/agents-and-tools/tool-use/async-tool-loop
description: Write a complete Messages API loop that runs a slow tool in the background, answers wait calls, and ends each call that it stops.
---

In this tutorial, you’ll build a complete loop for [async tools](https://platform.claude.com/docs/en/agents-and-tools/tool-use/async-tools) that calls the Messages API directly. You’ll learn how to run a slow tool in the background, answer wait calls, send late results, and end the calls that you stop. It takes about 15 minutes.

Read the async tools page first, starting at [How async tools work](https://platform.claude.com/docs/en/agents-and-tools/tool-use/async-tools#how-async-tools-work). It explains running results, wait calls, and late results, and it lists the [models that support async tools](https://platform.claude.com/docs/en/agents-and-tools/tool-use/async-tools#availability-feature-support). The SDK’s [tool runner](https://platform.claude.com/docs/en/agents-and-tools/tool-use/tool-runner) doesn’t support async tools, so the loop calls the API itself.

The program has a slow tool, `run_tests`, which it runs in the background. It also has a quick tool, `list_packages`, which it answers right away. Both are stand-ins: the slow one sleeps for 10 seconds and returns a fixed summary. The program sends no [progress updates](https://platform.claude.com/docs/en/agents-and-tools/tool-use/manage-async-tool-calls#send-progress-updates).
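
The difference between the two tools is easiest to see in the results they produce. This standalone sketch isn’t part of the program and makes no API calls. The IDs, the package list, the `tool_result` helper, and the 0.1-second delay are assumptions for illustration.

```python
import time
from concurrent.futures import ThreadPoolExecutor


def run_tests(package: str) -> str:
    time.sleep(0.1)  # Assumption: shortened from 10 seconds
    return f"{package}: 227 passed, 1 failed (test_login)"


def tool_result(tool_use_id: str, content: str, **extra: str) -> dict[str, str]:
    # Hypothetical helper that builds a tool_result block
    return {
        "type": "tool_result",
        "tool_use_id": tool_use_id,
        "content": content,
        **extra,
    }


with ThreadPoolExecutor() as executor:
    # The quick tool gets one final result. The ID and the list are made up.
    quick = tool_result("call_quick", "api, web")

    # The slow tool gets a running result as soon as the work starts.
    future = executor.submit(run_tests, "api")
    started = tool_result("call_slow", "Started the tests of api.", status="running")

    # Once the work is done, it gets a late result with the same ID.
    late = tool_result("call_slow", future.result())

for block in (quick, started, late):
    print(block)
```

The shared `tool_use_id` ties the late result to the call that started the work.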

The five sections from “Declare the tools” to “Start the loop and end the calls” each add one part of a single program. Put the parts for your language in order in one file. Nothing runs until you add the last part, so the earlier parts have no output to check.

## Before you begin

You need the following:

* The [latest version of the SDK](https://platform.claude.com/docs/en/cli-sdks-libraries/overview#latest-versions)
* A credential that the SDK can find
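* For the C# program, .NET 9 or later
* For the Go program, Go 1.25 or later, which adds `sync.WaitGroup.Go`
* For the Java program, Java 25 or later, which allows top-level fields and methods without a class declaration
* For the PHP program, the `mbstring` extension
* For the Ruby program, Ruby 3.2 or later, which adds the `timeout` argument of `Queue#pop`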

On your own computer, [sign in with the CLI](https://platform.claude.com/docs/en/manage-claude/authentication#sign-in-with-the-cli) to get a credential. [Authentication](https://platform.claude.com/docs/en/manage-claude/authentication) lists other credentials.

## Declare the tools

Start by creating the client and declaring the tools. The client [retries a failed request](https://platform.claude.com/docs/en/api/errors#retries) up to 10 times instead of the SDK’s default of 2. That way, a short API overload doesn’t end the loop while a call is running.
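
To get a rough sense of how much time the extra retries buy, this standalone sketch adds up the delays of a capped exponential backoff. The 0.5-second first delay, the 8-second cap, and the `total_backoff` function are assumptions for illustration. The SDK’s actual delays can differ.

```python
def total_backoff(retries: int, first: float = 0.5, cap: float = 8.0) -> float:
    # Assumption: each delay doubles until it reaches the cap, with no jitter.
    # The default values of first and cap are illustrative.
    return sum(min(first * 2**attempt, cap) for attempt in range(retries))


print(total_backoff(2))  # 1.5
print(total_backoff(10))  # 55.5
```

Under these assumptions, 2 retries cover less than 2 seconds of overload, and 10 retries cover close to a minute.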

The wait tool is the last entry in the list of tools:

<CodeGroup exclude="shell">
  <CodeGroupItem language="cURL">
    This loop needs more logic than a single shell command. Use the [Anthropic SDK](https://platform.claude.com/docs/en/cli-sdks-libraries/overview) to run it.
  </CodeGroupItem>

  <CodeGroupItem language="CLI">
    This loop needs more logic than a single shell command. Use the [Anthropic SDK](https://platform.claude.com/docs/en/cli-sdks-libraries/overview) to run it.
  </CodeGroupItem>

  ```python Python
  import threading
  import time
  from concurrent import futures

  import anthropic
  from anthropic.types import (
      ContentBlock,
      MessageParam,
      ToolResultBlockParam,
      ToolUnionParam,
  )

  client = anthropic.Anthropic(max_retries=10)

  MAX_WAIT_SECONDS = 600

  tools: list[ToolUnionParam] = [
      {
          "name": "run_tests",
          "description": "Run the test suite of one package. A run takes minutes.",
          "input_schema": {
              "type": "object",
              "properties": {
                  "package": {"type": "string", "description": "The name of the package"}
              },
              "required": ["package"],
          },
      },
      {
          "name": "list_packages",
          "description": "List the packages in the repository.",
          "input_schema": {"type": "object", "properties": {}},
      },
      {"type": "wait_20261101", "name": "wait", "max_wait_seconds": MAX_WAIT_SECONDS},
  ]
  ```

  ```typescript TypeScript
  import Anthropic from "@anthropic-ai/sdk";

  type ToolResult = Anthropic.ToolResultBlockParam;

  const client = new Anthropic({ maxRetries: 10 });

  const MAX_WAIT_SECONDS = 600;

  const tools: Anthropic.ToolUnion[] = [
    {
      name: "run_tests",
      description: "Run the test suite of one package. A run takes minutes.",
      input_schema: {
        type: "object",
        properties: { package: { type: "string", description: "The name of the package" } },
        required: ["package"]
      }
    },
    {
      name: "list_packages",
      description: "List the packages in the repository.",
      input_schema: { type: "object", properties: {} }
    },
    { type: "wait_20261101", name: "wait", max_wait_seconds: MAX_WAIT_SECONDS }
  ];
  ```

  ```csharp C#
  using System.Text.Json;
  using Anthropic;
  using Anthropic.Models.Messages;

  AnthropicClient client = new() { MaxRetries = 10 };

  const int MaxWaitSeconds = 600;

  List<ToolUnion> tools =
  [
      new Tool
      {
          Name = "run_tests",
          Description = "Run the test suite of one package. A run takes minutes.",
          InputSchema = new()
          {
              Properties = new Dictionary<string, JsonElement>
              {
                  ["package"] = JsonSerializer.SerializeToElement(
                      new { type = "string", description = "The name of the package" }
                  ),
              },
              Required = ["package"],
          },
      },
      new Tool
      {
          Name = "list_packages",
          Description = "List the packages in the repository.",
          InputSchema = new() { Properties = new Dictionary<string, JsonElement>() },
      },
      new WaitTool20261101 { MaxWaitSeconds = MaxWaitSeconds },
  ];
  ```

  ```go Go
  package main

  import (
  	"context"
  	"encoding/json"
  	"fmt"
  	"log"
  	"slices"
  	"sync"
  	"time"

  	"github.com/anthropics/anthropic-sdk-go/v2"
  	"github.com/anthropics/anthropic-sdk-go/v2/option"
  )

  type toolResult = anthropic.ToolResultBlockParam

  func textContent(text string) []anthropic.ToolResultBlockParamContentUnion {
  	return []anthropic.ToolResultBlockParamContentUnion{
  		{OfText: &anthropic.TextBlockParam{Text: text}},
  	}
  }

  var client = anthropic.NewClient(option.WithMaxRetries(10))

  const maxWaitSeconds = 600

  var tools = []anthropic.ToolUnionParam{
  	{OfTool: &anthropic.ToolParam{
  		Name:        "run_tests",
  		Description: anthropic.String("Run the test suite of one package. A run takes minutes."),
  		InputSchema: anthropic.ToolInputSchemaParam{
  			Properties: map[string]any{
  				"package": map[string]any{"type": "string", "description": "The name of the package"},
  			},
  			Required: []string{"package"},
  		},
  	}},
  	{OfTool: &anthropic.ToolParam{
  		Name:        "list_packages",
  		Description: anthropic.String("List the packages in the repository."),
  		InputSchema: anthropic.ToolInputSchemaParam{Properties: map[string]any{}},
  	}},
  	{OfWaitTool20261101: &anthropic.WaitTool20261101Param{
  		MaxWaitSeconds: anthropic.Int(maxWaitSeconds),
  	}},
  }
  ```

  ```java Java
  import com.anthropic.client.AnthropicClient;
  import com.anthropic.client.okhttp.AnthropicOkHttpClient;
  import com.anthropic.core.JsonNumber;
  import com.anthropic.core.JsonObject;
  import com.anthropic.core.JsonString;
  import com.anthropic.core.JsonValue;
  import com.anthropic.models.messages.ContentBlockParam;
  import com.anthropic.models.messages.Message;
  import com.anthropic.models.messages.MessageCreateParams;
  import com.anthropic.models.messages.MessageParam;
  import com.anthropic.models.messages.Model;
  import com.anthropic.models.messages.StopReason;
  import com.anthropic.models.messages.Tool;
  import com.anthropic.models.messages.ToolResultBlockParam;
  import com.anthropic.models.messages.ToolUnion;
  import com.anthropic.models.messages.ToolUseBlock;
  import com.anthropic.models.messages.WaitTool20261101;
  import java.time.Duration;
  import java.util.ArrayList;
  import java.util.LinkedHashMap;
  import java.util.List;
  import java.util.Map;
  import java.util.concurrent.CompletableFuture;
  import java.util.concurrent.ExecutorService;
  import java.util.concurrent.Executors;
  import java.util.concurrent.TimeUnit;
  import java.util.stream.Stream;

  AnthropicClient client = AnthropicOkHttpClient.builder().fromEnv().maxRetries(10).build();

  static final long MAX_WAIT_SECONDS = 600;

  List<ToolUnion> tools = List.of(
      ToolUnion.ofTool(Tool.builder()
          .name("run_tests")
          .description("Run the test suite of one package. A run takes minutes.")
          .inputSchema(Tool.InputSchema.builder()
              .properties(Tool.InputSchema.Properties.builder()
                  .putAdditionalProperty("package", JsonValue.from(Map.of(
                      "type", "string",
                      "description", "The name of the package")))
                  .build())
              .addRequired("package")
              .build())
          .build()),
      ToolUnion.ofTool(Tool.builder()
          .name("list_packages")
          .description("List the packages in the repository.")
          .inputSchema(Tool.InputSchema.builder()
              .properties(Tool.InputSchema.Properties.builder()
                  .build())
              .build())
          .build()),
      ToolUnion.ofWaitTool20261101(WaitTool20261101.builder()
          .maxWaitSeconds(MAX_WAIT_SECONDS)
          .build()));
  ```

  ```php PHP
  // Start the file with `<?php` and `require 'vendor/autoload.php';`.
  use Anthropic\Client;
  use Anthropic\Messages\AssistantMessageParam;
  use Anthropic\Messages\Message;
  use Anthropic\Messages\Model;
  use Anthropic\Messages\Tool;
  use Anthropic\Messages\ToolResultBlockParam;
  use Anthropic\Messages\ToolResultBlockParam\Status;
  use Anthropic\Messages\UserMessageParam;
  use Anthropic\Messages\WaitTool20261101;

  $client = new Client(requestOptions: ['maxRetries' => 10]);

  const MAX_WAIT_SECONDS = 600;

  $tools = [
      Tool::with(
          name: 'run_tests',
          description: 'Run the test suite of one package. A run takes minutes.',
          inputSchema: [
              'type' => 'object',
              'properties' => ['package' => ['type' => 'string', 'description' => 'The name of the package']],
              'required' => ['package'],
          ],
      ),
      Tool::with(
          name: 'list_packages',
          description: 'List the packages in the repository.',
          inputSchema: ['type' => 'object', 'properties' => []],
      ),
      WaitTool20261101::with(maxWaitSeconds: MAX_WAIT_SECONDS),
  ];
  ```

  ```ruby Ruby
  require "anthropic"

  CLIENT = Anthropic::Client.new(max_retries: 10)

  MAX_WAIT_SECONDS = 600

  TOOLS = [
    {
      name: "run_tests",
      description: "Run the test suite of one package. A run takes minutes.",
      input_schema: {
        type: "object",
        properties: {package: {type: "string", description: "The name of the package"}},
        required: ["package"]
      }
    },
    {
      name: "list_packages",
      description: "List the packages in the repository.",
      input_schema: {type: "object", properties: {}}
    },
    {type: "wait_20261101", name: "wait", max_wait_seconds: MAX_WAIT_SECONDS}
  ]
  ```

  ```rust Rust
  // cargo add anthropic schemars serde --features anthropic/schemars,serde/derive
  use std::{
      collections::HashMap,
      time::{Duration, Instant},
  };

  use anthropic::{
      Client, ClientBuilder,
      types::messages::{
          ContentBlock, Message, MessageCreateParams, MessageParam, Model, StopReason, Tool,
          ToolResultBlockParam, ToolResultBlockParamStatus as Status, ToolUnion, ToolUseBlock,
          WaitTool20261101,
      },
  };
  use schemars::JsonSchema;
  use serde::Deserialize;
  use tokio::task::{self, JoinSet};

  const MAX_WAIT_SECONDS: u64 = 600;

  #[derive(Deserialize, JsonSchema)]
  struct RunTests {
      /// The name of the package
      package: String,
  }

  #[derive(JsonSchema)]
  struct ListPackages {}

  #[derive(Deserialize)]
  struct Wait {
      timeout_seconds: Option<u64>,
  }

  fn tools() -> [ToolUnion; 3] {
      let run_tests = Tool::for_type::<RunTests>("run_tests")
          .description("Run the test suite of one package. A run takes minutes.");
      let list_packages = Tool::for_type::<ListPackages>("list_packages")
          .description("List the packages in the repository.");
      let wait = WaitTool20261101::new().max_wait_seconds(MAX_WAIT_SECONDS as i64);
      [run_tests.into(), list_packages.into(), wait.into()]
  }

  #[tokio::main]
  async fn main() -> anyhow::Result<()> {
      let client = ClientBuilder::from_env().max_retries(10).build()?;
      start_loop(&client).await
  }
  ```
</CodeGroup>
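
`MAX_WAIT_SECONDS` can also bound how long your own code blocks on a wait call. This standalone sketch shows one way to do that. The optional `timeout_seconds` field comes from the `Wait` struct in the Rust program. The `wait_seconds` helper and its fallback to the maximum are assumptions for illustration.

```python
MAX_WAIT_SECONDS = 600


def wait_seconds(tool_input: dict[str, object]) -> float:
    # Hypothetical helper that picks how long to block on a wait call
    requested = tool_input.get("timeout_seconds")
    # bool is a subclass of int, so reject it explicitly.
    if isinstance(requested, bool) or not isinstance(requested, (int, float)):
        # Assumption: a missing or invalid value means the longest allowed wait.
        return MAX_WAIT_SECONDS
    # Keep the value between 0 and the maximum.
    return max(0, min(requested, MAX_WAIT_SECONDS))


print(wait_seconds({"timeout_seconds": 30}))  # 30
print(wait_seconds({"timeout_seconds": 9000}))  # 600
print(wait_seconds({}))  # 600
```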

## Track the running calls

Next, add the code that starts the work, tracks the running calls, waits until one of them finishes, and collects the final results. The code stores each running call with its package name, so the result can name the package if the call fails or you stop it:

<CodeGroup exclude="shell">
  <CodeGroupItem language="cURL">
    This loop needs more logic than a single shell command. Use the [Anthropic SDK](https://platform.claude.com/docs/en/cli-sdks-libraries/overview) to run it.
  </CodeGroupItem>

  <CodeGroupItem language="CLI">
    This loop needs more logic than a single shell command. Use the [Anthropic SDK](https://platform.claude.com/docs/en/cli-sdks-libraries/overview) to run it.
  </CodeGroupItem>

  ```python Python
  executor = futures.ThreadPoolExecutor()
  running: dict[str, futures.Future[str]] = {}
  packages: dict[str, str] = {}
  stop = threading.Event()


  def run_tests(package: str) -> str:
      # wait() returns True only if stop is set before the 10 seconds pass.
      if stop.wait(timeout=10):
          raise RuntimeError("The test run was stopped.")
      # Real output is untrusted: escape its angle brackets.
      return f"{package}: 227 passed, 1 failed (test_login)"


  def start_tests(
      tool_use_id: str, tool_input: dict[str, object]
  ) -> ToolResultBlockParam:
      package = tool_input.get("package")
      if not isinstance(package, str):
          return {
              "type": "tool_result",
              "tool_use_id": tool_use_id,
              "content": "Missing input: package",
              "status": "failed",
          }
      packages[tool_use_id] = package
      running[tool_use_id] = executor.submit(run_tests, package)
      return {
          "type": "tool_result",
          "tool_use_id": tool_use_id,
          "content": f"Started the tests of {package}. They are still running.",
          "status": "running",
      }


  def take_finished(seconds: float) -> list[ToolResultBlockParam]:
      # Block until one call finishes or the time runs out, then collect every finished call.
      futures.wait(running.values(), timeout=seconds, return_when=futures.FIRST_COMPLETED)
      results: list[ToolResultBlockParam] = []
      for tool_use_id, future in list(running.items()):
          if not future.done():
              continue
          del running[tool_use_id]
          package = packages.pop(tool_use_id)
          error = future.exception()
          if error is None:
              results.append(
                  {
                      "type": "tool_result",
                      "tool_use_id": tool_use_id,
                      "content": future.result(),
                  }
              )
          else:
              results.append(
                  {
                      "type": "tool_result",
                      "tool_use_id": tool_use_id,
                      "content": f"{package}: {type(error).__name__}: {error}",
                      "status": "failed",
                  }
              )
      return results
  ```

  ```typescript TypeScript
  const running = new Map<string, Promise<void>>();
  const packages = new Map<string, string>();
  const finished: ToolResult[] = [];
  const stop = new AbortController();

  async function runTests(packageName: string): Promise<string> {
    await new Promise<void>((resolve, reject) => {
      const timer = setTimeout(resolve, 10_000);
      stop.signal.addEventListener("abort", () => {
        clearTimeout(timer);
        reject(new Error("The test run was stopped."));
      });
    });
    // Real output is untrusted: escape its angle brackets.
    return `${packageName}: 227 passed, 1 failed (test_login)`;
  }

  function startTests(toolUseId: string, input: unknown): ToolResult {
    const packageName = (input as { package?: unknown }).package;
    if (typeof packageName !== "string") {
      return {
        type: "tool_result",
        tool_use_id: toolUseId,
        content: "Missing input: package",
        status: "failed"
      };
    }
    const settled = runTests(packageName)
      .then(
        (output): ToolResult => ({
          type: "tool_result",
          tool_use_id: toolUseId,
          content: output
        }),
        (error: unknown): ToolResult => ({
          type: "tool_result",
          tool_use_id: toolUseId,
          content: `${packageName}: ${String(error)}`,
          status: "failed"
        })
      )
      .then((result) => {
        // Keep the result only if the call is still tracked as running.
        if (running.delete(toolUseId)) {
          packages.delete(toolUseId);
          finished.push(result);
        }
      });
    packages.set(toolUseId, packageName);
    running.set(toolUseId, settled);
    return {
      type: "tool_result",
      tool_use_id: toolUseId,
      content: `Started the tests of ${packageName}. They are still running.`,
      status: "running"
    };
  }

  async function waitForResult(seconds: number) {
    if (finished.length > 0 || running.size === 0) {
      return;
    }
    let timer: ReturnType<typeof setTimeout> | undefined;
    const timeout = new Promise<void>((resolve) => {
      timer = setTimeout(resolve, seconds * 1000);
    });
    await Promise.race([...running.values(), timeout]);
    clearTimeout(timer);
  }
  ```

  ```csharp C#
  Dictionary<string, Task<string>> running = [];

  Dictionary<string, string> packages = [];

  CancellationTokenSource stop = new();

  async Task<string> RunTests(string package)
  {
      await Task.Delay(TimeSpan.FromSeconds(10), stop.Token);
      // Real output is untrusted: escape its angle brackets.
      return $"{package}: 227 passed, 1 failed (test_login)";
  }

  ToolResultBlockParam StartTests(string toolUseId, IReadOnlyDictionary<string, JsonElement> input)
  {
      var value = input.GetValueOrDefault("package");
      if (value.ValueKind != JsonValueKind.String)
      {
          return new ToolResultBlockParam(toolUseId)
          {
              Content = "Missing input: package",
              Status = ToolResultBlockParamStatus.Failed,
          };
      }
      var package = value.GetString()!;
      packages[toolUseId] = package;
      running[toolUseId] = Task.Run(() => RunTests(package));
      return new ToolResultBlockParam(toolUseId)
      {
          Content = $"Started the tests of {package}. They are still running.",
          Status = ToolResultBlockParamStatus.Running,
      };
  }

  async Task<List<ToolResultBlockParam>> TakeFinished(double seconds)
  {
      if (running.Count > 0)
      {
          using CancellationTokenSource timer = new();
          var timeout = Task.Delay(TimeSpan.FromSeconds(seconds), timer.Token);
          await Task.WhenAny([.. running.Values, timeout]);
          timer.Cancel();
      }
      List<ToolResultBlockParam> results = [];
      foreach (var (toolUseId, task) in running.Where(call => call.Value.IsCompleted).ToList())
      {
          running.Remove(toolUseId);
          packages.Remove(toolUseId, out var package);
          try
          {
              results.Add(new ToolResultBlockParam(toolUseId) { Content = await task });
          }
          catch (Exception error)
          {
              results.Add(
                  new ToolResultBlockParam(toolUseId)
                  {
                      Content = $"{package}: {error.GetType().Name}: {error.Message}",
                      Status = ToolResultBlockParamStatus.Failed,
                  }
              );
          }
      }
      return results;
  }
  ```

  ```go Go
  var running = map[string]string{}

  var finished = make(chan toolResult)

  var workCtx, stop = context.WithCancel(context.Background())

  var work sync.WaitGroup

  func runTests(ctx context.Context, packageName string) (string, error) {
  	select {
  	case <-time.After(10 * time.Second):
  		// Real output is untrusted: escape its angle brackets.
  		return packageName + ": 227 passed, 1 failed (test_login)", nil
  	case <-ctx.Done():
  		return "", ctx.Err()
  	}
  }

  func startTests(toolUseID string, rawInput json.RawMessage) toolResult {
  	var input struct {
  		Package *string `json:"package"`
  	}
  	if err := json.Unmarshal(rawInput, &input); err != nil || input.Package == nil {
  		return toolResult{
  			ToolUseID: toolUseID,
  			Content:   textContent("Missing input: package"),
  			Status:    anthropic.ToolResultBlockParamStatusFailed,
  		}
  	}
  	packageName := *input.Package
  	running[toolUseID] = packageName
  	work.Go(func() {
  		output, err := runTests(workCtx, packageName)
  		result := toolResult{ToolUseID: toolUseID, Content: textContent(output)}
  		if err != nil {
  			result.Content = textContent(packageName + ": " + err.Error())
  			result.Status = anthropic.ToolResultBlockParamStatusFailed
  		}
  		select {
  		case finished <- result:
  		case <-workCtx.Done():
  		}
  	})
  	return toolResult{
  		ToolUseID: toolUseID,
  		Content:   textContent(fmt.Sprintf("Started the tests of %s. They are still running.", packageName)),
  		Status:    anthropic.ToolResultBlockParamStatusRunning,
  	}
  }

  func takeFinished(ctx context.Context, seconds int) []toolResult {
  	var results []toolResult
  	if len(running) > 0 {
  		select {
  		case result := <-finished:
  			results = append(results, result)
  		case <-time.After(time.Duration(seconds) * time.Second):
  		case <-ctx.Done():
  		}
  	}
  	for {
  		select {
  		case result := <-finished:
  			results = append(results, result)
  		default:
  			for _, result := range results {
  				delete(running, result.ToolUseID)
  			}
  			return results
  		}
  	}
  }
  ```

  ```java Java
  ExecutorService executor = Executors.newVirtualThreadPerTaskExecutor();
  Map<String, CompletableFuture<String>> running = new LinkedHashMap<>();
  Map<String, String> packages = new LinkedHashMap<>();

  String runTests(String packageName) {
      try {
          Thread.sleep(Duration.ofSeconds(10));
      } catch (InterruptedException e) {
          throw new IllegalStateException("The test run was stopped.", e);
      }
      // Real output is untrusted: escape its angle brackets.
      return packageName + ": 227 passed, 1 failed (test_login)";
  }

  ToolResultBlockParam startTests(ToolUseBlock call) {
      if (!(call._input() instanceof JsonObject input
              && input.values().get("package") instanceof JsonString packageInput)) {
          return ToolResultBlockParam.builder()
              .toolUseId(call.id())
              .content("Missing input: package")
              .status(ToolResultBlockParam.Status.FAILED)
              .build();
      }
      String packageName = packageInput.value();
      packages.put(call.id(), packageName);
      running.put(call.id(), CompletableFuture.supplyAsync(() -> runTests(packageName), executor));
      return ToolResultBlockParam.builder()
          .toolUseId(call.id())
          .content("Started the tests of " + packageName + ". They are still running.")
          .status(ToolResultBlockParam.Status.RUNNING)
          .build();
  }

  List<ToolResultBlockParam> takeFinished(long seconds) {
      if (!running.isEmpty()) {
          CompletableFuture.anyOf(running.values().toArray(CompletableFuture<?>[]::new))
              .completeOnTimeout(null, seconds, TimeUnit.SECONDS)
              .exceptionally(_ -> null)
              .join();
      }
      List<ToolResultBlockParam> results = new ArrayList<>();
      for (String toolUseId : List.copyOf(running.keySet())) {
          CompletableFuture<String> future = running.get(toolUseId);
          if (!future.isDone()) {
              continue;
          }
          running.remove(toolUseId);
          String packageName = packages.remove(toolUseId);
          ToolResultBlockParam.Builder result = ToolResultBlockParam.builder()
              .toolUseId(toolUseId);
          if (future.isCompletedExceptionally()) {
              result.content(packageName + ": " + future.exceptionNow())
                  .status(ToolResultBlockParam.Status.FAILED);
          } else {
              result.content(future.resultNow());
          }
          results.add(result.build());
      }
      return results;
  }
  ```

  ```php PHP
  /** @return list<string> */
  function testCommand(string $package): array
  {
      $code = 'sleep(10); echo $argv[1], ": 227 passed, 1 failed (test_login)";';

      // List form runs without a shell, and "--" ends the options,
      // so the input can't add commands or options.
      return [PHP_BINARY, '-r', $code, '--', $package];
  }

  final class BackgroundTests
  {
      /** @var array<string, array{resource, resource, string}> */
      public array $running = [];

      /** @param array<string, mixed> $input */
      public function start(string $toolUseId, array $input): ToolResultBlockParam
      {
          $package = $input['package'] ?? null;
          if (!is_string($package)) {
              return ToolResultBlockParam::with(
                  toolUseID: $toolUseId,
                  content: 'Missing input: package',
                  status: Status::FAILED,
              );
          }
          $output = tmpfile();
          try {
              $process = $output ? proc_open(testCommand($package), [1 => $output, 2 => $output], $pipes) : false;
          } catch (\ValueError) {
              $process = false; // For example, the input contains a null byte
          }
          if (!$output || !$process) {
              return ToolResultBlockParam::with(
                  toolUseID: $toolUseId,
                  content: "The tests of {$package} didn't start.",
                  status: Status::FAILED,
              );
          }
          $this->running[$toolUseId] = [$process, $output, $package];

          return ToolResultBlockParam::with(
              toolUseID: $toolUseId,
              content: "Started the tests of {$package}. They are still running.",
              status: Status::RUNNING,
          );
      }

      /** @return list<ToolResultBlockParam> */
      public function takeFinished(float $seconds): array
      {
          $results = [];
          $deadline = hrtime(true) + $seconds * 1e9; // A monotonic clock in nanoseconds
          while ($this->running !== []) {
              foreach ($this->running as $toolUseId => [$process, $output, $package]) {
                  $status = proc_get_status($process);
                  if ($status['running']) {
                      continue;
                  }
                  unset($this->running[$toolUseId]);
                  rewind($output);
                  // A request can't carry bytes that aren't valid UTF-8, so replace them.
                  // mb_scrub needs the mbstring extension.
                  $text = mb_scrub(trim((string) stream_get_contents($output)), 'UTF-8');
                  // Real output is untrusted: escape its angle brackets.
                  $results[] = $status['exitcode'] === 0
                      ? ToolResultBlockParam::with(toolUseID: $toolUseId, content: $text)
                      : ToolResultBlockParam::with(
                          toolUseID: $toolUseId,
                          content: "{$package}: exit code {$status['exitcode']}: {$text}",
                          status: Status::FAILED,
                      );
              }
              if ($results !== [] || hrtime(true) >= $deadline) {
                  break;
              }
              usleep(100_000);
          }

          return $results;
      }
  }

  $tests = new BackgroundTests();
  ```

  ```ruby Ruby
  @running = {}
  @finished = Queue.new

  def run_tests(package)
    sleep 10
    # Real output is untrusted: escape its angle brackets.
    "#{package}: 227 passed, 1 failed (test_login)"
  end

  def start_tests(tool_use_id, input)
    package = input[:package]
    unless package.is_a?(String)
      return {
        type: "tool_result",
        tool_use_id:,
        content: "Missing input: package",
        status: "failed"
      }
    end
    thread = Thread.new do
      @finished << {type: "tool_result", tool_use_id:, content: run_tests(package)}
    rescue StandardError, ScriptError => error
      @finished << {
        type: "tool_result",
        tool_use_id:,
        content: "#{package}: #{error.class}: #{error.message}",
        status: "failed"
      }
    end
    @running[tool_use_id] = [thread, package]
    {
      type: "tool_result",
      tool_use_id:,
      content: "Started the tests of #{package}. They are still running.",
      status: "running"
    }
  end

  def take_finished(seconds)
    results = []
    results << @finished.pop(timeout: seconds) unless @running.empty?
    results << @finished.pop until @finished.empty?
    # compact drops the nil that pop returns on a timeout.
    results.compact.select { |result| @running.delete(result[:tool_use_id]) }
  end
  ```

  ```rust Rust
  #[derive(Default)]
  struct RunningCalls {
      tasks: JoinSet<anyhow::Result<String>>,
      // The tool use ID and the package of each task
      calls: HashMap<task::Id, (String, String)>,
  }

  async fn run_tests(package: String) -> anyhow::Result<String> {
      tokio::time::sleep(Duration::from_secs(10)).await;
      // Real output is untrusted: escape its angle brackets.
      Ok(format!("{package}: 227 passed, 1 failed (test_login)"))
  }

  impl RunningCalls {
      fn start_tests(&mut self, call: &ToolUseBlock) -> ToolResultBlockParam {
          let Ok(RunTests { package }) = call.parse_input() else {
              return call.result("Missing input: package").status(Status::Failed);
          };
          let started = format!("Started the tests of {package}. They are still running.");
          let task = self.tasks.spawn(run_tests(package.clone()));
          self.calls.insert(task.id(), (call.id.clone(), package));
          call.result(started).status(Status::Running)
      }

      async fn take_finished(&mut self, seconds: u64) -> Vec<ToolResultBlockParam> {
          let mut results = Vec::new();
          let limit = Duration::from_secs(seconds);
          let first = self.tasks.join_next_with_id();
          let mut next = tokio::time::timeout(limit, first).await.unwrap_or(None);
          while let Some(finished) = next {
              let (task, output) = match finished {
                  Ok((task, output)) => (task, output),
                  Err(error) => (error.id(), Err(error.into())),
              };
              if let Some((tool_use_id, package)) = self.calls.remove(&task) {
                  let result = ToolResultBlockParam::new(tool_use_id);
                  results.push(match output {
                      Ok(text) => result.content(text),
                      Err(error) => result
                          .content(format!("{package}: {error}"))
                          .status(Status::Failed),
                  });
              }
              next = self.tasks.try_join_next_with_id();
          }
          results
      }
  }
  ```
</CodeGroup>
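
The stand-in returns a fixed summary, so the program only marks the place where real output needs escaping. This standalone sketch shows one way to do it with `html.escape` from the Python standard library. The `escape_output` helper and the sample output are assumptions for illustration.

```python
import html


def escape_output(text: str) -> str:
    # Hypothetical helper. With quote=False, html.escape replaces only &, <, and >.
    return html.escape(text, quote=False)


# Made-up test output that contains markup
output = 'api: expected "<b>ok</b>" & got nothing'
print(escape_output(output))
# api: expected "&lt;b&gt;ok&lt;/b&gt;" &amp; got nothing
```

Escaping `&` as well keeps the text unambiguous, because a literal `&lt;` in the output stays distinct from an escaped `<`.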

## Store the conversation history

Next, add two helpers that store the conversation history. One adds a response, and the other adds results. Both follow the rules in [Send a late result](https://platform.claude.com/docs/en/agents-and-tools/tool-use/make-tool-calls-async#send-a-late-result). Where the results go depends on the last message:

* If a response from Claude follows the last results, the results helper adds a new `user` message.
* If no response follows them, the results helper puts the new results in the message that holds the last results. There, a newer result for a call replaces the older one.

The second case comes up when [the response was empty](https://platform.claude.com/docs/en/agents-and-tools/tool-use/make-tool-calls-async#if-the-response-is-empty). The response helper leaves that response out, so no response follows the results, and the loop continues. The second case also comes up when the loop stops before it stores a response, either after an error or after a response that stopped early. The last part of the program then ends the running calls.
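
The replacement rule is easy to see on its own. The following standalone sketch isn’t one of the program’s parts, so keep it out of your file. The `merge_results` function, the call IDs, and the result texts are made up for illustration, and plain dictionaries stand in for the SDK types.

```python
# Hypothetical helper; plain dicts stand in for the SDK's tool result types
def merge_results(older: list[dict], newer: list[dict]) -> list[dict]:
    """Keep one result per call, preferring the newer one."""
    by_call = {result["tool_use_id"]: result for result in older}
    for result in newer:
        # Assigning to an existing key replaces its value and keeps its position
        by_call[result["tool_use_id"]] = result
    return list(by_call.values())


# Made-up call IDs and texts
older = [
    {"tool_use_id": "call_1", "content": "Started the tests of api."},
    {"tool_use_id": "call_2", "content": "api, web"},
]
newer = [{"tool_use_id": "call_1", "content": "The tests of api finished."}]

merged = merge_results(older, newer)
print([result["content"] for result in merged])
# ['The tests of api finished.', 'api, web']
```

Keying the results by `tool_use_id` keeps each call to a single result in the message.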

<CodeGroup exclude="shell">
  <CodeGroupItem language="cURL">
    This loop needs more logic than a single shell command. Use the [Anthropic SDK](https://platform.claude.com/docs/en/cli-sdks-libraries/overview) to run it.
  </CodeGroupItem>

  <CodeGroupItem language="CLI">
    This loop needs more logic than a single shell command. Use the [Anthropic SDK](https://platform.claude.com/docs/en/cli-sdks-libraries/overview) to run it.
  </CodeGroupItem>

  ```python Python
  messages: list[MessageParam] = [
      {
          "role": "user",
          "content": "Run the tests of the api package and tell me what failed.",
      }
  ]
  last_results: dict[str, ToolResultBlockParam] = {}


  def add_response(content: list[ContentBlock]) -> None:
      if content:
          messages.append({"role": "assistant", "content": content})
          last_results.clear()


  def add_results(results: list[ToolResultBlockParam]) -> None:
      # No response followed the last results, so rebuild their message
      if last_results:
          messages.pop()
      for result in results:
          last_results[result["tool_use_id"]] = result
      messages.append({"role": "user", "content": list(last_results.values())})
  ```

  ```typescript TypeScript
  const messages: Anthropic.MessageParam[] = [
    { role: "user", content: "Run the tests of the api package and tell me what failed." }
  ];
  const lastResults = new Map<string, ToolResult>();

  function addResponse(content: Anthropic.ContentBlock[]) {
    if (content.length > 0) {
      messages.push({ role: "assistant", content });
      lastResults.clear();
    }
  }

  function addResults(results: ToolResult[]) {
    // No response followed the last results, so rebuild their message
    if (lastResults.size > 0) {
      messages.pop();
    }
    for (const result of results) {
      lastResults.set(result.tool_use_id, result);
    }
    messages.push({ role: "user", content: [...lastResults.values()] });
  }
  ```

  ```csharp C#
  List<MessageParam> messages =
  [
      new UserMessageParam { Content = "Run the tests of the api package and tell me what failed." },
  ];

  OrderedDictionary<string, ToolResultBlockParam> lastResults = [];

  void AddResponse(IReadOnlyList<ContentBlock> content)
  {
      if (content.Count > 0)
      {
          messages.Add(
              new AssistantMessageParam
              {
                  Content = content.Select(block => new ContentBlockParam(block.Json)).ToList(),
              }
          );
          lastResults.Clear();
      }
  }

  void AddResults(List<ToolResultBlockParam> results)
  {
      // No response followed the last results, so rebuild their message
      if (lastResults.Count > 0)
      {
          messages.RemoveAt(messages.Count - 1);
      }
      foreach (var result in results)
      {
          lastResults[result.ToolUseID] = result;
      }
      List<ContentBlockParam> content = [.. lastResults.Values];
      messages.Add(new UserMessageParam { Content = content });
  }
  ```

  ```go Go
  var messages = []anthropic.MessageParam{
  	anthropic.NewUserMessage(
  		anthropic.NewTextBlock("Run the tests of the api package and tell me what failed."),
  	),
  }

  var lastResults []toolResult

  func addResponse(response *anthropic.Message) {
  	if len(response.Content) > 0 {
  		messages = append(messages, response.ToParam())
  		lastResults = nil
  	}
  }

  func addResults(results []toolResult) {
  	// No response followed the last results, so rebuild their message
  	if lastResults != nil {
  		messages = messages[:len(messages)-1]
  	}
  	for _, result := range results {
  		index := slices.IndexFunc(lastResults, func(earlier toolResult) bool {
  			return earlier.ToolUseID == result.ToolUseID
  		})
  		if index < 0 {
  			lastResults = append(lastResults, result)
  		} else {
  			lastResults[index] = result
  		}
  	}
  	var blocks []anthropic.ContentBlockParamUnion
  	for _, result := range lastResults {
  		blocks = append(blocks, anthropic.ContentBlockParamUnion{OfToolResult: &result})
  	}
  	messages = append(messages, anthropic.NewUserMessage(blocks...))
  }
  ```

  ```java Java
  List<MessageParam> messages = new ArrayList<>(List.of(
      MessageParam.ofUser("Run the tests of the api package and tell me what failed.")));
  Map<String, ToolResultBlockParam> lastResults = new LinkedHashMap<>();

  void addResponse(Message response) {
      if (!response.content().isEmpty()) {
          messages.add(response.toParam());
          lastResults.clear();
      }
  }

  void addResults(List<ToolResultBlockParam> results) {
      // No response followed the last results, so rebuild their message
      if (!lastResults.isEmpty()) {
          messages.removeLast();
      }
      for (ToolResultBlockParam result : results) {
          lastResults.put(result.toolUseId(), result);
      }
      messages.add(MessageParam.ofUserOfContentBlockParams(lastResults.values().stream()
          .map(ContentBlockParam::ofToolResult)
          .toList()));
  }
  ```

  ```php PHP
  final class Conversation
  {
      /** @var list<UserMessageParam|AssistantMessageParam> */
      public array $messages = [];

      /** @var array<string, ToolResultBlockParam> */
      private array $lastResults = [];

      public function __construct(string $task)
      {
          $this->messages[] = UserMessageParam::with(content: $task);
      }

      public function addResponse(Message $response): void
      {
          if ($response->content !== []) {
              $this->messages[] = AssistantMessageParam::fromArray(['content' => $response->content]);
              $this->lastResults = [];
          }
      }

      /** @param list<ToolResultBlockParam> $results */
      public function addResults(array $results): void
      {
          // No response followed the last results, so rebuild their message
          if ($this->lastResults !== []) {
              array_pop($this->messages);
          }
          foreach ($results as $result) {
              $this->lastResults[$result->toolUseID] = $result;
          }
          $this->messages[] = UserMessageParam::with(content: array_values($this->lastResults));
      }
  }

  $conversation = new Conversation('Run the tests of the api package and tell me what failed.');
  ```

  ```ruby Ruby
  @messages = [
    {role: "user", content: "Run the tests of the api package and tell me what failed."}
  ]
  @last_results = {}

  def add_response(content)
    return if content.empty?

    @messages << {role: "assistant", content:}
    @last_results.clear
  end

  def add_results(results)
    # No response followed the last results, so rebuild their message
    @messages.pop unless @last_results.empty?
    results.each { |result| @last_results[result[:tool_use_id]] = result }
    @messages << {role: "user", content: @last_results.values}
  end
  ```

  ```rust Rust
  struct Conversation {
      messages: Vec<MessageParam>,
      last_results: Vec<ToolResultBlockParam>,
  }

  impl Conversation {
      fn add_response(&mut self, response: Message) {
          if !response.content.is_empty() {
              self.messages.push(response.into());
              self.last_results.clear();
          }
      }

      fn add_results(&mut self, results: Vec<ToolResultBlockParam>) {
          let last_results = &mut self.last_results;
          // No response followed the last results, so rebuild their message
          if !last_results.is_empty() {
              self.messages.pop();
          }
          for result in results {
              last_results.retain(|last| last.tool_use_id != result.tool_use_id);
              last_results.push(result);
          }
          self.messages.push(MessageParam::user(last_results.clone()));
      }
  }
  ```
</CodeGroup>
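
To see both cases without calling the API, you can trace the helpers by hand. This standalone sketch isn’t one of the program’s parts. It copies the Python helpers with plain dictionaries in place of the SDK types. The `result` function, the call IDs, and the texts are made up for illustration, and the results omit the `status` field for brevity.

```python
# Plain dicts stand in for the SDK types
messages: list[dict] = [{"role": "user", "content": "Run all the tests."}]
last_results: dict[str, dict] = {}


def add_response(content: list[dict]) -> None:
    if content:
        messages.append({"role": "assistant", "content": content})
        last_results.clear()


def add_results(results: list[dict]) -> None:
    if last_results:
        messages.pop()
    for item in results:
        last_results[item["tool_use_id"]] = item
    messages.append({"role": "user", "content": list(last_results.values())})


# Hypothetical shorthand for building a tool result
def result(call_id: str, text: str) -> dict:
    return {"type": "tool_result", "tool_use_id": call_id, "content": text}


# Claude starts two calls (made-up IDs), and both get a first result
add_response(
    [
        {"type": "tool_use", "id": "call_1", "name": "run_tests", "input": {"package": "api"}},
        {"type": "tool_use", "id": "call_2", "name": "run_tests", "input": {"package": "web"}},
    ]
)
add_results([result("call_1", "api started"), result("call_2", "web started")])

# Second case: the empty response isn't stored, so the late result joins the last message
add_response([])
add_results([result("call_1", "api finished")])
print(len(messages))  # 3

# First case: a response follows the results, so the late result gets a new message
add_response([{"type": "text", "text": "The web tests are still running."}])
add_results([result("call_2", "web finished")])
print([message["role"] for message in messages])
# ['user', 'assistant', 'user', 'assistant', 'user']
```

In both cases, the `user` and `assistant` messages keep alternating.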

## Write the loop

Now, write the loop. Its next step depends on Claude’s response:

| Claude’s response | What the loop does |
| ----- | ----- |
| Calls `run_tests` | Starts the tests and answers right away with a running result. |
| Calls `list_packages` | Answers right away with a final result, even while the tests are running. |
| Calls only `wait` with no call running | Answers right away. |
| Calls only `wait` while a call is running | Leaves the wait call unanswered (holds it) until a running call finishes or the time limit passes. Then answers the wait call and sends any late results in the same message. |
| Calls `wait` and another tool | Answers every call right away. Holding the wait call would delay the other tool’s first result. |
| Ends its turn while a call is running | Waits up to 30 minutes for a running call to finish and then sends the late results. Ends if no call finishes in that time. |
| Ends its turn with no call running | Ends. |
| Stops for another reason, such as `max_tokens` | Ends and leaves the response out of `messages`. |
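
The rows of the table reduce to a few checks. Here is one way to write them as a standalone sketch, which isn’t one of the program’s parts. The `next_step` function, its parameters, and the step names it returns are made up for illustration.

```python
# Hypothetical helper: it only names the next step and doesn't run any tools
def next_step(stop_reason: str, call_names: list[str], has_running: bool) -> str:
    if stop_reason not in ("tool_use", "end_turn"):
        return "discard and end"  # The response stays out of messages
    if not call_names:
        # Claude ended its turn, so wait only if a late result can still arrive
        return "wait for late results" if has_running else "end"
    if has_running and all(name == "wait" for name in call_names):
        return "hold"
    # Covers the other tools, mixed calls, and a wait call with nothing running
    return "answer now"


print(next_step("tool_use", ["wait"], has_running=True))  # hold
print(next_step("tool_use", ["wait", "list_packages"], has_running=True))  # answer now
print(next_step("end_turn", [], has_running=False))  # end
print(next_step("max_tokens", [], has_running=True))  # discard and end
```

The stop reason comes first because a response that stopped early can still contain calls, and the loop answers none of them.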

These rules also apply:

* When the loop answers calls, it sends any late results that are ready in the same message.
* The time limit of a hold and the wording of the answers to wait calls come from [Answer a wait call](https://platform.claude.com/docs/en/agents-and-tools/tool-use/make-tool-calls-async#answer-a-wait-call).
* The loop stores a response only after each of its calls has a result, so an error during a hold can’t leave a call unanswered.
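
The last rule is about the order of two steps: build the results first, then store the response. This standalone sketch, which isn’t one of the program’s parts, shows the difference when a hold fails. The functions, the call ID, and the error are made up for illustration, and plain dictionaries stand in for the SDK types.

```python
from collections.abc import Callable


# Hypothetical check: IDs of calls that have no result in the next message
def unanswered_calls(messages: list[dict]) -> list[str]:
    missing: list[str] = []
    for index, message in enumerate(messages):
        if message["role"] != "assistant":
            continue
        following = messages[index + 1]["content"] if index + 1 < len(messages) else []
        answered = {
            block["tool_use_id"]
            for block in following
            if isinstance(block, dict) and block.get("type") == "tool_result"
        }
        for block in message["content"]:
            if block["type"] == "tool_use" and block["id"] not in answered:
                missing.append(block["id"])
    return missing


# Hypothetical handler for a response whose calls are all wait calls
def answer_wait(messages: list[dict], content: list[dict], hold: Callable[[], str]) -> None:
    answer = hold()  # If this raises, nothing has been stored yet
    results = [
        {"type": "tool_result", "tool_use_id": block["id"], "content": answer}
        for block in content
        if block["type"] == "tool_use"
    ]
    messages.append({"role": "assistant", "content": content})
    messages.append({"role": "user", "content": results})


def failing_hold() -> str:
    raise RuntimeError("The hold failed")  # Made-up error


messages: list[dict] = [{"role": "user", "content": "Run the tests."}]
response = [{"type": "tool_use", "id": "call_1", "name": "wait", "input": {}}]

try:
    answer_wait(messages, response, failing_hold)
except RuntimeError as error:
    print(error)  # The hold failed
print(unanswered_calls(messages))  # []

# Storing the response before the hold would have left the wait call unanswered
stored_early = [*messages, {"role": "assistant", "content": response}]
print(unanswered_calls(stored_early))  # ['call_1']
```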

<CodeGroup exclude="shell">
  <CodeGroupItem language="cURL">
    This loop needs more logic than a single shell command. Use the [Anthropic SDK](https://platform.claude.com/docs/en/cli-sdks-libraries/overview) to run it.
  </CodeGroupItem>

  <CodeGroupItem language="CLI">
    This loop needs more logic than a single shell command. Use the [Anthropic SDK](https://platform.claude.com/docs/en/cli-sdks-libraries/overview) to run it.
  </CodeGroupItem>

  ```python Python
  MAX_IDLE_SECONDS = 1800


  def run_loop() -> None:
      while True:
          response = client.messages.create(
              model="claude-opus-5-6",
              max_tokens=1024,
              tools=tools,
              messages=messages,
          )
          for block in response.content:
              if block.type == "text":
                  print(block.text)
          if response.stop_reason not in ("tool_use", "end_turn"):
              print(f"Claude stopped early: {response.stop_reason}")
              return
          calls = [block for block in response.content if block.type == "tool_use"]

          if not calls:
              add_response(response.content)
              late_results = take_finished(MAX_IDLE_SECONDS)
              if not late_results:
                  return
              add_results(late_results)
              continue

          # Hold only when every call is a wait call
          limit = 0
          if all(call.name == "wait" for call in calls):
              limit = MAX_WAIT_SECONDS
              for call in calls:
                  timeout = call.input.get("timeout_seconds")
                  if isinstance(timeout, int):
                      limit = min(limit, timeout)

          hold_start = time.monotonic()
          late_results = take_finished(limit)
          held_seconds = int(time.monotonic() - hold_start)
          first_results: list[ToolResultBlockParam] = []
          for call in calls:
              match call.name:
                  case "run_tests":
                      first_results.append(start_tests(call.id, call.input))
                  case "list_packages":
                      first_results.append(
                          {
                              "type": "tool_result",
                              "tool_use_id": call.id,
                              "content": "api, web",
                          }
                      )
                  case "wait":
                      pass  # Answered after every new call has started
                  case _:
                      first_results.append(
                          {
                              "type": "tool_result",
                              "tool_use_id": call.id,
                              "content": f"Unknown tool: {call.name}",
                              "status": "failed",
                          }
                      )

          if late_results:
              wait_answer = "A result arrived."
          elif running:
              wait_answer = f"No news. The wait ended after {held_seconds} seconds."
          else:
              wait_answer = "No call is running."
          for call in calls:
              if call.name == "wait":
                  first_results.append(
                      {
                          "type": "tool_result",
                          "tool_use_id": call.id,
                          "content": wait_answer,
                      }
                  )

          add_response(response.content)
          add_results([*first_results, *late_results])
  ```

  ```typescript TypeScript
  const MAX_IDLE_SECONDS = 1800;

  async function runLoop() {
    while (true) {
      const response = await client.messages.create({
        model: "claude-opus-5-6",
        max_tokens: 1024,
        tools,
        messages
      });
      for (const block of response.content) {
        if (block.type === "text") {
          console.log(block.text);
        }
      }
      if (response.stop_reason !== "tool_use" && response.stop_reason !== "end_turn") {
        console.log(`Claude stopped early: ${response.stop_reason}`);
        return;
      }
      const calls = response.content.filter((block) => block.type === "tool_use");

      if (calls.length === 0) {
        addResponse(response.content);
        await waitForResult(MAX_IDLE_SECONDS);
        const lateResults = finished.splice(0);
        if (lateResults.length === 0) {
          return;
        }
        addResults(lateResults);
        continue;
      }

      const holdStart = Date.now();
      // Hold only when every call is a wait call
      if (calls.every((call) => call.name === "wait")) {
        let limit = MAX_WAIT_SECONDS;
        for (const call of calls) {
          const { timeout_seconds: timeout } = call.input as { timeout_seconds?: number };
          if (typeof timeout === "number") {
            limit = Math.min(limit, timeout);
          }
        }
        await waitForResult(limit);
      }
      const heldSeconds = Math.floor((Date.now() - holdStart) / 1000);

      const lateResults = finished.splice(0);
      const firstResults: ToolResult[] = [];
      for (const call of calls) {
        switch (call.name) {
          case "run_tests":
            firstResults.push(startTests(call.id, call.input));
            break;
          case "list_packages":
            firstResults.push({
              type: "tool_result",
              tool_use_id: call.id,
              content: "api, web"
            });
            break;
          case "wait":
            break; // Answered after every new call has started
          default:
            firstResults.push({
              type: "tool_result",
              tool_use_id: call.id,
              content: `Unknown tool: ${call.name}`,
              status: "failed"
            });
        }
      }

      let waitAnswer = "No call is running.";
      if (lateResults.length > 0) {
        waitAnswer = "A result arrived.";
      } else if (running.size > 0) {
        waitAnswer = `No news. The wait ended after ${heldSeconds} seconds.`;
      }
      for (const call of calls) {
        if (call.name === "wait") {
          firstResults.push({ type: "tool_result", tool_use_id: call.id, content: waitAnswer });
        }
      }

      addResponse(response.content);
      addResults([...firstResults, ...lateResults]);
    }
  }
  ```

  ```csharp C#
  const int MaxIdleSeconds = 1800;

  async Task RunLoop()
  {
      while (true)
      {
          var response = await client.Messages.Create(
              new MessageCreateParams
              {
                  Model = Model.ClaudeOpus5_6,
                  MaxTokens = 1024,
                  Tools = tools,
                  Messages = messages,
              }
          );
          foreach (var block in response.Content)
          {
              if (block.TryPickText(out var textBlock))
              {
                  Console.WriteLine(textBlock.Text);
              }
          }
          if (response.StopReason != StopReason.ToolUse && response.StopReason != StopReason.EndTurn)
          {
              Console.WriteLine($"Claude stopped early: {response.StopReason?.Raw()}");
              return;
          }
          var calls = response.Content.Select(block => block.Value).OfType<ToolUseBlock>().ToList();

          if (calls.Count == 0)
          {
              AddResponse(response.Content);
              var finished = await TakeFinished(MaxIdleSeconds);
              if (finished.Count == 0)
              {
                  return;
              }
              AddResults(finished);
              continue;
          }

          // Hold only when every call is a wait call
          double limit = 0;
          if (calls.All(call => call.Name == "wait"))
          {
              limit = MaxWaitSeconds;
              foreach (var call in calls)
              {
                  var timeout = call.Input.GetValueOrDefault("timeout_seconds");
                  if (timeout.ValueKind == JsonValueKind.Number)
                  {
                      limit = Math.Clamp(timeout.GetDouble(), 0, limit);
                  }
              }
          }

          var holdStart = Environment.TickCount64;
          var lateResults = await TakeFinished(limit);
          var heldSeconds = (Environment.TickCount64 - holdStart) / 1000;
          List<ToolResultBlockParam> firstResults = [];
          foreach (var call in calls)
          {
              switch (call.Name)
              {
                  case "run_tests":
                      firstResults.Add(StartTests(call.ID, call.Input));
                      break;
                  case "list_packages":
                      firstResults.Add(new ToolResultBlockParam(call.ID) { Content = "api, web" });
                      break;
                  case "wait":
                      break; // Answered after every new call has started
                  default:
                      firstResults.Add(
                          new ToolResultBlockParam(call.ID)
                          {
                              Content = $"Unknown tool: {call.Name}",
                              Status = ToolResultBlockParamStatus.Failed,
                          }
                      );
                      break;
              }
          }

          var waitAnswer = "No call is running.";
          if (lateResults.Count > 0)
          {
              waitAnswer = "A result arrived.";
          }
          else if (running.Count > 0)
          {
              waitAnswer = $"No news. The wait ended after {heldSeconds} seconds.";
          }
          foreach (var call in calls)
          {
              if (call.Name == "wait")
              {
                  firstResults.Add(new ToolResultBlockParam(call.ID) { Content = waitAnswer });
              }
          }

          AddResponse(response.Content);
          AddResults([.. firstResults, .. lateResults]);
      }
  }
  ```

  ```go Go
  const maxIdleSeconds = 1800

  func runLoop(ctx context.Context) error {
  	for {
  		response, err := client.Messages.New(ctx, anthropic.MessageNewParams{
  			Model:     anthropic.ModelClaudeOpus5_6,
  			MaxTokens: 1024,
  			Tools:     tools,
  			Messages:  messages,
  		})
  		if err != nil {
  			return err
  		}
  		var calls []anthropic.ToolUseBlock
  		for _, block := range response.Content {
  			switch variant := block.AsAny().(type) {
  			case anthropic.TextBlock:
  				fmt.Println(variant.Text)
  			case anthropic.ToolUseBlock:
  				calls = append(calls, variant)
  			}
  		}
  		if response.StopReason != anthropic.StopReasonToolUse &&
  			response.StopReason != anthropic.StopReasonEndTurn {
  			fmt.Println("Claude stopped early:", response.StopReason)
  			return nil
  		}

  		if len(calls) == 0 {
  			addResponse(response)
  			lateResults := takeFinished(ctx, maxIdleSeconds)
  			if len(lateResults) == 0 {
  				return nil
  			}
  			addResults(lateResults)
  			continue
  		}

  		// Hold only when every call is a wait call
  		limit := 0
  		otherTool := func(call anthropic.ToolUseBlock) bool { return call.Name != "wait" }
  		if !slices.ContainsFunc(calls, otherTool) {
  			limit = maxWaitSeconds
  			for _, call := range calls {
  				var input struct {
  					TimeoutSeconds *int `json:"timeout_seconds"`
  				}
  				if err := json.Unmarshal(call.Input, &input); err == nil && input.TimeoutSeconds != nil {
  					limit = min(limit, *input.TimeoutSeconds)
  				}
  			}
  		}

  		holdStart := time.Now()
  		lateResults := takeFinished(ctx, limit)
  		heldSeconds := int(time.Since(holdStart).Seconds())
  		var firstResults []toolResult
  		for _, call := range calls {
  			switch call.Name {
  			case "run_tests":
  				firstResults = append(firstResults, startTests(call.ID, call.Input))
  			case "list_packages":
  				firstResults = append(firstResults, toolResult{
  					ToolUseID: call.ID,
  					Content:   textContent("api, web"),
  				})
  			case "wait":
  				// Answered after every new call has started
  			default:
  				firstResults = append(firstResults, toolResult{
  					ToolUseID: call.ID,
  					Content:   textContent("Unknown tool: " + call.Name),
  					Status:    anthropic.ToolResultBlockParamStatusFailed,
  				})
  			}
  		}

  		var waitAnswer string
  		switch {
  		case len(lateResults) > 0:
  			waitAnswer = "A result arrived."
  		case len(running) > 0:
  			waitAnswer = fmt.Sprintf("No news. The wait ended after %d seconds.", heldSeconds)
  		default:
  			waitAnswer = "No call is running."
  		}
  		for _, call := range calls {
  			if call.Name == "wait" {
  				firstResults = append(firstResults, toolResult{
  					ToolUseID: call.ID,
  					Content:   textContent(waitAnswer),
  				})
  			}
  		}

  		addResponse(response)
  		addResults(append(firstResults, lateResults...))
  	}
  }
  ```

  ```java Java
  static final long MAX_IDLE_SECONDS = 1800;

  void runLoop() {
      while (true) {
          Message response = client.messages().create(MessageCreateParams.builder()
              .model(Model.CLAUDE_OPUS_5_6)
              .maxTokens(1024)
              .tools(tools)
              .messages(messages)
              .build());
          response.content().stream()
              .flatMap(block -> block.text().stream())
              .forEach(textBlock -> IO.println(textBlock.text()));
          StopReason stopReason = response.stopReason().orElseThrow();
          if (!List.of(StopReason.TOOL_USE, StopReason.END_TURN).contains(stopReason)) {
              IO.println("Claude stopped early: " + stopReason.asString());
              return;
          }
          List<ToolUseBlock> calls = response.content().stream()
              .flatMap(block -> block.toolUse().stream())
              .toList();

          if (calls.isEmpty()) {
              addResponse(response);
              List<ToolResultBlockParam> lateResults = takeFinished(MAX_IDLE_SECONDS);
              if (lateResults.isEmpty()) {
                  return;
              }
              addResults(lateResults);
              continue;
          }

          // Hold only when every call is a wait call
          long limit = 0;
          if (calls.stream().allMatch(call -> call.name().equals("wait"))) {
              limit = MAX_WAIT_SECONDS;
              for (ToolUseBlock call : calls) {
                  if (call._input() instanceof JsonObject input
                          && input.values().get("timeout_seconds") instanceof JsonNumber timeout) {
                      limit = Math.min(limit, timeout.value().longValue());
                  }
              }
          }

          long holdStart = System.nanoTime();
          List<ToolResultBlockParam> lateResults = takeFinished(limit);
          long heldSeconds = Duration.ofNanos(System.nanoTime() - holdStart).toSeconds();
          List<ToolResultBlockParam> firstResults = new ArrayList<>();
          for (ToolUseBlock call : calls) {
              switch (call.name()) {
                  case "run_tests" -> firstResults.add(startTests(call));
                  case "list_packages" -> firstResults.add(ToolResultBlockParam.builder()
                      .toolUseId(call.id())
                      .content("api, web")
                      .build());
                  case "wait" -> {} // Answered after every new call has started
                  default -> firstResults.add(ToolResultBlockParam.builder()
                      .toolUseId(call.id())
                      .content("Unknown tool: " + call.name())
                      .status(ToolResultBlockParam.Status.FAILED)
                      .build());
              }
          }

          String waitAnswer = "No call is running.";
          if (!lateResults.isEmpty()) {
              waitAnswer = "A result arrived.";
          } else if (!running.isEmpty()) {
              waitAnswer = "No news. The wait ended after " + heldSeconds + " seconds.";
          }
          for (ToolUseBlock call : calls) {
              if (call.name().equals("wait")) {
                  firstResults.add(ToolResultBlockParam.builder()
                      .toolUseId(call.id())
                      .content(waitAnswer)
                      .build());
              }
          }

          addResponse(response);
          addResults(Stream.concat(firstResults.stream(), lateResults.stream()).toList());
      }
  }
  ```

  ```php PHP
  const MAX_IDLE_SECONDS = 1800;

  /** @param list<Tool|WaitTool20261101> $tools */
  function runLoop(Client $client, array $tools, BackgroundTests $tests, Conversation $conversation): void
  {
      while (true) {
          $response = $client->messages->create(
              model: Model::CLAUDE_OPUS_5_6,
              maxTokens: 1024,
              tools: $tools,
              messages: $conversation->messages,
          );
          foreach ($response->content as $block) {
              if ($block instanceof \Anthropic\Messages\TextBlock) {
                  echo $block->text, PHP_EOL;
              }
          }
          if ($response->stopReason !== 'tool_use' && $response->stopReason !== 'end_turn') {
              echo "Claude stopped early: {$response->stopReason}", PHP_EOL;

              return;
          }
          $calls = array_filter(
              $response->content,
              fn ($block) => $block instanceof \Anthropic\Messages\ToolUseBlock,
          );

          if ($calls === []) {
              $conversation->addResponse($response);
              $lateResults = $tests->takeFinished(MAX_IDLE_SECONDS);
              if ($lateResults === []) {
                  return;
              }
              $conversation->addResults($lateResults);
              continue;
          }

          // Hold only when every call is a wait call
          $limit = 0;
          if (array_filter($calls, fn ($call) => $call->name !== 'wait') === []) {
              $limit = MAX_WAIT_SECONDS;
              foreach ($calls as $call) {
                  $timeout = $call->input['timeout_seconds'] ?? null;
                  if (is_int($timeout)) {
                      $limit = min($limit, $timeout);
                  }
              }
          }

          $holdStart = hrtime(true);
          $lateResults = $tests->takeFinished($limit);
          $heldSeconds = (int) ((hrtime(true) - $holdStart) / 1e9);
          $firstResults = [];
          foreach ($calls as $call) {
              switch ($call->name) {
                  case 'run_tests':
                      $firstResults[] = $tests->start($call->id, $call->input);
                      break;
                  case 'list_packages':
                      $firstResults[] = ToolResultBlockParam::with(toolUseID: $call->id, content: 'api, web');
                      break;
                  case 'wait':
                      break; // Answered after every new call has started
                  default:
                      $firstResults[] = ToolResultBlockParam::with(
                          toolUseID: $call->id,
                          content: "Unknown tool: {$call->name}",
                          status: Status::FAILED,
                      );
              }
          }

          $waitAnswer = match (true) {
              $lateResults !== [] => 'A result arrived.',
              $tests->running !== [] => "No news. The wait ended after {$heldSeconds} seconds.",
              default => 'No call is running.',
          };
          foreach ($calls as $call) {
              if ($call->name === 'wait') {
                  $firstResults[] = ToolResultBlockParam::with(toolUseID: $call->id, content: $waitAnswer);
              }
          }

          $conversation->addResponse($response);
          $conversation->addResults([...$firstResults, ...$lateResults]);
      }
  }
  ```

  ```ruby Ruby
  MAX_IDLE_SECONDS = 1800

  def run_loop
    loop do
      response = CLIENT.messages.create(
        model: Anthropic::Model::CLAUDE_OPUS_5_6,
        max_tokens: 1024,
        tools: TOOLS,
        messages: @messages
      )
      response.content.each do |block|
        puts block.text if block.is_a?(Anthropic::Models::TextBlock)
      end
      unless [:tool_use, :end_turn].include?(response.stop_reason)
        puts "Claude stopped early: #{response.stop_reason}"
        return
      end
      calls = response.content.grep(Anthropic::Models::ToolUseBlock)

      if calls.empty?
        add_response(response.content)
        late_results = take_finished(MAX_IDLE_SECONDS)
        return if late_results.empty?

        add_results(late_results)
        next
      end

      # Hold only when every call is a wait call
      limit = 0
      if calls.all? { |call| call.name == "wait" }
        timeouts = calls.map { |call| call.input[:timeout_seconds] }.grep(Integer)
        limit = [MAX_WAIT_SECONDS, *timeouts].min
      end

      hold_start = Process.clock_gettime(Process::CLOCK_MONOTONIC)
      late_results = take_finished(limit)
      held_seconds = (Process.clock_gettime(Process::CLOCK_MONOTONIC) - hold_start).floor
      first_results = []
      calls.each do |call|
        case call.name
        when "run_tests"
          first_results << start_tests(call.id, call.input)
        when "list_packages"
          first_results << {type: "tool_result", tool_use_id: call.id, content: "api, web"}
        when "wait"
          # Answered after every new call has started
        else
          first_results << {
            type: "tool_result",
            tool_use_id: call.id,
            content: "Unknown tool: #{call.name}",
            status: "failed"
          }
        end
      end

      wait_answer =
        if late_results.any?
          "A result arrived."
        elsif @running.any?
          "No news. The wait ended after #{held_seconds} seconds."
        else
          "No call is running."
        end
      calls.each do |call|
        next unless call.name == "wait"

        first_results << {type: "tool_result", tool_use_id: call.id, content: wait_answer}
      end

      add_response(response.content)
      add_results(first_results + late_results)
    end
  end
  ```

  ```rust Rust
  const MAX_IDLE_SECONDS: u64 = 1800;

  async fn run_loop(
      client: &Client,
      conversation: &mut Conversation,
      running: &mut RunningCalls,
  ) -> anyhow::Result<()> {
      loop {
          let messages = conversation.messages.clone();
          let params = MessageCreateParams::builder()
              .model(Model::ClaudeOpus5_6)
              .max_tokens(1024)
              .messages(messages)
              .tools(tools())
              .build();
          let response = client.messages().create(params).await?;
          for block in &response.content {
              if let ContentBlock::Text(block) = block {
                  println!("{}", block.text);
              }
          }
          if let Some(reason) = &response.stop_reason
              && !matches!(reason, StopReason::ToolUse | StopReason::EndTurn)
          {
              println!("Claude stopped early: {reason}");
              return Ok(());
          }

          let calls: Vec<_> = response.tool_uses().collect();
          // Claude ended its turn: continue only if a running call finishes in time
          if calls.is_empty() {
              conversation.add_response(response);
              let late_results = running.take_finished(MAX_IDLE_SECONDS).await;
              if late_results.is_empty() {
                  return Ok(());
              }
              conversation.add_results(late_results);
              continue;
          }

          // Hold only when every call is a wait call, so new calls start right away
          let limit = if calls.iter().all(|call| call.name == "wait") {
              calls
                  .iter()
                  .filter_map(|call| call.parse_input::<Wait>().ok()?.timeout_seconds)
                  .fold(MAX_WAIT_SECONDS, u64::min)
          } else {
              0
          };

          // Collect finished results, holding for at most `limit` seconds
          let hold_start = Instant::now();
          let late_results = running.take_finished(limit).await;
          let held_seconds = hold_start.elapsed().as_secs();
          let mut results = Vec::new();
          for call in &calls {
              match call.name.as_str() {
                  "run_tests" => results.push(running.start_tests(call)),
                  "list_packages" => results.push(call.result("api, web")),
                  "wait" => {} // Answered after every new call has started
                  name => {
                      let text = format!("Unknown tool: {name}");
                      results.push(call.result(text).status(Status::Failed));
                  }
              }
          }

          let wait_answer = if !late_results.is_empty() {
              "A result arrived.".to_owned()
          } else if !running.calls.is_empty() {
              format!("No news. The wait ended after {held_seconds} seconds.")
          } else {
              "No call is running.".to_owned()
          };
          results.extend(
              calls
                  .iter()
                  .filter(|call| call.name == "wait")
                  .map(|call| call.result(wait_answer.as_str())),
          );

          results.extend(late_results);
          conversation.add_response(response);
          conversation.add_results(results);
      }
  }
  ```
</CodeGroup>
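
The loop makes two decisions about wait calls: how long to hold, and what to answer. This minimal sketch separates them from the API calls so that you can check them on their own. It assumes that each call is a plain dictionary, that the wait input’s field is named `timeout_seconds`, and that the limit is 60 seconds. The function names are hypothetical.

```python
# Assumed value: use the limit that you set when you declared the tools
MAX_WAIT_SECONDS = 60


def hold_limit(calls: list[dict]) -> int:
    """Hypothetical helper: how many seconds to hold before answering."""
    # Any call other than wait has to start right away, so don't hold
    if any(call["name"] != "wait" for call in calls):
        return 0
    # Assumed field name: timeout_seconds, which a wait call might leave out
    timeouts = [
        call["input"]["timeout_seconds"]
        for call in calls
        if "timeout_seconds" in call["input"]
    ]
    # The shortest timeout wins, and none can exceed the program's own limit
    return min([MAX_WAIT_SECONDS, *timeouts])


def wait_answer(result_arrived: bool, call_running: bool, held_seconds: int) -> str:
    """Hypothetical helper: the text that answers each wait call."""
    if result_arrived:
        return "A result arrived."
    if call_running:
        return f"No news. The wait ended after {held_seconds} seconds."
    return "No call is running."


print(hold_limit([{"name": "wait", "input": {"timeout_seconds": 20}}]))  # 20
print(wait_answer(False, True, 20))  # No news. The wait ended after 20 seconds.
```

The loop holds before it starts new calls, so a response that mixes `wait` with another tool gets a limit of 0. It picks the wait answer after it starts those calls, so a call from the same response counts as running.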

## Start the loop and end the calls

Finally, start the loop. When the loop stops, even after a failed request or an error during a wait, this code does two things:

* It adds to `messages` the final results that the loop didn’t send.
* It stops the work of each running call and [ends the call](https://platform.claude.com/docs/en/agents-and-tools/tool-use/manage-async-tool-calls#end-a-call-early) with a `failed` result in `messages`.

This code sends no request, and the program then exits and discards `messages`. The added results matter only if you save `messages` and send the conversation again later, as your own application might.

<CodeGroup exclude="shell">
  <CodeGroupItem language="cURL">
    This loop needs more logic than a single shell command. Use the [Anthropic SDK](https://platform.claude.com/docs/en/cli-sdks-libraries/overview) to run it.
  </CodeGroupItem>

  <CodeGroupItem language="CLI">
    This loop needs more logic than a single shell command. Use the [Anthropic SDK](https://platform.claude.com/docs/en/cli-sdks-libraries/overview) to run it.
  </CodeGroupItem>

  ```python Python
  def end_running_calls() -> None:
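      # Collect the final results that the loop didn't send
      unsent = take_finished(0)
      stopped_text = (
          "This tool call was stopped before it finished. Its outcome is unknown."
      )
      # End each call that's still running with a failed result
      for tool_use_id in running: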
          unsent.append(
              {
                  "type": "tool_result",
                  "tool_use_id": tool_use_id,
                  "content": f"{packages[tool_use_id]}: {stopped_text}",
                  "status": "failed",
              }
          )
      running.clear()
      packages.clear()
      stop.set()
      executor.shutdown(wait=False, cancel_futures=True)
      if unsent:
          add_results(unsent)


  try:
      run_loop()
  finally:
      end_running_calls()
  ```

  ```typescript TypeScript
  function endRunningCalls() {
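    // Collect the final results that the loop didn't send
    const unsent = finished.splice(0);
    const stoppedText = "This tool call was stopped before it finished. Its outcome is unknown.";
    // End each call that's still running with a failed result
    for (const toolUseId of running.keys()) {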
      unsent.push({
        type: "tool_result",
        tool_use_id: toolUseId,
        content: `${packages.get(toolUseId)}: ${stoppedText}`,
        status: "failed"
      });
    }
    running.clear();
    packages.clear();
    stop.abort();
    if (unsent.length > 0) {
      addResults(unsent);
    }
  }

  try {
    await runLoop();
  } finally {
    endRunningCalls();
  }
  ```

  ```csharp C#
  async Task EndRunningCalls()
  {
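      // Collect the final results that the loop didn't send
      var unsent = await TakeFinished(0);
      // Keep the running tasks so that the last line can wait for them to stop
      List<Task> stopped = [.. running.Values];
      var stoppedText = "This tool call was stopped before it finished. Its outcome is unknown.";
      // End each call that's still running with a failed result
      foreach (var toolUseId in running.Keys)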
      {
          unsent.Add(
              new ToolResultBlockParam(toolUseId)
              {
                  Content = $"{packages[toolUseId]}: {stoppedText}",
                  Status = ToolResultBlockParamStatus.Failed,
              }
          );
      }
      running.Clear();
      packages.Clear();
      if (unsent.Count > 0)
      {
          AddResults(unsent);
      }
      stop.Cancel();
      await Task.WhenAll(stopped).ConfigureAwait(ConfigureAwaitOptions.SuppressThrowing);
  }

  try
  {
      await RunLoop();
  }
  finally
  {
      await EndRunningCalls();
  }
  ```

  ```go Go
  func endRunningCalls() {
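  	// Collect the final results that the loop didn't send
  	unsent := takeFinished(context.Background(), 0)
  	stoppedText := "This tool call was stopped before it finished. Its outcome is unknown."
  	// End each call that's still running with a failed result
  	for toolUseID, packageName := range running {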
  		unsent = append(unsent, toolResult{
  			ToolUseID: toolUseID,
  			Content:   textContent(packageName + ": " + stoppedText),
  			Status:    anthropic.ToolResultBlockParamStatusFailed,
  		})
  	}
  	clear(running)
  	stop()
  	work.Wait()
  	if len(unsent) > 0 {
  		addResults(unsent)
  	}
  }

  func main() {
  	err := runLoop(context.Background())
  	endRunningCalls()
  	if err != nil {
  		log.Fatal(err)
  	}
  }
  ```

  ```java Java
  void endRunningCalls() {
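      // Collect the final results that the loop didn't send
      List<ToolResultBlockParam> unsent = takeFinished(0);
      String stoppedText = "This tool call was stopped before it finished. Its outcome is unknown.";
      // End each call that's still running with a failed result
      for (String toolUseId : running.keySet()) {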
          unsent.add(ToolResultBlockParam.builder()
              .toolUseId(toolUseId)
              .content(packages.get(toolUseId) + ": " + stoppedText)
              .status(ToolResultBlockParam.Status.FAILED)
              .build());
      }
      running.clear();
      packages.clear();
      executor.shutdownNow();
      executor.close();
      if (!unsent.isEmpty()) {
          addResults(unsent);
      }
  }

  void main() {
      try {
          runLoop();
      } finally {
          endRunningCalls();
      }
  }
  ```

  ```php PHP
  function endRunningCalls(BackgroundTests $tests, Conversation $conversation): void
  {
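      // Collect the final results that the loop didn't send
      $unsent = $tests->takeFinished(0);
      $stoppedText = 'This tool call was stopped before it finished. Its outcome is unknown.';
      // Stop each running process and end its call with a failed result
      foreach ($tests->running as $toolUseId => [$process, , $package]) {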
          proc_terminate($process);
          $unsent[] = ToolResultBlockParam::with(
              toolUseID: $toolUseId,
              content: "{$package}: {$stoppedText}",
              status: Status::FAILED,
          );
      }
      $tests->running = [];
      if ($unsent !== []) {
          $conversation->addResults($unsent);
      }
  }

  try {
      runLoop($client, $tools, $tests, $conversation);
  } finally {
      endRunningCalls($tests, $conversation);
  }
  ```

  ```ruby Ruby
  def end_running_calls
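    # Collect the final results that the loop didn't send
    unsent = take_finished(0)
    stopped_text = "This tool call was stopped before it finished. Its outcome is unknown."
    # Stop each running thread and end its call with a failed result
    @running.each do |tool_use_id, (thread, package)|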
      thread.kill
      unsent << {
        type: "tool_result",
        tool_use_id:,
        content: "#{package}: #{stopped_text}",
        status: "failed"
      }
    end
    @running.clear
    add_results(unsent) unless unsent.empty?
  end

  begin
    run_loop
  ensure
    end_running_calls
  end
  ```

  ```rust Rust
  async fn end_running_calls(conversation: &mut Conversation, running: &mut RunningCalls) {
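      // Collect the final results that the loop didn't send
      let mut unsent = running.take_finished(0).await;
      // Stop the running tasks, then end their calls with failed results
      running.tasks.shutdown().await;
      unsent.extend(running.calls.drain().map(|(_, (tool_use_id, package))| {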
          let text = format!(
              "{package}: This tool call was stopped before it finished. Its outcome is unknown."
          );
          ToolResultBlockParam::new(tool_use_id)
              .content(text)
              .status(Status::Failed)
      }));
      if !unsent.is_empty() {
          conversation.add_results(unsent);
      }
  }

  // Call this from an async `main` function that creates the client
  async fn start_loop(client: &Client) -> anyhow::Result<()> {
      let question = "Run the tests of the api package and tell me what failed.";
      let mut conversation = Conversation {
          messages: vec![MessageParam::user(question)],
          last_results: Vec::new(),
      };
      let mut running = RunningCalls::default();
      let outcome = run_loop(client, &mut conversation, &mut running).await;
      end_running_calls(&mut conversation, &mut running).await;
      outcome
  }
  ```
</CodeGroup>
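
To keep the results that this part adds, save `messages` right after the calls end. This minimal sketch writes them to a JSON file even when the loop raises an error. The helpers `save_messages` and `run_and_save` are hypothetical. The sketch assumes that `messages` holds only plain dictionaries and that the program changes the list in place, so convert any SDK objects first.

```python
import json
import os
from collections.abc import Callable
from pathlib import Path


def save_messages(messages: list[dict], path: Path) -> None:
    """Hypothetical helper. Assumes that messages holds only JSON-ready values."""
    # Write a temporary file first, so a crash can't leave a half-written file at path
    temporary = path.with_suffix(".tmp")
    temporary.write_text(json.dumps(messages, indent=2), encoding="utf-8")
    os.replace(temporary, path)


def run_and_save(
    run_loop: Callable[[], None],
    end_running_calls: Callable[[], None],
    messages: list[dict],
    path: Path,
) -> None:
    """Hypothetical helper: run the loop, end the calls, and save the conversation."""
    try:
        run_loop()
    finally:
        # End the calls first, so the saved conversation has their failed results
        end_running_calls()
        save_messages(messages, path)
```

In the Python program, you could replace the final `try` block with `run_and_save(run_loop, end_running_calls, messages, Path("conversation.json"))`. The file name is an example.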

## Run the program

Run the program. It prints Claude’s `text` blocks. In a typical run, Claude calls `run_tests`, waits for the result, and then reports the failed test. To wait, Claude either calls `wait` or ends its turn, and the loop handles both cases. Claude might first say that the tests are running. The stand-in sleeps for 10 seconds, so the report comes after a pause.

The report’s wording differs from run to run. For example:

```text Output wrap
The api test run has finished: 227 tests passed and 1 failed. The failing test is `test_login`. The results didn't include an error message or stack trace, so I can't tell yet why it failed.
```

If the program prints `Claude stopped early: max_tokens` instead, raise `max_tokens` in the loop and run the program again. If the program exits with a 400 error, look up its message in [Async tool errors](https://platform.claude.com/docs/en/agents-and-tools/tool-use/async-tool-errors).

## What you built

You built a loop that answers slow calls with running results, holds wait calls, sends late results, and ends the calls that it stops. It keeps going when Claude ends its turn while a call runs.

To use the loop in your own application, change these things:

* **The tools.** Replace `run_tests` and `list_packages` with your own tools.
* **Slow work.** Give slow work a time limit so that every call ends. Check that the program’s last part can still stop that work, including any child processes.
* **Risky steps.** If a tool takes a risky step, such as a deploy or a payment, follow [Handle async tool output safely](https://platform.claude.com/docs/en/agents-and-tools/tool-use/handle-async-tool-output-safely).
* **The errors.** If a quick tool fails or a slow tool can’t start, answer the call with a `failed` result. Don’t let the error end the loop. If it does, the program loses Claude’s response and any late results that it was about to send, and the calls that those results belong to stay `running`. Sending the conversation again can then return the [`unexpected tool_use_id` error](https://platform.claude.com/docs/en/agents-and-tools/tool-use/async-tool-errors#unexpected-tool-use-id-found-in-tool-result-blocks).
* **Failed requests.** The program’s 10 retries usually take under a minute, but they take longer if the API says how long to wait. If the last retry fails too, or the SDK doesn’t retry the error, the loop ends and the last part stops the running work. If your work has to outlast such a failure, catch overload and connection errors. Then, while calls are running, send the request again with a delay between attempts and a limit on their number.
* **The time limits.** The limit on one wait (in [Declare the tools](https://platform.claude.com/docs/en/agents-and-tools/tool-use/async-tool-loop#declare-the-tools)) and the limit after Claude ends its turn (in [Write the loop](https://platform.claude.com/docs/en/agents-and-tools/tool-use/async-tool-loop#write-the-loop)) are this program’s choices. Set the second limit to more than the time that your slowest tool takes.
* **The output.** The output of `run_tests` begins with the package’s name. In your own tools, repeat what identifies the work in every result, including errors: see [Answer a call with a running result](https://platform.claude.com/docs/en/agents-and-tools/tool-use/make-tool-calls-async#answer-a-call-with-a-running-result).
* **Text from outside.** Real output, such as a test log, can carry text from outside your control: follow [Treat tool output as untrusted](https://platform.claude.com/docs/en/agents-and-tools/tool-use/handle-async-tool-output-safely#treat-tool-output-as-untrusted).
* **The results.** If you send progress updates, change the code that waits for and collects results. That code handles only calls that finish, so make it handle new output too. Then, change the helper that adds results: follow [After a response that you leave out](https://platform.claude.com/docs/en/agents-and-tools/tool-use/manage-async-tool-calls#after-a-response-that-you-leave-out). The helper has to tell a call’s first running result from a progress update, and it can’t use `status` for that, because `status` is the same in both. If the helper skips an update, keep the update’s output and send no request.
* **The user’s messages.** The program sends one message from the user, at the start. The helper that adds results expects the last message to hold only results, and it rebuilds that message. To accept more messages, store the user’s text apart from the results. Have the helper build each `user` message and put the text after the results.
* **Waiting.** Stop waiting when the user sends a message, both while you hold a wait call and after Claude ends its turn. [Answer a wait call](https://platform.claude.com/docs/en/agents-and-tools/tool-use/make-tool-calls-async#answer-a-wait-call) and [Continue after Claude ends its turn](https://platform.claude.com/docs/en/agents-and-tools/tool-use/make-tool-calls-async#continue-after-claude-ends-its-turn) say what to send.
* **The conversation.** To send the conversation again later, save `messages` right after the last part ends the calls, even if the loop failed.
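
For **Slow work**, one option is to run the command in its own process group and kill the whole group when time runs out or the program stops. This minimal sketch assumes a POSIX system and a `threading.Event` that the last part sets. The helper `run_with_limit` and its parameters are hypothetical.

```python
import contextlib
import os
import signal
import subprocess
import threading
import time


def run_with_limit(
    label: str, command: list[str], limit_seconds: float, stop: threading.Event
) -> tuple[str, bool]:
    """Hypothetical helper: returns the result text and whether the work finished."""
    # POSIX only: a new session puts the command and its children in one process group
    process = subprocess.Popen(
        command,
        stdout=subprocess.PIPE,
        stderr=subprocess.STDOUT,
        text=True,
        start_new_session=True,
    )
    deadline = time.monotonic() + limit_seconds
    while not stop.is_set() and time.monotonic() < deadline:
        try:
            # Calling communicate again after a timeout loses no output
            output, _ = process.communicate(timeout=0.1)
            return f"{label}: {output}", True
        except subprocess.TimeoutExpired:
            continue

    # The group's ID equals the command's process ID, so this kills its children too
    with contextlib.suppress(ProcessLookupError):
        os.killpg(process.pid, signal.SIGKILL)
    process.communicate()
    return f"{label}: The work was stopped. Its outcome is unknown.", False
```

When the second value is `False`, send the text in a `failed` result. A child that starts its own session leaves the group, so this sketch doesn’t stop it.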
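
For **The errors**, you can send every tool call through one function that turns an exception into a `failed` result. In this minimal sketch, `answer_call` and the `handlers` table are hypothetical. It assumes that each handler returns a complete `tool_result` block: a final result for a quick tool, or a running result for a slow one.

```python
import json
from collections.abc import Callable

# Assumed shape: a handler takes the call's ID and input and returns a tool_result block
Handler = Callable[[str, dict], dict]


def answer_call(
    tool_use_id: str, name: str, tool_input: dict, handlers: dict[str, Handler]
) -> dict:
    """Hypothetical helper: returns a result even when the handler raises an error."""
    handler = handlers.get(name)
    if handler is None:
        text = f"Unknown tool: {name}"
    else:
        try:
            return handler(tool_use_id, tool_input)
        except Exception as error:
            # Repeat the name and input, so the error identifies the work
            text = f"{name} {json.dumps(tool_input)}: {error}"
    return {
        "type": "tool_result",
        "tool_use_id": tool_use_id,
        "content": text,
        "status": "failed",
    }


def broken_tool(tool_use_id: str, tool_input: dict) -> dict:
    # Stand-in for a slow tool that can't start
    raise RuntimeError("the test runner is missing")


result = answer_call("call_1", "run_tests", {"package": "api"}, {"run_tests": broken_tool})
print(result["content"])  # run_tests {"package": "api"}: the test runner is missing
```

Catching `Exception` is broad on purpose, but it still lets `KeyboardInterrupt` end the loop and reach the last part.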
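
For **Failed requests**, you can wrap the request in a second layer of retries on top of the SDK’s own. This minimal sketch doubles the delay after each failure (exponential backoff) and gives up when no call is running. The helper `send_with_retries` and its default values are assumptions. It takes the exception classes as a parameter, so look up your SDK’s classes for overload and connection errors.

```python
import time
from collections.abc import Callable
from typing import TypeVar

T = TypeVar("T")


def send_with_retries(
    send: Callable[[], T],
    calls_running: Callable[[], bool],
    retryable: tuple[type[Exception], ...],
    max_attempts: int = 5,  # Assumed defaults: tune them to your slowest tool
    first_delay: float = 5.0,
    max_delay: float = 60.0,
    sleep: Callable[[float], None] = time.sleep,
) -> T:
    """Hypothetical helper: send again after a retryable error while calls run."""
    attempt = 1
    delay = first_delay
    while True:
        try:
            return send()
        except retryable:
            # Stop at the limit, or when there's no running work to protect
            if attempt >= max_attempts or not calls_running():
                raise
        sleep(delay)
        delay = min(delay * 2, max_delay)
        attempt += 1
```

In the Python loop, `send` would make the Messages API request, and `calls_running` could be `lambda: bool(running)`. Any other error still ends the loop right away.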
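
For **The user’s messages** and **Waiting**, one option is a single queue that receives both finished results and the user’s text, so that either one ends a wait. This minimal sketch assumes that background work and an input thread put `(kind, value)` pairs on the queue. The queue, the kinds, and both helpers are hypothetical.

```python
import queue


def hold(events: queue.Queue, limit_seconds: float) -> tuple[list[dict], list[str]]:
    """Hypothetical helper: wait for a result or a user message, up to the limit."""
    results: list[dict] = []
    texts: list[str] = []
    try:
        # Block for the first event only, then take whatever else is already queued
        kind, value = events.get(timeout=limit_seconds)
        while True:
            # Assumed kinds: "user" for the user's text, "result" for a tool_result block
            if kind == "user":
                texts.append(value)
            else:
                results.append(value)
            kind, value = events.get_nowait()
    except queue.Empty:
        return results, texts


def build_user_message(results: list[dict], texts: list[str]) -> dict:
    """Hypothetical helper: results come first, and the user's text follows them."""
    text_blocks = [{"type": "text", "text": text} for text in texts]
    return {"role": "user", "content": [*results, *text_blocks]}


events: queue.Queue = queue.Queue()
events.put(("user", "Run the web tests too."))
events.put(("result", {"type": "tool_result", "tool_use_id": "call_1", "content": "api: ok"}))
message = build_user_message(*hold(events, 30))
print([block["type"] for block in message["content"]])  # ['tool_result', 'text']
```

Because the results and the text stay in separate lists, you can rebuild the message later without losing what the user wrote. Add the answers to any wait calls to `results` before you build the message.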

## Next steps

<CardGroup cols={3}>
  <Card title="Parallel tool use" icon="grid" href="https://platform.claude.com/docs/en/agents-and-tools/tool-use/parallel-tool-use">
    Handle responses in which Claude calls several tools, some of which can be async.
  </Card>

  <Card title="Handle tool calls" icon="wrench" href="https://platform.claude.com/docs/en/agents-and-tools/tool-use/handle-tool-calls">
    Read `tool_use` blocks and format `tool_result` blocks for calls that finish right away.
  </Card>

  <Card title="Stop reasons and fallback" icon="hammer" href="https://platform.claude.com/docs/en/build-with-claude/handling-stop-reasons">
    Handle the stop reasons that end the loop early, such as `max_tokens` and `refusal`.
  </Card>
</CardGroup>