---
title: Make tool calls async
url: https://platform.claude.com/docs/en/agents-and-tools/tool-use/make-tool-calls-async
description: Declare the wait tool, answer a slow tool call with a running result, and send the tool's result when it's ready.
---

One of your tools takes 5 minutes, and your agent goes silent each time Claude calls it. With [async tools](https://platform.claude.com/docs/en/agents-and-tools/tool-use/async-tools), your application answers a slow tool call right away and sends the tool’s result when it’s ready. Use them for custom tools that take minutes. This page gives the changes that every tool loop needs. To send progress updates or end a call early, see [Manage async tool calls](https://platform.claude.com/docs/en/agents-and-tools/tool-use/manage-async-tool-calls).

[How async tools work](https://platform.claude.com/docs/en/agents-and-tools/tool-use/async-tools#how-async-tools-work) shows how a call runs and what your application does meanwhile. It also defines [the terms that this page uses](https://platform.claude.com/docs/en/agents-and-tools/tool-use/async-tools#terms). Some features have limits with async tools or aren’t available: see [Async tools with other features](https://platform.claude.com/docs/en/agents-and-tools/tool-use/async-tools-with-other-features).

## Before you begin

You need a model that [supports async tools](https://platform.claude.com/docs/en/agents-and-tools/tool-use/async-tools#availability-feature-support) and a tool loop of your own. To send requests with the SDK or the CLI, use the [latest version](https://platform.claude.com/docs/en/cli-sdks-libraries/overview#latest-versions).

## Declare the wait tool

The wait tool gives Claude a way to wait for a result. Without it, Claude could only check on the work repeatedly or end its turn with nothing to report.

Add the wait tool to `tools` on the first request of the conversation and keep it on every later request that sends `tools`:

```json
{ "type": "wait_20261101", "name": "wait", "max_wait_seconds": 600 }
```

The API tells Claude the value of `max_wait_seconds` but doesn’t enforce it, so your application has to apply the limit. [The wait tool’s fields](https://platform.claude.com/docs/en/agents-and-tools/tool-use/make-tool-calls-async#the-wait-tools-fields) describes each field.

A request whose `messages` contain a running result or a late result must have an entry for the wait tool. This applies even after every call has ended. Adding the entry later changes `tools`, which affects [prompt caching](https://platform.claude.com/docs/en/agents-and-tools/tool-use/async-tools-with-other-features#prompt-caching) and [preserved thinking](https://platform.claude.com/docs/en/agents-and-tools/tool-use/async-tools-with-other-features#preserved-thinking).

With the wait tool in `tools`, Claude can call `wait` in any response, even when no call is running. Your application has to [answer wait calls](https://platform.claude.com/docs/en/agents-and-tools/tool-use/make-tool-calls-async#answer-a-wait-call). The wait tool counts as one of the request’s tools, so where [forced tool use](https://platform.claude.com/docs/en/agents-and-tools/tool-use/define-tools#forcing-tool-use) is allowed, a `tool_choice` of `any` can pick it, and a `tool_choice` of `tool` can name it.

A custom tool named `wait` doesn’t count as the wait tool, and `tools` can’t have both. If you have a custom tool named `wait`, rename it.
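
One way to follow these rules is to build `tools` once, before the first request, and reuse that list. The following is a minimal sketch. The helper `with_wait_tool` and the `TOOLS` variable are hypothetical names, not part of any SDK, and the `run_tests` definition is shortened for the example:

```python
WAIT_TOOL_TYPE = "wait_20261101"


def with_wait_tool(tools, max_wait_seconds=None):
    """Hypothetical helper: return a copy of `tools` that includes the wait tool."""
    named_wait = [tool for tool in tools if tool.get("name") == "wait"]

    # A custom tool named "wait" can't be in the same list as the wait tool.
    if any(tool.get("type") != WAIT_TOOL_TYPE for tool in named_wait):
        raise ValueError("Rename the custom tool named 'wait'.")
    if named_wait:
        return list(tools)  # The wait tool is already declared.

    entry = {"type": WAIT_TOOL_TYPE, "name": "wait"}
    if max_wait_seconds is not None:
        if not 1 <= max_wait_seconds <= 86400:
            raise ValueError("max_wait_seconds must be from 1 to 86400.")
        entry["max_wait_seconds"] = max_wait_seconds
    return [*tools, entry]


# Build the list once and send the same list on every request.
TOOLS = with_wait_tool(
    [{"name": "run_tests", "input_schema": {"type": "object"}}],
    max_wait_seconds=600,
)
```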

## Answer a call with a running result

While an async call runs, Claude can call a risky tool, such as a deploy or a payment, before an approval or a check has passed. [Enforce any such approval or check in your own code](https://platform.claude.com/docs/en/agents-and-tools/tool-use/handle-async-tool-output-safely#enforce-risky-steps-in-your-own-code).

To make a call async, send a running result as its first result:

```json
{
  "type": "tool_result",
  "tool_use_id": "toolu_01",
  "content": "Started job 12. The tests are still running.",
  "status": "running"
}
```

As usual, answer the response’s other calls in the same message. Only a call to a custom tool can be async: see [Which calls can be async](https://platform.claude.com/docs/en/agents-and-tools/tool-use/make-tool-calls-async#which-calls-can-be-async). For what else `status` can be, see [The values of `status`](https://platform.claude.com/docs/en/agents-and-tools/tool-use/make-tool-calls-async#the-values-of-status).

In a running result’s `content`, say that the work is still running, and include what identifies the work, such as a job ID. Claude needs that ID if another of your tools accepts one, such as a tool that cancels the work. With several calls running at once, repeat the ID in each late result. That can help Claude tell which call the output belongs to.

Keep a call’s first running result short because content that reads like a final outcome can lead Claude to treat the call as finished. Send the work’s output in [late results](https://platform.claude.com/docs/en/agents-and-tools/tool-use/make-tool-calls-async#send-a-late-result). Leave [text from sources outside your control](https://platform.claude.com/docs/en/agents-and-tools/tool-use/handle-async-tool-output-safely#treat-tool-output-as-untrusted) out of that first result.
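
As a sketch of this advice, two small helpers can keep the first result short and repeat the job ID in each late result. The names `running_result` and `late_result` and the exact wording of `content` are assumptions for illustration:

```python
def running_result(tool_use_id, job_id):
    """Hypothetical helper: a short first result with only text that you wrote."""
    return {
        "type": "tool_result",
        "tool_use_id": tool_use_id,
        "content": f"Started job {job_id}. The work is still running.",
        "status": "running",
    }


def late_result(tool_use_id, job_id, output, final=True):
    """Hypothetical helper: a later result that repeats the job ID."""
    block = {
        "type": "tool_result",
        "tool_use_id": tool_use_id,
        "content": f"Job {job_id}: {output}",
    }
    if not final:
        block["status"] = "running"  # A final result doesn't need a status.
    return block
```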

Nothing in a tool’s definition marks it as async, so you choose for each call whether to answer it this way. For example:

* Answer every call of a slow tool with a running result.
* Answer with a running result only if the tool hasn’t finished after a few seconds.
* Let Claude choose through a tool input of your own, such as `run_in_background`.
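
The second option might look like this minimal sketch, which assumes that each tool is a function that returns text and can run in a thread. The names `first_result`, `running`, and `grace_seconds`, and the 3-second default, are hypothetical:

```python
from concurrent import futures

executor = futures.ThreadPoolExecutor()
running = {}  # Hypothetical registry: tool_use_id -> Future of a running call


def first_result(tool_use_id, job_id, work, grace_seconds=3.0):
    """Run `work` and return the call's first tool_result block."""
    future = executor.submit(work)
    done, _ = futures.wait([future], timeout=grace_seconds)
    block = {"type": "tool_result", "tool_use_id": tool_use_id}

    if not done:
        # Too slow: keep the future so that its output can go in a late result.
        running[tool_use_id] = future
        block["content"] = f"Started job {job_id}. The work is still running."
        block["status"] = "running"
    elif future.exception() is not None:
        block["content"] = f"The tool failed: {future.exception()!r}"
        block["status"] = "failed"
    else:
        # Finished in time: an ordinary final result, with no status.
        block["content"] = future.result()
    return block
```

With this approach, a fast call never becomes async, and a slow call delays the next request by at most the grace period.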

## Answer a wait call

Claude calls the wait tool like any tool that your application runs. The response has a `stop_reason` of `tool_use` and a `tool_use` block:

```json
{ "type": "tool_use", "id": "toolu_02", "name": "wait", "input": { "timeout_seconds": 120 } }
```

`timeout_seconds` is optional. Claude sets it to limit this one wait, but the API doesn’t act on it.

You can hold a wait call, which means leaving it unanswered for a while. First, decide whether to hold it:

* If no call is running, don’t hold it: no result can arrive.
* If the response also calls another tool, don’t hold it. One message answers every call of a response, so holding would delay that tool’s first result. This also applies when the other call is a server tool call or an MCP connector call with no result: see [With server tools in the request](https://platform.claude.com/docs/en/agents-and-tools/tool-use/async-tools-with-other-features#with-server-tools-in-the-request).
* Otherwise, hold it until a running call has a result to send, the user sends a message, or the time limit passes, whichever comes first.

The time limit is the smaller of `timeout_seconds` and `max_wait_seconds`, or whichever one is set. With neither set, there’s no limit, so consider setting one of your own. The limit covers one wait, and Claude can call `wait` again. To give up on a call that never finishes, [end the call](https://platform.claude.com/docs/en/agents-and-tools/tool-use/manage-async-tool-calls#end-a-call-early). A wait that outlasts the cache’s lifetime loses the cache: see [what affects the cache](https://platform.claude.com/docs/en/agents-and-tools/tool-use/async-tools-with-other-features#prompt-caching).
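
The decision to hold and the time limit can be sketched as follows. The function names and the 900-second fallback are hypothetical. The sketch assumes that content blocks are plain dictionaries, that server tool calls and MCP connector calls have the block types `server_tool_use` and `mcp_tool_use`, and that your application puts both ready results and user messages on one queue:

```python
import queue
import time

# Assumption: the block types that represent a call in a response.
CALL_TYPES = {"tool_use", "server_tool_use", "mcp_tool_use"}


def should_hold(content, running_ids):
    """Return True if the wait call in this response can be held."""
    if not running_ids:
        return False  # No result can arrive.
    answered = {block.get("tool_use_id") for block in content}
    # Any other call that has no result in the response rules out holding.
    return not any(
        block["type"] in CALL_TYPES
        and block.get("name") != "wait"
        and block["id"] not in answered
        for block in content
    )


def wait_limit(timeout_seconds, max_wait_seconds, fallback=900):
    """Return the smaller limit, or your own fallback if neither is set."""
    limits = [s for s in (timeout_seconds, max_wait_seconds) if s is not None]
    return min(limits) if limits else fallback


def hold(events, limit):
    """Block until an event arrives or the limit passes.

    Returns the event (None on timeout) and the whole seconds held.
    """
    start = time.monotonic()
    try:
        event = events.get(timeout=limit)
    except queue.Empty:
        event = None
    return event, int(time.monotonic() - start)
```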

Then, answer the wait call with an ordinary `tool_result` block in the next `user` message and put the late results in the same message. The answer can’t be a running result.

Anthropic recommends this wording for the answer, which tells Claude how the wait ended. The API doesn’t check it.

| The message with the answer | `content` |
| ----- | ----- |
| Has a late result, running or final | `A result arrived.` |
| Has none, and leaves a call running | `No news. The wait ended after {seconds} seconds.` |
| Has none, and leaves no call running | `No call is running.` |

`{seconds}` is the number of whole seconds that you held the wait call. If you didn’t hold it, that’s `0`.
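
The table maps to a small function. This is a minimal sketch: `wait_answer` and its parameter names are hypothetical, and the strings are the recommended wording:

```python
def wait_answer(wait_id, has_late_result, call_left_running, seconds_held=0):
    """Hypothetical helper: build the tool_result block that answers a wait call."""
    if has_late_result:
        content = "A result arrived."
    elif call_left_running:
        # int() keeps whole seconds only.
        content = f"No news. The wait ended after {int(seconds_held)} seconds."
    else:
        content = "No call is running."
    # No status: the answer to a wait call can't be a running result.
    return {"type": "tool_result", "tool_use_id": wait_id, "content": content}
```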

If the user sends a message while you hold a wait call, stop holding it. Answer it and put the user’s own text last in the same message, after any late results. If a call stays running, Anthropic recommends that you add a space and then this text to the end of the answer’s `content`:

```text wrap
If a message from the user follows that you have not answered and it needs a tool call, make that call now. Otherwise write your reply in a response with no call, even if you can only say that the work is still running. Do not call wait in that response.
```

The user’s message can also arrive while Claude is calling other tools. With no wait call to answer, this text has no place to go, and Claude’s reply often doesn’t reach you. If the message can wait, keep it until Claude calls only `wait` or ends its turn.
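
For the case where the user’s message interrupts a held wait call, a minimal sketch of the message might look like this. The name `interrupted_wait_message` and its parameters are hypothetical. It assumes that `answer` is the wait call’s `tool_result` block with a string as `content`:

```python
REPLY_HINT = (
    "If a message from the user follows that you have not answered and it needs "
    "a tool call, make that call now. Otherwise write your reply in a response "
    "with no call, even if you can only say that the work is still running. "
    "Do not call wait in that response."
)


def interrupted_wait_message(answer, late_results, user_text, call_left_running):
    """Hypothetical helper: answer the wait call and pass on the user's text."""
    if call_left_running:
        # Copy the block, then add a space and the recommended text.
        answer = {**answer, "content": f"{answer['content']} {REPLY_HINT}"}
    return {
        "role": "user",
        # tool_result blocks come first, and the user's own text comes last.
        "content": [answer, *late_results, {"type": "text", "text": user_text}],
    }
```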

Claude’s text before a `wait` call doesn’t always reach you as a `text` block: see [Show Claude’s text to the user](https://platform.claude.com/docs/en/agents-and-tools/tool-use/manage-async-tool-calls#show-claudes-text-to-the-user).

## Send a late result

To send a late result, add a `tool_result` block with the `tool_use_id` of the earlier call to your next `user` message. The following message answers the wait call and then sends the late result. A final result doesn’t need a `status`, so this one has none:

```json
{
  "role": "user",
  "content": [
    { "type": "tool_result", "tool_use_id": "toolu_02", "content": "A result arrived." },
    {
      "type": "tool_result",
      "tool_use_id": "toolu_01",
      "content": "227 passed, 1 failed: test_login"
    }
  ]
}
```

Follow these rules when you send a late result:

* **Wait for a response from Claude.** Two results for one call need a response from Claude between them. If a result is ready while a request is in flight, send it in the message after the response to that request. The API merges consecutive `user` messages, so a second `user` message doesn’t separate two results.
* **Send one result for each call in a message.** If a call has several late outputs to send, join them into one block with the `status` of the newest. To join text, put a line break between the outputs. Don’t join a late output to the call’s first running result: see [After a response that you leave out](https://platform.claude.com/docs/en/agents-and-tools/tool-use/manage-async-tool-calls#after-a-response-that-you-leave-out).
* **Use the same `content` as any tool result.** A running result or a late result follows the [rules for any `tool_result` block](https://platform.claude.com/docs/en/agents-and-tools/tool-use/handle-tool-calls#handling-results-from-client-tools). One rule differs: a running result or a late result can’t contain [`tool_reference` blocks](https://platform.claude.com/docs/en/agents-and-tools/tool-use/tool-search-tool#custom-tool-search-implementation). Send those blocks in one final result as the call’s first result, once the tool has finished.
* **Put results before any text.** As in every `user` message, `tool_result` blocks come first. Among themselves, they can be in any order.
* **Send nothing after the final result.** Drop any output that arrives later.
* **Keep the call in `messages`.** Keep the call and all its results while the call is running. After the call has ended, keep the call and its first result for as long as `messages` contain a later result of that call.
* **Keep the tool defined.** Keep the tool’s definition in every later request of the conversation even after the call has ended. Otherwise, the request returns a 400 error. To stop Claude from calling the tool, see [Mid-conversation tool changes](https://platform.claude.com/docs/en/agents-and-tools/tool-use/async-tools-with-other-features#mid-conversation-tool-changes).
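
Two of these rules, one result for each call and nothing after the final result, can be sketched together. The names `join_late_outputs`, `pending`, and `ended` are hypothetical. The sketch assumes text-only outputs, queued oldest first, for calls whose first result Claude has already responded to:

```python
def join_late_outputs(pending, ended):
    """Hypothetical helper: turn queued outputs into one block for each call.

    pending: (tool_use_id, text, status) tuples, oldest first.
    ended: IDs of calls that already have a final result. Updated in place.
    """
    blocks = {}
    for tool_use_id, text, status in pending:
        if tool_use_id in ended:
            continue  # Drop output that arrives after the final result.
        block = blocks.get(tool_use_id)
        if block is None:
            blocks[tool_use_id] = {
                "type": "tool_result",
                "tool_use_id": tool_use_id,
                "content": text,
                "status": status,
            }
        else:
            block["content"] += "\n" + text  # Join text with a line break.
            block["status"] = status  # The newest status wins.
        if status != "running":
            ended.add(tool_use_id)
    return list(blocks.values())
```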

What else goes in the message with the late result depends on Claude’s last response:

* After a response with tool calls, the late result goes in the message that answers them.
* After a response that ended the turn, the late result can be the whole message, unless [the response was empty](https://platform.claude.com/docs/en/agents-and-tools/tool-use/make-tool-calls-async#if-the-response-is-empty).
* After a response with a server tool call or an MCP connector call that has no result yet, see [With server tools in the request](https://platform.claude.com/docs/en/agents-and-tools/tool-use/async-tools-with-other-features#with-server-tools-in-the-request).

A late result is tool output even when it repeats the job ID, so [handle late results as untrusted](https://platform.claude.com/docs/en/agents-and-tools/tool-use/handle-async-tool-output-safely#treat-tool-output-as-untrusted).

## Continue after Claude ends its turn

Claude can end its turn while a call is running, for example to answer the user or to report on one call while another runs. Ending its turn is a normal part of the conversation, not the end of the work. The response has a `stop_reason` of `end_turn` and no tool call. A loop that stops there never sends the call’s result, so keep going until no call is running:

1. Wait until one of the running calls has a result to send. There’s no wait call to answer here.
2. Send a `user` message with the late results. Claude’s response can call tools or end the turn again. [Don’t count that message as the user’s approval](https://platform.claude.com/docs/en/agents-and-tools/tool-use/handle-async-tool-output-safely#check-what-arrives-in-user-messages) of a risky call.

Set your own limit on how long to wait. Make it longer than your slowest tool takes. When it passes, [end the calls](https://platform.claude.com/docs/en/agents-and-tools/tool-use/manage-async-tool-calls#end-a-call-early).
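
The step after an `end_turn` response might look like this minimal sketch. The names `late_results_message`, `running`, `results`, and `limit_seconds` are hypothetical. It assumes that each tool puts exactly one final `tool_result` block on the queue, so no outputs need joining:

```python
import queue


def late_results_message(running, results, limit_seconds):
    """Hypothetical helper: wait for results and build the next user message.

    running: set of IDs of running calls. Updated in place.
    Returns None when no call is running, so the loop can stop.
    """
    if not running:
        return None
    try:
        blocks = [results.get(timeout=limit_seconds)]
    except queue.Empty:
        # Your own limit passed: the caller should end these calls.
        raise TimeoutError(f"Still running: {sorted(running)}") from None

    # Include any other result that is already ready.
    while True:
        try:
            blocks.append(results.get_nowait())
        except queue.Empty:
            break

    running.difference_update(block["tool_use_id"] for block in blocks)
    return {"role": "user", "content": blocks}
```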

In rare cases, Claude calls the same tool again and doesn’t use the late result. If a second run would cost money or change something, make a repeat call safe. For example, return the job that’s already running or its stored result, and don’t start the work again.
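
One way to make a repeat call safe is to key jobs by the tool’s input. In this sketch, `JobRegistry` and its methods are hypothetical, and it assumes that two calls with the same input mean the same work:

```python
import json


class JobRegistry:
    """Hypothetical registry that starts each piece of work only once."""

    def __init__(self, start):
        self._start = start  # Starts the work and returns a job ID.
        self._jobs = {}

    @staticmethod
    def _key(tool_input):
        # sort_keys makes the key independent of the order of the input's fields.
        return json.dumps(tool_input, sort_keys=True)

    def call(self, tool_input):
        """Return the result's content and whether this call started the work."""
        key = self._key(tool_input)
        job = self._jobs.get(key)
        if job is None:
            job_id = self._start(tool_input)
            self._jobs[key] = {"id": job_id, "result": None}
            return f"Started job {job_id}. The work is still running.", True
        if job["result"] is None:
            return f"Job {job['id']} is already running.", False
        return job["result"], False  # The stored result of the earlier run

    def finish(self, tool_input, result):
        self._jobs[self._key(tool_input)]["result"] = result
```

A stored result can go stale, for example after the code under test changes, so a real registry would also need a way to expire entries.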

If the user sends a message while you wait, what you send depends on the results:

* If no result is ready, send the user’s message as usual. The call stays running.
* If a result is ready, put it before the user’s text in the same message.

On Claude Haiku 5.5, send a ready result in a request of its own, and send the user’s text after Claude’s response. This model disregards a late result more often when the user’s text is in the same message.
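
These cases can be sketched as one function that returns the message to send now and any text to keep for later. The name `next_user_message` and the `separate` flag, which you would set for Claude Haiku 5.5, are hypothetical:

```python
def next_user_message(ready_results, user_text, separate=False):
    """Hypothetical helper: return (message to send now, text to send later)."""
    text_block = {"type": "text", "text": user_text}
    if not ready_results:
        # No result is ready: an ordinary user message. The call stays running.
        return {"role": "user", "content": [text_block]}, None
    if separate:
        # Send the results alone and keep the text until Claude has responded.
        return {"role": "user", "content": list(ready_results)}, user_text
    # Results go before the user's text.
    return {"role": "user", "content": [*ready_results, text_block]}, None
```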

[Build an async tool loop](https://platform.claude.com/docs/en/agents-and-tools/tool-use/async-tool-loop) has a complete program and a table of what the loop does after each kind of response. [Async tool errors](https://platform.claude.com/docs/en/agents-and-tools/tool-use/async-tool-errors) lists the errors.

### If the response is empty

The response that ended the turn can be empty: its `content` has no blocks. A loop that stores every response needs a check for this. Leave an empty response out of `messages`. When a result is ready, follow [After a response that you leave out](https://platform.claude.com/docs/en/agents-and-tools/tool-use/manage-async-tool-calls#after-a-response-that-you-leave-out).

The API accepts an empty response in `messages` with the late result after it, but Claude might then call `wait` and not report the result.
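
A minimal sketch of the check, with `store_response` as a hypothetical helper name:

```python
def store_response(messages, content):
    """Hypothetical helper: append a response to the history unless it's empty.

    Returns False when the response was left out, so the loop can handle
    the next result accordingly.
    """
    if not content:
        return False
    messages.append({"role": "assistant", "content": content})
    return True
```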

## Text that the API adds

The API adds short text of its own to running results and late results. This text counts toward input tokens. In a late result, the API adds one or two tokens for each line of your output. With the wait tool in `tools`, the API might also add a short paragraph to the system prompt. That paragraph doesn’t count toward input tokens, but it uses some of the context window. You don’t write or parse any of this text.

The text that the API adds to results gives each async call a short reference. Only Claude uses the reference: it isn’t the call’s `id`, and you don’t send or parse it. The reference can still appear in Claude’s responses or thinking, so anyone who can read those, such as your users, can see it. It doesn’t prove that a result is real.

## Technical details and rules

### The wait tool’s fields

The wait tool’s entry has these fields:

| Field | Description |
| ----- | ----- |
| `type` | Always `wait_20261101`. |
| `name` | Always `wait`. |
| `max_wait_seconds` | Optional. The longest that one wait can last, as an integer number of seconds from `1` to `86400`. |
| `cache_control` | Optional, as on any tool. |

### The values of `status`

`status` can have one of three values:

| Value | Meaning |
| ----- | ----- |
| `running` | The call is still running and accepts more results. |
| `completed` | The call has ended. A block with neither `status` nor `is_error` means the same. |
| `failed` | The call has ended with an error. It means the same as `is_error: true`. |

A block can’t have both `status` and `is_error`, whatever their values. As with `is_error: true`, the `content` of a `failed` result must be text and can’t be empty.

Whatever its `content` says, a first result with no `status` is a final result, so the call accepts no late results. The first result of any tool that your application runs can carry `completed` or `failed`, and such a call doesn’t need the wait tool.
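
To catch mistakes before you send a request, you could check each block against these rules. This is a partial sketch, not the API’s own validation. The name `leaves_call_running` is hypothetical, and it assumes that text content is a string or a list of `text` blocks:

```python
STATUSES = {"running", "completed", "failed"}


def leaves_call_running(block):
    """Hypothetical check: validate a tool_result and say if the call stays open."""
    if "status" in block and "is_error" in block:
        raise ValueError("A block can't have both status and is_error.")
    status = block.get("status")
    if status is not None and status not in STATUSES:
        raise ValueError(f"Unknown status: {status}")

    if status == "failed" or block.get("is_error"):
        content = block.get("content")
        if isinstance(content, list):
            # Every block must be text. Join them to check for emptiness.
            if any(part.get("type") != "text" for part in content):
                raise ValueError("A failed result must be text.")
            content = "".join(part["text"] for part in content)
        if not content:
            raise ValueError("A failed result can't be empty.")

    # Only "running" keeps the call open, whatever the content says.
    return status == "running"
```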

### Which calls can be async

A call can be async only if its tool is a custom tool that the request defines. These calls can’t be async:

* A call to a [server tool](https://platform.claude.com/docs/en/agents-and-tools/tool-use/server-tools) or to a tool of the [MCP connector](https://platform.claude.com/docs/en/agents-and-tools/mcp-connector)
* A call to an [Anthropic-schema client tool](https://platform.claude.com/docs/en/agents-and-tools/tool-use/how-tool-use-works#anthropic-schema-tools-client-executed), such as the bash, text editor, memory, or computer use tool
* A call to the wait tool
* A call that Claude’s code made ([programmatic tool calling](https://platform.claude.com/docs/en/agents-and-tools/tool-use/programmatic-tool-calling))
* A call whose tool the request no longer defines (see “Keep the tool defined” in [Send a late result](https://platform.claude.com/docs/en/agents-and-tools/tool-use/make-tool-calls-async#send-a-late-result))
* A call whose result has [`tool_reference` blocks](https://platform.claude.com/docs/en/agents-and-tools/tool-use/tool-search-tool#custom-tool-search-implementation)

If your agent runs slow commands through an Anthropic-schema client tool, such as the bash tool, give the agent a custom tool for those commands.
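
A loop could check these conditions before it sends a running result. In this sketch, `can_be_async` and its two flags are hypothetical, and your application has to supply the flags’ values. It assumes that a custom tool’s definition has no `type` or has the type `custom`:

```python
def can_be_async(call, tools, from_claude_code=False, returns_tool_references=False):
    """Hypothetical check: can this call get a running result?"""
    if call["type"] != "tool_use":
        return False  # Not a call that your application runs
    if from_claude_code or returns_tool_references:
        return False
    tool = next((t for t in tools if t.get("name") == call["name"]), None)
    if tool is None:
        return False  # The request no longer defines the tool.
    # Assumption: the wait tool and Anthropic-schema tools have their own type.
    return tool.get("type", "custom") == "custom"
```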

### The whole conversation in one request

In this example, a coding agent has a `run_tests` tool that takes 4 minutes. The conversation needs three requests:

| Request | What your application adds to `messages` | How Claude responds |
| ----- | ----- | ----- |
| 1 | The user’s task | Calls `run_tests` |
| 2 | Right away, a result for `run_tests` with `status: "running"` | Says that the tests are running and then calls `wait` |
| 3 | When the tests finish 4 minutes later, a result for `wait` and a second result for `run_tests` that has the outcome | Reports which test failed |

Between requests 2 and 3, your application leaves the `wait` call unanswered until the tests finish.

The following code sends request 3, which contains the whole conversation. Your loop builds this history one request at a time, as in [Build an async tool loop](https://platform.claude.com/docs/en/agents-and-tools/tool-use/async-tool-loop).

<CodeGroup>
  <CodeGroupItem>
    This request sends the access token from your [CLI sign-in](https://platform.claude.com/docs/en/manage-claude/authentication#sign-in-with-the-cli). A workload, such as a CI job, uses a token from [Workload Identity Federation](https://platform.claude.com/docs/en/manage-claude/workload-identity-federation#authenticate-from-your-workload) instead. If you have a Developer API key, [send the key in place of the token](https://platform.claude.com/docs/en/manage-claude/api-keys#run-the-docs-samples-with-a-key). [Authentication](https://platform.claude.com/docs/en/manage-claude/authentication) lists other credentials.

    ```bash cURL
    curl https://api.anthropic.com/v1/messages \
      -H "Authorization: Bearer $(ant auth print-credentials --access-token)" \
      -H "anthropic-version: 2026-10-21" \
      -H "content-type: application/json" \
      -d '{
        "model": "claude-opus-5-6",
        "max_tokens": 1024,
        "tools": [
          {
            "name": "run_tests",
            "description": "Run the test suite of one package. A run takes minutes.",
            "input_schema": {
              "type": "object",
              "properties": {"package": {"type": "string"}},
              "required": ["package"]
            }
          },
          {"type": "wait_20261101", "name": "wait"}
        ],
        "messages": [
          {"role": "user", "content": "Run the tests of the api package and tell me what failed."},
          {"role": "assistant", "content": [
            {"type": "tool_use", "id": "toolu_01", "name": "run_tests", "input": {"package": "api"}}
          ]},
          {"role": "user", "content": [
            {
              "type": "tool_result",
              "tool_use_id": "toolu_01",
              "content": "Started job 12. The tests are still running.",
              "status": "running"
            }
          ]},
          {"role": "assistant", "content": [
            {"type": "text", "text": "The tests are running."},
            {"type": "tool_use", "id": "toolu_02", "name": "wait", "input": {}}
          ]},
          {"role": "user", "content": [
            {"type": "tool_result", "tool_use_id": "toolu_02", "content": "A result arrived."},
            {
              "type": "tool_result",
              "tool_use_id": "toolu_01",
              "content": "227 passed, 1 failed: test_login"
            }
          ]}
        ]
      }'
    ```
  </CodeGroupItem>

  ```bash CLI
  ant messages create <<'YAML'
  model: claude-opus-5-6
  max_tokens: 1024
  tools:
    - name: run_tests
      description: Run the test suite of one package. A run takes minutes.
      input_schema:
        type: object
        properties:
          package:
            type: string
        required:
          - package
    - type: wait_20261101
      name: wait
  messages:
    - role: user
      content: Run the tests of the api package and tell me what failed.
    - role: assistant
      content:
        - type: tool_use
          id: toolu_01
          name: run_tests
          input:
            package: api
    - role: user
      content:
        - type: tool_result
          tool_use_id: toolu_01
          content: Started job 12. The tests are still running.
          status: running
    - role: assistant
      content:
        - type: text
          text: The tests are running.
        - type: tool_use
          id: toolu_02
          name: wait
          input: {}
    - role: user
      content:
        - type: tool_result
          tool_use_id: toolu_02
          content: A result arrived.
        - type: tool_result
          tool_use_id: toolu_01
          content: "227 passed, 1 failed: test_login"
  YAML
  ```

  ```python Python
  import anthropic

  client = anthropic.Anthropic()

  response = client.messages.create(
      model="claude-opus-5-6",
      max_tokens=1024,
      tools=[
          {
              "name": "run_tests",
              "description": "Run the test suite of one package. A run takes minutes.",
              "input_schema": {
                  "type": "object",
                  "properties": {"package": {"type": "string"}},
                  "required": ["package"],
              },
          },
          {"type": "wait_20261101", "name": "wait"},
      ],
      messages=[
          {
              "role": "user",
              "content": "Run the tests of the api package and tell me what failed.",
          },
          {
              "role": "assistant",
              "content": [
                  {
                      "type": "tool_use",
                      "id": "toolu_01",
                      "name": "run_tests",
                      "input": {"package": "api"},
                  }
              ],
          },
          # The first result, sent at once: the call is running
          {
              "role": "user",
              "content": [
                  {
                      "type": "tool_result",
                      "tool_use_id": "toolu_01",
                      "content": "Started job 12. The tests are still running.",
                      "status": "running",
                  }
              ],
          },
          {
              "role": "assistant",
              "content": [
                  {"type": "text", "text": "The tests are running."},
                  {"type": "tool_use", "id": "toolu_02", "name": "wait", "input": {}},
              ],
          },
          # Sent when the tests finished: the answer to wait and the late result
          {
              "role": "user",
              "content": [
                  {
                      "type": "tool_result",
                      "tool_use_id": "toolu_02",
                      "content": "A result arrived.",
                  },
                  {
                      "type": "tool_result",
                      "tool_use_id": "toolu_01",
                      "content": "227 passed, 1 failed: test_login",
                  },
              ],
          },
      ],
  )

  for block in response.content:
      if block.type == "text":
          print(block.text)
  ```

  ```typescript TypeScript
  import Anthropic from "@anthropic-ai/sdk";

  const client = new Anthropic();

  const response = await client.messages.create({
    model: "claude-opus-5-6",
    max_tokens: 1024,
    tools: [
      {
        name: "run_tests",
        description: "Run the test suite of one package. A run takes minutes.",
        input_schema: {
          type: "object",
          properties: { package: { type: "string" } },
          required: ["package"]
        }
      },
      { type: "wait_20261101", name: "wait" }
    ],
    messages: [
      { role: "user", content: "Run the tests of the api package and tell me what failed." },
      {
        role: "assistant",
        content: [
          { type: "tool_use", id: "toolu_01", name: "run_tests", input: { package: "api" } }
        ]
      },
      // The first result, sent at once: the call is running
      {
        role: "user",
        content: [
          {
            type: "tool_result",
            tool_use_id: "toolu_01",
            content: "Started job 12. The tests are still running.",
            status: "running"
          }
        ]
      },
      {
        role: "assistant",
        content: [
          { type: "text", text: "The tests are running." },
          { type: "tool_use", id: "toolu_02", name: "wait", input: {} }
        ]
      },
      // Sent when the tests finished: the answer to wait and the late result
      {
        role: "user",
        content: [
          { type: "tool_result", tool_use_id: "toolu_02", content: "A result arrived." },
          {
            type: "tool_result",
            tool_use_id: "toolu_01",
            content: "227 passed, 1 failed: test_login"
          }
        ]
      }
    ]
  });

  for (const block of response.content) {
    if (block.type === "text") {
      console.log(block.text);
    }
  }
  ```

  ```csharp C#
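  using System;
  using System.Collections.Generic;
  using System.Text.Json;
  using Anthropic;
  using Anthropic.Models.Messages;

  AnthropicClient client = new();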

  var response = await client.Messages.Create(
      new MessageCreateParams
      {
          Model = Model.ClaudeOpus5_6,
          MaxTokens = 1024,
          Tools =
          [
              new Tool
              {
                  Name = "run_tests",
                  Description = "Run the test suite of one package. A run takes minutes.",
                  InputSchema = new()
                  {
                      Properties = new Dictionary<string, JsonElement>
                      {
                          ["package"] = JsonSerializer.SerializeToElement(new { type = "string" }),
                      },
                      Required = ["package"],
                  },
              },
              new WaitTool20261101(),
          ],
          Messages =
          [
              new UserMessageParam
              {
                  Content = "Run the tests of the api package and tell me what failed.",
              },
              new AssistantMessageParam
              {
                  Content = new List<ContentBlockParam>
                  {
                      new ToolUseBlockParam
                      {
                          ID = "toolu_01",
                          Name = "run_tests",
                          Input = new Dictionary<string, JsonElement>
                          {
                              ["package"] = JsonSerializer.SerializeToElement("api"),
                          },
                      },
                  },
              },
              // The first result, sent at once: the call is running
              new UserMessageParam
              {
                  Content = new List<ContentBlockParam>
                  {
                      new ToolResultBlockParam("toolu_01")
                      {
                          Content = "Started job 12. The tests are still running.",
                          Status = ToolResultBlockParamStatus.Running,
                      },
                  },
              },
              new AssistantMessageParam
              {
                  Content = new List<ContentBlockParam>
                  {
                      new TextBlockParam("The tests are running."),
                      new ToolUseBlockParam
                      {
                          ID = "toolu_02",
                          Name = "wait",
                          Input = new Dictionary<string, JsonElement>(),
                      },
                  },
              },
              // Sent when the tests finished: the answer to wait and the late result
              new UserMessageParam
              {
                  Content = new List<ContentBlockParam>
                  {
                      new ToolResultBlockParam("toolu_02") { Content = "A result arrived." },
                      new ToolResultBlockParam("toolu_01")
                      {
                          Content = "227 passed, 1 failed: test_login",
                      },
                  },
              },
          ],
      }
  );

  foreach (var block in response.Content)
  {
      if (block.TryPickText(out var textBlock))
      {
          Console.WriteLine(textBlock.Text);
      }
  }
  ```

  ```go Go
  package main

  import (
  	"context"
  	"fmt"
  	"log"

  	"github.com/anthropics/anthropic-sdk-go/v2"
  )

  func main() {
  	client := anthropic.NewClient()

  	response, err := client.Messages.New(context.Background(), anthropic.MessageNewParams{
  		Model:     anthropic.ModelClaudeOpus5_6,
  		MaxTokens: 1024,
  		Tools: []anthropic.ToolUnionParam{
  			{OfTool: &anthropic.ToolParam{
  				Name:        "run_tests",
  				Description: anthropic.String("Run the test suite of one package. A run takes minutes."),
  				InputSchema: anthropic.ToolInputSchemaParam{
  					Properties: map[string]any{"package": map[string]any{"type": "string"}},
  					Required:   []string{"package"},
  				},
  			}},
  			{OfWaitTool20261101: &anthropic.WaitTool20261101Param{}},
  		},
  		Messages: []anthropic.MessageParam{
  			anthropic.NewUserMessage(
  				anthropic.NewTextBlock("Run the tests of the api package and tell me what failed."),
  			),
  			anthropic.NewAssistantMessage(
  				anthropic.NewToolUseBlock("toolu_01", map[string]any{"package": "api"}, "run_tests"),
  			),
  			// The first result, sent at once: the call is running
  			anthropic.NewUserMessage(
  				anthropic.ContentBlockParamUnion{OfToolResult: &anthropic.ToolResultBlockParam{
  					ToolUseID: "toolu_01",
  					Content: []anthropic.ToolResultBlockParamContentUnion{
  						{OfText: &anthropic.TextBlockParam{Text: "Started job 12. The tests are still running."}},
  					},
  					Status: anthropic.ToolResultBlockParamStatusRunning,
  				}},
  			),
  			anthropic.NewAssistantMessage(
  				anthropic.NewTextBlock("The tests are running."),
  				anthropic.NewToolUseBlock("toolu_02", map[string]any{}, "wait"),
  			),
  			// Sent when the tests finished: the answer to wait and the late result
  			anthropic.NewUserMessage(
  				anthropic.ContentBlockParamUnion{OfToolResult: &anthropic.ToolResultBlockParam{
  					ToolUseID: "toolu_02",
  					Content: []anthropic.ToolResultBlockParamContentUnion{
  						{OfText: &anthropic.TextBlockParam{Text: "A result arrived."}},
  					},
  				}},
  				anthropic.ContentBlockParamUnion{OfToolResult: &anthropic.ToolResultBlockParam{
  					ToolUseID: "toolu_01",
  					Content: []anthropic.ToolResultBlockParamContentUnion{
  						{OfText: &anthropic.TextBlockParam{Text: "227 passed, 1 failed: test_login"}},
  					},
  				}},
  			),
  		},
  	})
  	if err != nil {
  		log.Fatal(err)
  	}

  	for _, block := range response.Content {
  		if textBlock, ok := block.AsAny().(anthropic.TextBlock); ok {
  			fmt.Println(textBlock.Text)
  		}
  	}
  }
  ```

  ```java Java
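  import com.anthropic.client.AnthropicClient;
  import com.anthropic.client.okhttp.AnthropicOkHttpClient;
  import com.anthropic.core.JsonValue;
  import com.anthropic.models.messages.ContentBlockParam;
  import com.anthropic.models.messages.Message;
  import com.anthropic.models.messages.MessageCreateParams;
  import com.anthropic.models.messages.Model;
  import com.anthropic.models.messages.Tool;
  import com.anthropic.models.messages.ToolResultBlockParam;
  import com.anthropic.models.messages.ToolUseBlockParam;
  import com.anthropic.models.messages.WaitTool20261101;
  import java.util.List;
  import java.util.Map;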

  void main() {
      AnthropicClient client = AnthropicOkHttpClient.fromEnv();

      Message response = client.messages().create(MessageCreateParams.builder()
          .model(Model.CLAUDE_OPUS_5_6)
          .maxTokens(1024)
          .addTool(Tool.builder()
              .name("run_tests")
              .description("Run the test suite of one package. A run takes minutes.")
              .inputSchema(Tool.InputSchema.builder()
                  .properties(Tool.InputSchema.Properties.builder()
                      .putAdditionalProperty("package", JsonValue.from(Map.of("type", "string")))
                      .build())
                  .addRequired("package")
                  .build())
              .build())
          .addTool(WaitTool20261101.builder().build())
          .addUserMessage("Run the tests of the api package and tell me what failed.")
          .addAssistantMessageOfContentBlockParams(List.of(
              ContentBlockParam.ofToolUse(ToolUseBlockParam.builder()
                  .id("toolu_01")
                  .name("run_tests")
                  .input(ToolUseBlockParam.Input.builder()
                      .putAdditionalProperty("package", JsonValue.from("api"))
                      .build())
                  .build())))
          // The first result, sent at once: the call is running
          .addUserMessageOfContentBlockParams(List.of(
              ContentBlockParam.ofToolResult(ToolResultBlockParam.builder()
                  .toolUseId("toolu_01")
                  .content("Started job 12. The tests are still running.")
                  .status(ToolResultBlockParam.Status.RUNNING)
                  .build())))
          .addAssistantMessageOfContentBlockParams(List.of(
              ContentBlockParam.ofText("The tests are running."),
              ContentBlockParam.ofToolUse(ToolUseBlockParam.builder()
                  .id("toolu_02")
                  .name("wait")
                  .input(ToolUseBlockParam.Input.builder().build())
                  .build())))
          // Sent when the tests finish: the answer to the wait call and the late result
          .addUserMessageOfContentBlockParams(List.of(
              ContentBlockParam.ofToolResult(ToolResultBlockParam.builder()
                  .toolUseId("toolu_02")
                  .content("A result arrived.")
                  .build()),
              ContentBlockParam.ofToolResult(ToolResultBlockParam.builder()
                  .toolUseId("toolu_01")
                  .content("227 passed, 1 failed: test_login")
                  .build())))
          .build());

      response.content().stream()
          .flatMap(block -> block.text().stream())
          .forEach(textBlock -> IO.println(textBlock.text()));
  }
  ```

  ```php PHP
  use Anthropic\Client;
  use Anthropic\Messages\Model;
  use Anthropic\Messages\TextBlock;
  use Anthropic\Messages\TextBlockParam;
  use Anthropic\Messages\Tool;
  use Anthropic\Messages\ToolResultBlockParam;
  use Anthropic\Messages\ToolResultBlockParam\Status;
  use Anthropic\Messages\ToolUseBlockParam;
  use Anthropic\Messages\WaitTool20261101;

  $client = new Client();

  $response = $client->messages->create(
      model: Model::CLAUDE_OPUS_5_6,
      maxTokens: 1024,
      tools: [
          Tool::with(
              name: 'run_tests',
              description: 'Run the test suite of one package. A run takes minutes.',
              inputSchema: [
                  'type' => 'object',
                  'properties' => ['package' => ['type' => 'string']],
                  'required' => ['package'],
              ],
          ),
          WaitTool20261101::with(),
      ],
      messages: [
          ['role' => 'user', 'content' => 'Run the tests of the api package and tell me what failed.'],
          [
              'role' => 'assistant',
              'content' => [
                  ToolUseBlockParam::with(id: 'toolu_01', name: 'run_tests', input: ['package' => 'api']),
              ],
          ],
          // The first result, sent at once: the call is running
          [
              'role' => 'user',
              'content' => [
                  ToolResultBlockParam::with(
                      toolUseID: 'toolu_01',
                      content: 'Started job 12. The tests are still running.',
                      status: Status::RUNNING,
                  ),
              ],
          ],
          [
              'role' => 'assistant',
              'content' => [
                  TextBlockParam::with(text: 'The tests are running.'),
                  ToolUseBlockParam::with(id: 'toolu_02', name: 'wait', input: []),
              ],
          ],
          // Sent when the tests finish: the answer to the wait call and the late result
          [
              'role' => 'user',
              'content' => [
                  ToolResultBlockParam::with(toolUseID: 'toolu_02', content: 'A result arrived.'),
                  ToolResultBlockParam::with(toolUseID: 'toolu_01', content: '227 passed, 1 failed: test_login'),
              ],
          ],
      ],
  );

  foreach ($response->content as $block) {
      if ($block instanceof TextBlock) {
          echo $block->text, PHP_EOL;
      }
  }
  ```

  ```ruby Ruby
  require "anthropic"

  client = Anthropic::Client.new

  response = client.messages.create(
    model: Anthropic::Model::CLAUDE_OPUS_5_6,
    max_tokens: 1024,
    tools: [
      {
        name: "run_tests",
        description: "Run the test suite of one package. A run takes minutes.",
        input_schema: {
          type: "object",
          properties: {package: {type: "string"}},
          required: ["package"]
        }
      },
      {type: "wait_20261101", name: "wait"}
    ],
    messages: [
      {role: "user", content: "Run the tests of the api package and tell me what failed."},
      {
        role: "assistant",
        content: [
          {type: "tool_use", id: "toolu_01", name: "run_tests", input: {package: "api"}}
        ]
      },
      # The first result, sent at once: the call is running
      {
        role: "user",
        content: [
          {
            type: "tool_result",
            tool_use_id: "toolu_01",
            content: "Started job 12. The tests are still running.",
            status: "running"
          }
        ]
      },
      {
        role: "assistant",
        content: [
          {type: "text", text: "The tests are running."},
          {type: "tool_use", id: "toolu_02", name: "wait", input: {}}
        ]
      },
      # Sent when the tests finish: the answer to the wait call and the late result
      {
        role: "user",
        content: [
          {type: "tool_result", tool_use_id: "toolu_02", content: "A result arrived."},
          {
            type: "tool_result",
            tool_use_id: "toolu_01",
            content: "227 passed, 1 failed: test_login"
          }
        ]
      }
    ]
  )

  response.content.each do |block|
    puts block.text if block.is_a?(Anthropic::Models::TextBlock)
  end
  ```

  ```rust Rust
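  // cargo add anthropic schemars --features anthropic/schemars
  // cargo add serde_json tokio --features tokio/macros,tokio/rt-multi-thread
  // Also import Client, Model, and the tool and message types from the anthropic crate.
  use schemars::JsonSchema;
  use serde_json::json;
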
  #[derive(JsonSchema)]
  struct RunTests {
      package: String,
  }

  #[tokio::main]
  async fn main() -> anthropic::Result<()> {
      let client = Client::from_env()?;

      let run_tests = Tool::for_type::<RunTests>("run_tests")
          .description("Run the test suite of one package. A run takes minutes.");
      let tools: [ToolUnion; 2] = [run_tests.into(), WaitTool20261101::new().into()];

      let run_tests_call = ToolUseBlockParam::builder()
          .id("toolu_01")
          .name("run_tests")
          .input(json!({ "package": "api" }))
          .build();
      // The first result, sent at once: the call is running
      let first_result = ToolResultBlockParam::new("toolu_01")
          .content("Started job 12. The tests are still running.")
          .status(ToolResultBlockParamStatus::Running);
      let wait_call = ToolUseBlockParam::builder()
          .id("toolu_02")
          .name("wait")
          .input(json!({}))
          .build();
      let wait_turn: [ContentBlockParam; 2] = [
          TextBlockParam::new("The tests are running.").into(),
          wait_call.into(),
      ];
      // Sent when the tests finish: the answer to the wait call and the late result
      let late_results = [
          ToolResultBlockParam::new("toolu_02").content("A result arrived."),
          ToolResultBlockParam::new("toolu_01").content("227 passed, 1 failed: test_login"),
      ];

      let messages = [
          MessageParam::user("Run the tests of the api package and tell me what failed."),
          MessageParam::assistant([run_tests_call]),
          MessageParam::user([first_result]),
          MessageParam::assistant(wait_turn),
          MessageParam::user(late_results),
      ];
      let params = MessageCreateParams::builder()
          .model(Model::ClaudeOpus5_6)
          .max_tokens(1024)
          .messages(messages)
          .tools(tools)
          .build();
      let response = client.messages().create(params).await?;

      println!("{}", response.text());
      Ok(())
  }
  ```
</CodeGroup>

Claude’s response reports the failed test, `test_login`, which it reads from the late result for `toolu_01`.
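The request above hardcodes both user turns that carry tool results. In a tool loop, your application builds them while the tool runs. Here is a minimal sketch, assuming the slow tool runs in a thread pool: one function answers the slow call with a running result, and another answers the wait call and adds the late results. The helper names (`start_call`, `answer_wait`, `jobs`) and the stand-in `run_tests` function are hypothetical and aren’t part of the API. The sketch only builds the `tool_result` blocks and sends no request.

```python
import time
from concurrent.futures import FIRST_COMPLETED, ThreadPoolExecutor
from concurrent.futures import wait as wait_for_futures

# Assumption: the same value as max_wait_seconds in the wait tool declaration
MAX_WAIT_SECONDS = 600


def run_tests(package):
    """Hypothetical stand-in for a tool that takes minutes."""
    time.sleep(0.1)
    return "227 passed, 1 failed: test_login"


def start_call(pool, jobs, call):
    """Hypothetical helper: start the tool and return a running result at once."""
    jobs[call["id"]] = pool.submit(run_tests, **call["input"])
    return {
        "type": "tool_result",
        "tool_use_id": call["id"],
        "content": "Started. The tests are still running.",
        "status": "running",
    }


def answer_wait(jobs, call):
    """Hypothetical helper: answer the wait call, then add each late result."""
    # The time limit is the smaller of timeout_seconds and max_wait_seconds
    limit = min(call["input"].get("timeout_seconds", MAX_WAIT_SECONDS), MAX_WAIT_SECONDS)
    started = time.monotonic()
    # Block until one job finishes or the time limit passes
    done, _ = wait_for_futures(
        jobs.values(), timeout=limit, return_when=FIRST_COMPLETED
    )
    seconds = int(time.monotonic() - started)
    # The wording that Anthropic recommends. The API doesn't check it.
    if done:
        text = "A result arrived."
    elif jobs:
        text = f"No news. The wait ended after {seconds} seconds."
    else:
        text = "No call is running."
    blocks = [{"type": "tool_result", "tool_use_id": call["id"], "content": text}]

    for tool_use_id, future in list(jobs.items()):
        if future not in done:
            continue
        # Drop the job so that its result is sent only once
        del jobs[tool_use_id]
        # The late result reuses the ID of the original call
        block = {"type": "tool_result", "tool_use_id": tool_use_id}
        error = future.exception()
        if error is None:
            block["content"] = future.result()
        else:
            # The content of an error result can't be empty
            block["content"] = f"{type(error).__name__}: {error}"
            block["is_error"] = True
        blocks.append(block)
    return blocks


jobs = {}  # Maps each tool_use ID to its running job
with ThreadPoolExecutor() as pool:
    first_result = start_call(pool, jobs, {"id": "toolu_01", "input": {"package": "api"}})
    late_results = answer_wait(jobs, {"id": "toolu_02", "input": {}})

print(first_result)
print(late_results)
```

Keying `jobs` by the `tool_use` ID keeps the link between a call and its late result, so jobs that finish out of order still answer the right call.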

## Next steps

<CardGroup cols={3}>
  <Card title="Troubleshooting tool use" icon="wrench" href="https://platform.claude.com/docs/en/agents-and-tools/tool-use/troubleshooting-tool-use">
    Fix tool-use errors that aren’t specific to async tools.
  </Card>

  <Card title="Parallel tool use" icon="grid" href="https://platform.claude.com/docs/en/agents-and-tools/tool-use/parallel-tool-use">
    Handle responses in which Claude calls several tools, some of which can be async.
  </Card>

  <Card title="Manage tool context" icon="hammer" href="https://platform.claude.com/docs/en/agents-and-tools/tool-use/manage-tool-context">
    Choose how to keep tools from filling the context window in a long conversation.
  </Card>
</CardGroup>