---
title: Manage async tool calls
url: https://platform.claude.com/docs/en/agents-and-tools/tool-use/manage-async-tool-calls
description: Send progress updates, show Claude's text to the user, and end an async tool call early.
---

A build has been running for 10 minutes. The user asks how far it got, and then cancels it.

This page covers the tasks that come up while an [async tool](https://platform.claude.com/docs/en/agents-and-tools/tool-use/async-tools) call is running. For definitions of the terms that this page uses, see [Terms](https://platform.claude.com/docs/en/agents-and-tools/tool-use/async-tools#terms) in Async tools.

## Before you begin

You need a tool loop that makes tool calls async, as [Make tool calls async](https://platform.claude.com/docs/en/agents-and-tools/tool-use/make-tool-calls-async) describes.

## Send progress updates

A [late result](https://platform.claude.com/docs/en/agents-and-tools/tool-use/make-tool-calls-async#send-a-late-result) can be a running result, which lets you send output while the work continues:

```json
{
  "type": "tool_result",
  "tool_use_id": "toolu_01",
  "content": "Job 12: 120 of 228 tests done so far. FAILED test_login",
  "status": "running"
}
```

In `content`, say that the work is still running. Apart from the job ID, include only the output that you haven’t sent yet. Each update costs a request and a response from Claude, so collect the output that arrives between requests and send it as one block.
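The following minimal sketch shows one way to collect output between requests. The `ProgressBuffer` class, its methods, and the wording of `content` are hypothetical. Only the fields of the block come from the preceding JSON example.

```python
from typing import Optional


class ProgressBuffer:
    """Hypothetical helper that holds output until the next request."""

    def __init__(self, tool_use_id: str, job_id: str) -> None:
        self.tool_use_id = tool_use_id
        self.job_id = job_id
        self._unsent: list[str] = []

    def add(self, line: str) -> None:
        """Record one line of output from the running job."""
        self._unsent.append(line)

    def flush(self) -> Optional[dict]:
        """Return one running result with all unsent output, or None if there is none."""
        if not self._unsent:
            return None  # Nothing new, so an update isn't worth a request.
        output = "\n".join(self._unsent)
        self._unsent.clear()  # Each line goes out only once.
        return {
            "type": "tool_result",
            "tool_use_id": self.tool_use_id,
            # Assumed wording: the job ID, a note that the work continues, then new output.
            "content": f"Job {self.job_id} is still running. New output:\n{output}",
            "status": "running",
        }
```

Call `add` whenever the job produces output, and call `flush` once just before you build a request.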

If a running result already carried the last output, end the call with a final result that has short `content`, such as `Job 12 has finished.` The API accepts a `completed` result with no `content`, but Claude might call `wait` for more output.
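A small sketch of a final result whose `content` is never empty follows. The `final_result` function is hypothetical.

```python
def final_result(tool_use_id: str, job_id: str, unsent_output: str = "") -> dict:
    """Hypothetical helper that builds the result that ends a call."""
    if unsent_output:
        content = f"Job {job_id}: {unsent_output}"
    else:
        # All output already went out, so send a short line instead of no content.
        content = f"Job {job_id} has finished."
    return {
        "type": "tool_result",
        "tool_use_id": tool_use_id,
        "content": content,
    }
```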

## Show Claude’s text to the user

Claude’s text doesn’t always reach you as a `text` block. On some models, text that Claude writes before a tool call (including `wait`) can come back as a `thinking` block. With the default `thinking.display` setting on those models, the block is empty. For the models and the settings, see [Progress updates](https://platform.claude.com/docs/en/build-with-claude/thinking/progress-updates). On that page, a progress update is Claude’s own note, not a result that you send.
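To illustrate the effect, this sketch collects only the `text` blocks of a response. The `text_for_user` function is hypothetical, and the sample blocks are simplified assumptions, not a full API response.

```python
def text_for_user(content: list[dict]) -> str:
    """Hypothetical helper that joins the text blocks of a response."""
    return "".join(block["text"] for block in content if block["type"] == "text")


# Assumed, simplified content: an empty thinking block before a wait call.
content = [
    {"type": "thinking", "thinking": ""},
    {"type": "tool_use", "id": "toolu_02", "name": "wait", "input": {}},
]

print(repr(text_for_user(content)))  # ''
```

An application that displays only `text` blocks has nothing to show for a response like this one.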

Claude can report on one call and then use `wait` for another. The report is then text before a tool call, so it might not reach you as a `text` block. If your application has to show such a report, give Claude a tool that sends the user a message:

* In the system prompt, tell Claude to use the tool for such reports and to reply in ordinary text when no call is running.
* As with the [wait tool](https://platform.claude.com/docs/en/agents-and-tools/tool-use/make-tool-calls-async#declare-the-wait-tool), declare the tool in `tools` on the first request.

For a sample tool, see [Create a send-to-user tool](https://platform.claude.com/docs/en/build-with-claude/prompt-engineering/prompting-claude-fable-5#create-a-send-to-user-tool) in Prompting Claude Fable 5. The sample tool there isn’t specific to that model. For Claude Opus 5.5 and Claude Sonnet 5.5, see User-facing progress updates in [Prompting Claude Opus 5.5](https://platform.claude.com/docs/en/build-with-claude/prompt-engineering/prompting-claude-opus-5-5#user-facing-progress-updates) or [Prompting Claude Sonnet 5.5](https://platform.claude.com/docs/en/build-with-claude/prompt-engineering/prompting-claude-sonnet-5-5#user-facing-progress-updates).
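As a rough sketch of the parts involved, the following code defines such a tool, a system prompt for it, and a handler. The name `send_to_user` matches the sample tool in Prompting Claude Fable 5. The prompt wording and the handler are hypothetical.

```python
from typing import Callable

# Tool definition. Include it in `tools` on the first request.
SEND_TO_USER_TOOL = {
    "name": "send_to_user",
    "description": "Show a message to the user right away.",
    "input_schema": {
        "type": "object",
        "properties": {
            "message": {"type": "string", "description": "The text to show."},
        },
        "required": ["message"],
    },
}

# Assumed wording for the system prompt.
SYSTEM_PROMPT = (
    "While a tool call is running, use send_to_user to report to the user. "
    "When no call is running, reply in ordinary text."
)


def handle_send_to_user(tool_use: dict, show: Callable[[str], None]) -> dict:
    """Show the message, then return the result that answers the call."""
    show(tool_use["input"]["message"])
    return {
        "type": "tool_result",
        "tool_use_id": tool_use["id"],
        "content": "The user saw the message.",
    }
```

The report arrives in the `input` of a `tool_use` block, so showing it doesn’t depend on a `text` block.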

This tool, together with the text that [Answer a wait call](https://platform.claude.com/docs/en/agents-and-tools/tool-use/make-tool-calls-async#answer-a-wait-call) recommends, makes it more likely that your application gets Claude’s reply or report. Neither is a guarantee: Claude can still write text and then call `wait`. The recommended text helps less on Claude Fable 5 than on the other models.

## End a call early

Your application can stop work on a conversation while a call is running. For example, it might stop when the user cancels or the process shuts down. The API never requires a call to end. But if you send the conversation again later, the call’s latest result still says `running`, and Claude might wait for a result that never arrives.

Unless you can still send the call’s real outcome, end the call:

1. Write a `failed` result. Start its `content` with what identifies the work, such as the job ID. Then, add any output that you haven’t sent. End with `This tool call was stopped before it finished. Its outcome is unknown.`
2. Add the result to `messages`. If no response from Claude follows the call’s last result in `messages`, [replace the last result](https://platform.claude.com/docs/en/agents-and-tools/tool-use/manage-async-tool-calls#after-a-response-that-you-leave-out) instead of adding a second one. If that result is a progress update, keep its output in the new result, or it’s lost.
3. If the last response in `messages` has a `tool_use` block with no result, such as a held wait call, answer it in the same message. As [Answer a wait call](https://platform.claude.com/docs/en/agents-and-tools/tool-use/make-tool-calls-async#answer-a-wait-call) recommends, answer a wait call with `A result arrived.`
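The three steps can be sketched as follows. The `end_call` and `blocks` functions are hypothetical. The sketch assumes that roles alternate, that the last message’s `content` is a list of blocks with results ahead of any text, that a progress update starts with the job ID, and that a `failed` result sets `status` to `failed`. It answers only wait calls, so answer any other open `tool_use` block yourself.

```python
STOPPED = "This tool call was stopped before it finished. Its outcome is unknown."


def blocks(message: dict, kind: str) -> list[dict]:
    """Return the blocks of one type, or nothing if the content is a plain string."""
    content = message["content"]
    if isinstance(content, str):
        return []
    return [block for block in content if block["type"] == kind]


def end_call(messages: list[dict], tool_use_id: str, job_id: str, unsent: str = "") -> None:
    """Hypothetical helper that ends a running call in `messages`, in place."""
    if messages[-1]["role"] == "assistant":
        messages.append({"role": "user", "content": []})
    content = messages[-1]["content"]  # Assumption: a list of blocks.
    results = blocks(messages[-1], "tool_result")
    old = next((b for b in results if b["tool_use_id"] == tool_use_id), None)

    # A result is a progress update if an earlier message already answered the call.
    answered_earlier = any(
        b["tool_use_id"] == tool_use_id
        for message in messages[:-1]
        for b in blocks(message, "tool_result")
    )

    # Step 1: job ID (or the update's text, which starts with it), unsent output, closing text.
    start = old["content"] if old and answered_earlier else f"Job {job_id}:"
    failed = {
        "type": "tool_result",
        "tool_use_id": tool_use_id,
        "content": "\n".join(part for part in (start, unsent, STOPPED) if part),
        "status": "failed",  # Assumption: the status value for a failed call.
    }

    # Step 2: replace the call's result in the last message, or add a new one.
    if old:
        content[content.index(old)] = failed
    else:
        content.insert(len(results), failed)  # After other results, before any text.

    # Step 3: answer a wait call in the last response that has no result yet.
    answered = {b["tool_use_id"] for b in blocks(messages[-1], "tool_result")}
    for call in blocks(messages[-2], "tool_use"):
        if call["name"] == "wait" and call["id"] not in answered:
            content.insert(0, {
                "type": "tool_result",
                "tool_use_id": call["id"],
                "content": "A result arrived.",
            })
```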

A `failed` result only tells Claude that the call has ended. It doesn’t stop the work itself, so stop that in your own code.
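How you stop the work depends on how you run it. This sketch assumes that the job runs as an `asyncio` task in your process. The `stop_job` function and the 10-minute sleep that stands in for a build are hypothetical.

```python
import asyncio


async def stop_job(task: asyncio.Task) -> bool:
    """Hypothetical helper that cancels the job and reports whether it was cut short."""
    task.cancel()  # Has no effect if the task is already done.
    await asyncio.wait({task})  # Wait until the task has actually ended.
    return task.cancelled()


async def main() -> bool:
    # Assumption: a long sleep stands in for the real build.
    build = asyncio.create_task(asyncio.sleep(600))
    await asyncio.sleep(0)  # Let the task start.
    return await stop_job(build)


if __name__ == "__main__":
    print(asyncio.run(main()))  # True
```

If `stop_job` returns `False`, the job ended on its own, so you can send its real outcome instead.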

If you’ve stopped work on the conversation, you don’t need to send a request to end the call. The result takes effect the next time you send the conversation. To end one call while the conversation continues, send the result in your next request. If the last response has a server tool call or an MCP connector call with no result, follow [With server tools in the request](https://platform.claude.com/docs/en/agents-and-tools/tool-use/async-tools-with-other-features#with-server-tools-in-the-request).

## Special cases

### After a response that you leave out

You might leave a response out of `messages`, for example because [the response is empty](https://platform.claude.com/docs/en/agents-and-tools/tool-use/make-tool-calls-async#if-the-response-is-empty) or because `max_tokens` cut it off in the middle of a tool call. The last `user` message that you sent is then still the last message in `messages`, so a new result goes in that same message. A message can contain only one result for each call, so what you do with a call’s new result depends on what the message already contains for that call:

| In the message | New result | What to do |
| ----- | ----- | ----- |
| Nothing for the call | Running or final | Add the new result to the message. |
| The call’s first running result | Final | Replace the block with the new result alone. Keep what identifies the work, such as the job ID, in the new result. |
| The call’s first running result | Running | Leave the block as it is and don’t send the new output yet. |
| A progress update | Running or final | Replace the block with one that has the output of both and the `status` of the new result. Otherwise, the update’s output is lost. |

The table treats a first running result and a progress update differently for these reasons:

* **A first running result:** Output doesn’t belong in a [first running result](https://platform.claude.com/docs/en/agents-and-tools/tool-use/make-tool-calls-async#answer-a-call-with-a-running-result). For a final result, the API accepts one block with the text of both results. But if that block still says that the work is running, Claude might call `wait` instead of reporting the outcome.
* **A progress update:** Words such as “so far” can stay in the block because the API tells Claude a late result’s `status`.

If the message has the call’s first running result and the new result is also running, keep waiting and send the new output in the call’s final result. To deliver the output sooner, send the request again, and then send the output as a late result after Claude’s response.

Leave the message’s other blocks as they are. A wait call’s answer also stays, even beside a new result, because it says how that wait ended.
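The four rows of the table can be sketched as one function. The `place_result` function and its `old_is_first` parameter are hypothetical. The sketch assumes that your application tracks whether the existing block is the call’s first running result, that each result’s `content` is a string, and that results come before any text in the message.

```python
def place_result(content: list[dict], new: dict, old_is_first: bool) -> bool:
    """Hypothetical helper that puts `new` in the last user message's content.

    Returns False if the new output has to wait.
    """
    for index, old in enumerate(content):
        if old["type"] != "tool_result" or old["tool_use_id"] != new["tool_use_id"]:
            continue  # Other blocks, such as a wait call's answer, stay as they are.
        if not old_is_first:
            # Progress update: keep the output of both and take the new status.
            content[index] = {**new, "content": old["content"] + "\n" + new["content"]}
            return True
        if new.get("status") == "running":
            return False  # First running result plus running: don't send the output yet.
        content[index] = new  # First running result plus final: the new result alone.
        return True

    # Nothing for the call: add the result after other results and before any text.
    result_count = sum(1 for block in content if block["type"] == "tool_result")
    content.insert(result_count, new)
    return True
```

When the function returns `False`, keep the output so that a later result can carry it.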

For example, Claude answers the first running result of job 12 with an empty response, and then the job finishes. The last message becomes:

```json
{
  "role": "user",
  "content": [
    {
      "type": "tool_result",
      "tool_use_id": "toolu_01",
      "content": "Job 12: 227 passed, 1 failed: test_login"
    }
  ]
}
```

On a [message thread](https://platform.claude.com/docs/en/agents-and-tools/tool-use/async-tools-with-other-features#async-tools-on-a-message-thread), a later request can’t change an earlier message. Edit your own copy and [replay the conversation](https://platform.claude.com/docs/en/build-with-claude/message-threads#recover) in a new thread.
