---
title: Fine-grained tool streaming
url: https://platform.claude.com/docs/en/agents-and-tools/tool-use/fine-grained-tool-streaming
description: Stream tool inputs without server-side JSON buffering for latency-sensitive applications.
featureMetadata:
  status: stable
  zdr:
    eligibility: eligible
    note: Restrictions apply to [Covered Models](https://platform.claude.com/docs/en/manage-claude/api-and-data-retention#model-specific-data-retention-requirements).
  supportedModels:
    - claude-fable-5-2
    - claude-mythos-5-2
    - claude-fable-5-1
    - claude-mythos-5-1
    - claude-fable-5
    - claude-mythos-5
    - claude-mythos-preview
    - claude-opus-5-6
    - claude-opus-5-5
    - claude-opus-5
    - claude-sonnet-5-6
    - claude-sonnet-5-5
    - claude-sonnet-5
    - claude-haiku-5-5
    - claude-haiku-4-5-20251001
    - claude-opus-4-8
    - claude-opus-4-7
    - claude-opus-4-6
    - claude-sonnet-4-6
    - claude-opus-4-5-20251101
  supportedPlatforms:
    Claude API: stable
    Amazon Bedrock: stable
    Amazon Bedrock (bedrock-runtime): stable
    Claude Platform on AWS: stable
    Claude Models on Google Cloud (Anthropic managed): stable
    Claude Models on Google Cloud (Google managed): stable
    Microsoft Foundry: stable
---

Fine-grained tool streaming delivers a tool’s input to your client as Claude generates it, without server-side buffering or JSON validation. Skipping the buffering step reduces the time to the first fragment of a large parameter, such as a document or a block of code, and the fragments arrive through the same [Streaming messages](https://platform.claude.com/docs/en/build-with-claude/streaming) events as standard tool use.

<Warning>
  Because the API does not buffer or validate a tool’s input before streaming it, you might receive partial or invalid JSON. A response that ends with the [stop reason](https://platform.claude.com/docs/en/build-with-claude/handling-stop-reasons) `max_tokens` can also cut a parameter off midway. Accumulate the fragments, guard the parse, and see [Handling invalid JSON in tool responses](https://platform.claude.com/docs/en/agents-and-tools/tool-use/fine-grained-tool-streaming#handling-invalid-json-in-tool-responses) for how to return unparseable input to Claude.
</Warning>

## How to use fine-grained tool streaming

Set `eager_input_streaming` to `true` on each user-defined tool that needs fine-grained streaming, and [enable streaming](https://platform.claude.com/docs/en/build-with-claude/streaming) on your request.

The `eager_input_streaming` field is optional. Setting it to `true` turns on fine-grained streaming for that tool. Omitting it gives you standard buffered streaming, in which the API buffers and validates each parameter value before streaming it back. See [Tool reference](https://platform.claude.com/docs/en/agents-and-tools/tool-use/tool-reference) for the field definition.

The exception is a request that sends the `fine-grained-tool-streaming-2025-05-14` beta header, which turns fine-grained streaming on for tools that leave the field unset. The per-tool field replaces that header, and an explicit `false` keeps buffered streaming for a tool even when the request sends the header. The header cannot be combined with a [computer use](https://platform.claude.com/docs/en/agents-and-tools/tool-use/computer-use-tool) or [browser use](https://platform.claude.com/docs/en/agents-and-tools/tool-use/browser-use-tool) toolset entry: the API rejects a request that sends both, so remove the header and set `eager_input_streaming` on the user-defined tools that need it.
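
The precedence between the field and the header can be summarized in a short sketch. It models the rules above locally and does not call the API. The `uses_fine_grained_streaming` helper and its `betas` and `has_toolset_entry` parameters are hypothetical names, not part of any SDK.

```python
BETA_HEADER = "fine-grained-tool-streaming-2025-05-14"


# Hypothetical helper: a local model of the rules above, not an SDK function.
def uses_fine_grained_streaming(
    tool: dict, betas: list, has_toolset_entry: bool = False
) -> bool:
    header_sent = BETA_HEADER in betas
    if header_sent and has_toolset_entry:
        # Stands in for the API rejecting the header alongside a
        # computer use or browser use toolset entry.
        raise ValueError("remove the header and set eager_input_streaming per tool")

    field = tool.get("eager_input_streaming")
    if field is not None:
        return field  # an explicit true or false wins over the header
    return header_sent  # unset: the header decides


print(uses_fine_grained_streaming({"eager_input_streaming": True}, []))  # True
print(uses_fine_grained_streaming({}, []))  # False
print(uses_fine_grained_streaming({}, [BETA_HEADER]))  # True
print(uses_fine_grained_streaming({"eager_input_streaming": False}, [BETA_HEADER]))  # False
```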

The following example turns on fine-grained streaming for a `make_file` tool and asks Claude for a long poem, so the tool input is large enough to watch it stream in:

<CodeGroup>
  ```bash cURL
  curl https://api.anthropic.com/v1/messages \
    -H "content-type: application/json" \
    -H "x-api-key: $ANTHROPIC_API_KEY" \
    -H "anthropic-version: 2026-10-21" \
    -d '{
      "model": "claude-opus-5-6",
      "max_tokens": 65536,
      "tools": [
        {
          "name": "make_file",
          "description": "Write text to a file",
          "eager_input_streaming": true,
          "input_schema": {
            "type": "object",
            "properties": {
              "filename": {
                "type": "string",
                "description": "The filename to write text to"
              },
              "lines_of_text": {
                "type": "array",
                "description": "An array of lines of text to write to the file"
              }
            },
            "required": ["filename", "lines_of_text"]
          }
        }
      ],
      "messages": [
        {
          "role": "user",
          "content": "Can you write a long poem and make a file called poem.txt?"
        }
      ],
      "stream": true
    }'
  ```

  ```bash CLI
  ant messages create --stream <<'YAML'
  model: claude-opus-5-6
  max_tokens: 65536
  tools:
    - name: make_file
      description: Write text to a file
      eager_input_streaming: true
      input_schema:
        type: object
        properties:
          filename:
            type: string
            description: The filename to write text to
          lines_of_text:
            type: array
            description: An array of lines of text to write to the file
        required:
          - filename
          - lines_of_text
  messages:
    - role: user
      content: Can you write a long poem and make a file called poem.txt?
  YAML
  ```

  ```python Python
  import anthropic

  client = anthropic.Anthropic()

  with client.messages.stream(
      max_tokens=65536,
      model="claude-opus-5-6",
      tools=[
          {
              "name": "make_file",
              "description": "Write text to a file",
              "eager_input_streaming": True,
              "input_schema": {
                  "type": "object",
                  "properties": {
                      "filename": {
                          "type": "string",
                          "description": "The filename to write text to",
                      },
                      "lines_of_text": {
                          "type": "array",
                          "description": "An array of lines of text to write to the file",
                      },
                  },
                  "required": ["filename", "lines_of_text"],
              },
          }
      ],
      messages=[
          {
              "role": "user",
              "content": "Can you write a long poem and make a file called poem.txt?",
          }
      ],
  ) as stream:
      for event in stream:
          if event.type == "input_json":
              print(event.partial_json, end="", flush=True)
      final_message = stream.get_final_message()

  print()
  for block in final_message.content:
      if block.type == "tool_use":
          print(f"Complete tool input: {block.input}")
  ```

  ```typescript TypeScript
  import Anthropic from "@anthropic-ai/sdk";

  const client = new Anthropic();

  const stream = client.messages.stream({
    model: "claude-opus-5-6",
    max_tokens: 65536,
    tools: [
      {
        name: "make_file",
        description: "Write text to a file",
        eager_input_streaming: true,
        input_schema: {
          type: "object",
          properties: {
            filename: {
              type: "string",
              description: "The filename to write text to"
            },
            lines_of_text: {
              type: "array",
              description: "An array of lines of text to write to the file"
            }
          },
          required: ["filename", "lines_of_text"]
        }
      }
    ],
    messages: [
      {
        role: "user",
        content: "Can you write a long poem and make a file called poem.txt?"
      }
    ]
  });

  stream.on("inputJson", (partialJson) => {
    process.stdout.write(partialJson);
  });

  const message = await stream.finalMessage();
  console.log();
  for (const block of message.content) {
    if (block.type === "tool_use") {
      console.log("Complete tool input:", block.input);
    }
  }
  ```

  ```csharp C#
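  using System;
  using System.Collections.Generic;
  using System.Text;
  using System.Text.Json;
  using Anthropic;
  using Anthropic.Models.Messages;

  AnthropicClient client = new();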

  MessageCreateParams parameters = new()
  {
      Model = Model.ClaudeOpus5_6,
      MaxTokens = 65536,
      Tools =
      [
          new Tool
          {
              Name = "make_file",
              Description = "Write text to a file",
              EagerInputStreaming = true,
              InputSchema = new InputSchema
              {
                  Properties = new Dictionary<string, JsonElement>
                  {
                      ["filename"] = JsonSerializer.SerializeToElement(
                          new { type = "string", description = "The filename to write text to" }
                      ),
                      ["lines_of_text"] = JsonSerializer.SerializeToElement(
                          new { type = "array", description = "An array of lines of text to write to the file" }
                      ),
                  },
                  Required = ["filename", "lines_of_text"],
              },
          },
      ],
      Messages =
      [
          new UserMessageParam
          {
              Content = "Can you write a long poem and make a file called poem.txt?",
          },
      ],
  };

  // The C# example assembles the input itself: content block index -> accumulated JSON
  var toolInputs = new Dictionary<long, StringBuilder>();

  await foreach (var streamEvent in client.Messages.CreateStreaming(parameters))
  {
      if (
          streamEvent.TryPickContentBlockStart(out var start)
          && start.ContentBlock.TryPickToolUse(out _)
      )
      {
          toolInputs[start.Index] = new StringBuilder();
      }
      else if (
          streamEvent.TryPickContentBlockDelta(out var delta)
          && delta.Delta.TryPickInputJson(out var inputJson)
      )
      {
          Console.Write(inputJson.PartialJson);
          toolInputs[delta.Index].Append(inputJson.PartialJson);
      }
  }

  Console.WriteLine();
  foreach (var accumulatedInput in toolInputs.Values)
  {
      Console.WriteLine($"Complete tool input: {accumulatedInput}");
  }
  ```

  ```go Go
  package main

  import (
  	"context"
  	"fmt"

  	"github.com/anthropics/anthropic-sdk-go/v2"
  )

  func main() {
  	client := anthropic.NewClient()

  	makeFileTool := anthropic.ToolParam{
  		Name:                "make_file",
  		Description:         anthropic.String("Write text to a file"),
  		EagerInputStreaming: anthropic.Bool(true),
  		InputSchema: anthropic.ToolInputSchemaParam{
  			Properties: map[string]any{
  				"filename": map[string]any{
  					"type":        "string",
  					"description": "The filename to write text to",
  				},
  				"lines_of_text": map[string]any{
  					"type":        "array",
  					"description": "An array of lines of text to write to the file",
  				},
  			},
  			Required: []string{"filename", "lines_of_text"},
  		},
  	}

  	stream := client.Messages.NewStreaming(context.Background(), anthropic.MessageNewParams{
  		Model:     anthropic.ModelClaudeOpus5_6,
  		MaxTokens: 65536,
  		Tools:     []anthropic.ToolUnionParam{{OfTool: &makeFileTool}},
  		Messages: []anthropic.MessageParam{
  			anthropic.NewUserMessage(anthropic.NewTextBlock(
  				"Can you write a long poem and make a file called poem.txt?",
  			)),
  		},
  	})

  	// Accumulate the full message while printing each input fragment as it arrives.
  	message := anthropic.Message{}
  	for stream.Next() {
  		event := stream.Current()
  		if err := message.Accumulate(event); err != nil {
  			panic(err)
  		}
  		if delta, ok := event.AsAny().(anthropic.ContentBlockDeltaEvent); ok {
  			if inputJSON, ok := delta.Delta.AsAny().(anthropic.InputJSONDelta); ok {
  				fmt.Print(inputJSON.PartialJSON)
  			}
  		}
  	}
  	if err := stream.Err(); err != nil {
  		panic(err)
  	}

  	fmt.Println()
  	for _, block := range message.Content {
  		if toolUse, ok := block.AsAny().(anthropic.ToolUseBlock); ok {
  			fmt.Printf("Complete tool input: %s\n", toolUse.Input)
  		}
  	}
  }
  ```

  ```java Java
  import com.anthropic.client.AnthropicClient;
  import com.anthropic.client.okhttp.AnthropicOkHttpClient;
  import com.anthropic.core.JsonValue;
  import com.anthropic.core.http.StreamResponse;
  import com.anthropic.helpers.MessageAccumulator;
  import com.anthropic.models.messages.MessageCreateParams;
  import com.anthropic.models.messages.Model;
  import com.anthropic.models.messages.RawMessageStreamEvent;
  import com.anthropic.models.messages.Tool;
  import java.util.Map;

  // Compact source file with an instance main method (Java 25).
  void main() {
      AnthropicClient client = AnthropicOkHttpClient.fromEnv();

      Tool makeFileTool = Tool.builder()
          .name("make_file")
          .description("Write text to a file")
          .eagerInputStreaming(true)
          .inputSchema(Tool.InputSchema.builder()
              .properties(Tool.InputSchema.Properties.builder()
                  .putAdditionalProperty("filename", JsonValue.from(Map.of(
                      "type", "string",
                      "description", "The filename to write text to")))
                  .putAdditionalProperty("lines_of_text", JsonValue.from(Map.of(
                      "type", "array",
                      "description", "An array of lines of text to write to the file")))
                  .build())
              .addRequired("filename")
              .addRequired("lines_of_text")
              .build())
          .build();

      MessageCreateParams params = MessageCreateParams.builder()
          .model(Model.CLAUDE_OPUS_5_6)
          .maxTokens(65536L)
          .addTool(makeFileTool)
          .addUserMessage("Can you write a long poem and make a file called poem.txt?")
          .build();

      MessageAccumulator accumulator = MessageAccumulator.create();

      // Accumulate the full message while printing each input fragment as it arrives.
      try (StreamResponse<RawMessageStreamEvent> streamResponse =
              client.messages().createStreaming(params)) {
          streamResponse.stream().forEach(event -> {
              accumulator.accumulate(event);
              if (event.isContentBlockDelta()) {
                  var delta = event.asContentBlockDelta().delta();
                  if (delta.isInputJson()) {
                      IO.print(delta.asInputJson().partialJson());
                  }
              }
          });
      }

      IO.println("");
      accumulator.message().content().forEach(block ->
          block.toolUse().ifPresent(toolUse ->
              IO.println("Complete tool input: " + toolUse._input())));
  }
  ```

  ```php PHP
  <?php

  require_once __DIR__ . '/vendor/autoload.php'; // Composer autoloader

  use Anthropic\Client;
  use Anthropic\Messages\InputJSONDelta;
  use Anthropic\Messages\Model;
  use Anthropic\Messages\RawContentBlockDeltaEvent;
  use Anthropic\Messages\RawContentBlockStartEvent;
  use Anthropic\Messages\ToolUseBlock;

  $client = new Client();

  $stream = $client->messages->createStream(
      maxTokens: 65536,
      model: Model::CLAUDE_OPUS_5_6,
      tools: [
          [
              'name' => 'make_file',
              'description' => 'Write text to a file',
              'eager_input_streaming' => true,
              'input_schema' => [
                  'type' => 'object',
                  'properties' => [
                      'filename' => [
                          'type' => 'string',
                          'description' => 'The filename to write text to',
                      ],
                      'lines_of_text' => [
                          'type' => 'array',
                          'description' => 'An array of lines of text to write to the file',
                      ],
                  ],
                  'required' => ['filename', 'lines_of_text'],
              ],
          ],
      ],
      messages: [
          [
              'role' => 'user',
              'content' => 'Can you write a long poem and make a file called poem.txt?',
          ],
      ],
  );

  // The PHP example assembles the input itself: index => accumulated JSON string
  $toolInputs = [];

  foreach ($stream as $event) {
      switch (true) {
          case $event instanceof RawContentBlockStartEvent:
              if ($event->contentBlock instanceof ToolUseBlock) {
                  $toolInputs[$event->index] = '';
              }
              break;
          case $event instanceof RawContentBlockDeltaEvent:
              if ($event->delta instanceof InputJSONDelta) {
                  echo $event->delta->partialJSON;
                  $toolInputs[$event->index] .= $event->delta->partialJSON;
              }
              break;
      }
  }

  echo "\n";
  foreach ($toolInputs as $toolInput) {
      echo "Complete tool input: {$toolInput}\n";
  }
  ```

  ```ruby Ruby
  require "anthropic"

  client = Anthropic::Client.new

  stream = client.messages.stream(
    model: Anthropic::Models::Model::CLAUDE_OPUS_5_6,
    max_tokens: 65_536,
    tools: [
      {
        name: "make_file",
        description: "Write text to a file",
        eager_input_streaming: true,
        input_schema: {
          type: "object",
          properties: {
            filename: {
              type: "string",
              description: "The filename to write text to"
            },
            lines_of_text: {
              type: "array",
              description: "An array of lines of text to write to the file"
            }
          },
          required: ["filename", "lines_of_text"]
        }
      }
    ],
    messages: [
      {
        role: "user",
        content: "Can you write a long poem and make a file called poem.txt?"
      }
    ]
  )

  stream.each do |event|
    print event.partial_json if event.is_a?(Anthropic::Streaming::InputJsonEvent)
  end

  puts
  stream.accumulated_message.content.each do |block|
    puts "Complete tool input: #{block.input}" if block.type == :tool_use
  end
  ```

  ```rust Rust
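  // cargo add anthropic schemars tokio --features anthropic/schemars,tokio/macros,tokio/rt-multi-thread
  // Also import the SDK types used below (Client, Tool, MessageParam, and so on) from the anthropic crate.
  use schemars::JsonSchema;
  use std::io::Write; // brings flush() into scope
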
  #[derive(JsonSchema)]
  struct MakeFile {
      /// The filename to write text to
      filename: String,
      /// An array of lines of text to write to the file
      lines_of_text: Vec<String>,
  }

  #[tokio::main]
  async fn main() -> anthropic::Result<()> {
      let client = Client::from_env()?;

      let make_file = Tool::for_type::<MakeFile>("make_file")
          .description("Write text to a file")
          .eager_input_streaming(true);

      let question = MessageParam::user("Can you write a long poem and make a file called poem.txt?");
      let params = MessageCreateParams::builder()
          .model(Model::ClaudeOpus5_6)
          .max_tokens(65536)
          .messages([question])
          .add_tool(make_file)
          .build();

      let mut stream = client.messages().create_stream(params).accumulate().await?;
      while let Some(event) = stream.try_next().await? {
          if let MessageStreamEvent::ContentBlockDelta(event) = event
              && let ContentBlockDelta::InputJson(delta) = event.delta
          {
              print!("{}", delta.partial_json);
              std::io::stdout().flush()?;
          }
      }
      let final_message = stream.final_message().await?;

      println!();
      for call in final_message.tool_uses() {
          println!("Complete tool input: {}", call.input);
      }
      Ok(())
  }
  ```
</CodeGroup>

The SDK examples print each input fragment as Claude writes it, so the poem appears piece by piece, and then print the assembled tool input. The output resembles the following:

```text wrap
{"filename": "poem.txt", "lines_of_text": ["The Wanderer's Journey", "", "I.", "", "Beneath the vast and star-strewn sky,", "Where silver moonbeams softly lie,", ...
Complete tool input: {"filename": "poem.txt", "lines_of_text": ["The Wanderer's Journey", ...]}
```

Without `eager_input_streaming`, the API buffers and validates each parameter value before streaming it back, so nothing prints for a large parameter until Claude has finished generating it. With the field set to `true`, fragments arrive from the moment Claude starts the parameter. They are typically longer and have fewer mid-word breaks.
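
One way to observe this difference is to measure the longest pause between consecutive input fragments. The following is a minimal sketch, assuming events expose a `type` of `input_json` as in the Python example above. The `longest_pause` and `fake_stream` helpers and the delay values are hypothetical, and the simulated streams stand in for real responses.

```python
import time
from types import SimpleNamespace


# Hypothetical helper: longest gap, in seconds, between input fragments.
def longest_pause(events, clock=time.monotonic) -> float:
    last = None
    longest = 0.0
    for event in events:
        if event.type != "input_json":
            continue
        now = clock()
        if last is not None:  # timing starts at the first fragment
            longest = max(longest, now - last)
        last = now
    return longest


# Hypothetical stand-in for a real stream; the delays are made up.
def fake_stream(delays):
    for delay in delays:
        time.sleep(delay)
        yield SimpleNamespace(type="input_json")


eager = longest_pause(fake_stream([0.0, 0.02, 0.02, 0.02, 0.02, 0.02]))
buffered = longest_pause(fake_stream([0.0, 0.1]))
print(f"eager: {eager:.2f}s, buffered: {buffered:.2f}s")
```

To compare real requests, pass the Python SDK's `stream` object in place of `fake_stream(...)`, once with the field set and once without it.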

Even with fine-grained streaming on, the input of a [strict tool](https://platform.claude.com/docs/en/agents-and-tools/tool-use/strict-tool-use) can arrive in larger fragments or all at once at the end of the call. The call’s content block can also stay open with its input cut short, so run the tool only when the stop reason is `tool_use`, and don’t send an open block back in your next request. See [Streaming strict tool calls](https://platform.claude.com/docs/en/agents-and-tools/tool-use/strict-tool-use#streaming-strict-tool-calls).
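
Both rules can be checked from the raw event stream. This is a minimal sketch, assuming an open block is one that received `content_block_start` but no `content_block_stop`, and that events are plain dictionaries. The `review_stream` helper and the sample events are hypothetical.

```python
# Hypothetical helper: returns (safe to run tools, indexes of closed blocks).
def review_stream(events):
    started = []
    closed = set()
    stop_reason = None
    for event in events:
        if event["type"] == "content_block_start":
            started.append(event["index"])
        elif event["type"] == "content_block_stop":
            closed.add(event["index"])
        elif event["type"] == "message_delta":
            stop_reason = event["delta"].get("stop_reason")
    # Assumption: a block with no content_block_stop event is still open.
    return stop_reason == "tool_use", [i for i in started if i in closed]


# Made-up, abbreviated events: block 1 is a tool call that never closes.
events = [
    {"type": "content_block_start", "index": 0},
    {"type": "content_block_stop", "index": 0},
    {"type": "content_block_start", "index": 1},
    {"type": "message_delta", "delta": {"stop_reason": "max_tokens"}},
]

run_tools, resendable = review_stream(events)
print(run_tools, resendable)  # False [0]
```

Here the tool does not run, and only block 0 is eligible to go back in the next request.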

## Accumulating tool input deltas

The accumulation contract is the same as for standard tool-use streaming, so this section applies with and without `eager_input_streaming`. See [Input JSON delta](https://platform.claude.com/docs/en/build-with-claude/streaming#input-json-delta) in Streaming messages for the event format. Fine-grained tool streaming changes what you can assume about the result: the server streams fragments without validating them, so the accumulated string might not be valid JSON.

When a `tool_use` content block streams, the initial `content_block_start` event contains `input: {}` (an empty object). This is a placeholder. The actual input arrives as a series of `input_json_delta` events, each carrying a `partial_json` string fragment. To assemble the full input, concatenate these fragments and parse the result when the block closes.

If your SDK provides an accumulator helper, the helper assembles the input for you. Use the manual pattern when your SDK has no helper or when you want full control over how the input is assembled.

The accumulation contract has three steps:

1. On `content_block_start` with `type: "tool_use"`, initialize an empty string: `input_json = ""`.
2. For each `content_block_delta` with `type: "input_json_delta"`, append: `input_json += event.delta.partial_json`.
3. On `content_block_stop`, parse the accumulated string.
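
The steps above can be traced offline against hand-written events. This is a minimal sketch, assuming events are plain dictionaries. The block `id`, the index, and the fragment boundaries are made up for illustration, and real streams split the input differently.

```python
import json


# Hypothetical helper that builds one made-up input_json_delta event.
def delta(fragment):
    return {
        "type": "content_block_delta",
        "index": 1,
        "delta": {"type": "input_json_delta", "partial_json": fragment},
    }


events = [
    {
        "type": "content_block_start",
        "index": 1,
        "content_block": {
            "type": "tool_use",
            "id": "toolu_example",  # placeholder id
            "name": "get_weather",
            "input": {},
        },
    },
    delta('{"ci'),  # no single fragment here is valid JSON on its own
    delta('ty": "Par'),
    delta('is"}'),
    {"type": "content_block_stop", "index": 1},
]

for event in events:
    if event["type"] == "content_block_start":
        input_json = ""  # step 1: initialize
    elif event["type"] == "content_block_delta":
        input_json += event["delta"]["partial_json"]  # step 2: append
    elif event["type"] == "content_block_stop":
        tool_input = json.loads(input_json)  # step 3: parse (unguarded here)

print(tool_input)  # {'city': 'Paris'}
```

The trace holds a single well-formed block, so one string is enough. With several `tool_use` blocks, keep one string per block index.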

Guard the parse, as the SDK examples at the end of this section do. A response can also stop at `max_tokens` midway through a parameter, so check the [stop reason](https://platform.claude.com/docs/en/build-with-claude/handling-stop-reasons) and decide whether to retry the request with a higher `max_tokens` or repair the partial input.
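
One possible way to make that decision is sketched below. The `next_action` helper, its action labels, the doubling policy, and the `ceiling` value are assumptions for illustration, not API behavior.

```python
import json


# Hypothetical helper: maps a finished stream to an (action, payload) pair.
def next_action(stop_reason, raw_input, max_tokens, ceiling=65536):
    if stop_reason == "max_tokens":
        if max_tokens < ceiling:
            # Assumed policy: double the budget, up to the ceiling.
            return "retry", min(max_tokens * 2, ceiling)
        return "repair", raw_input  # no budget left to raise
    if stop_reason != "tool_use":
        return "skip", raw_input  # Claude did not finish on a tool call
    try:
        return "run", json.loads(raw_input)
    except json.JSONDecodeError:
        return "report_invalid", raw_input  # keep the raw string for Claude


print(next_action("max_tokens", '{"city": "Par', 1024))  # ('retry', 2048)
print(next_action("tool_use", '{"city": "Paris"}', 1024))  # ('run', {'city': 'Paris'})
```

Checking the stop reason before parsing separates truncated input, which a larger budget can fix, from malformed input, which it might not.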

The type mismatch between the initial `input: {}` (object) and `partial_json` (string) is by design. The empty object marks the slot in the content array. The delta strings build the real value.
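
As a minimal sketch of how the two pieces meet, the parsed string replaces the placeholder object to form a complete `tool_use` block. The `fill_slot` helper and the block `id` are hypothetical, and the sketch assumes the accumulated string is valid JSON.

```python
import json


# Hypothetical helper: swaps the placeholder for the parsed input.
def fill_slot(start_block: dict, input_json: str) -> dict:
    # Assumption: input_json parses; json.loads raises JSONDecodeError otherwise.
    return {**start_block, "input": json.loads(input_json)}


start_block = {
    "type": "tool_use",
    "id": "toolu_example",  # placeholder id
    "name": "get_weather",
    "input": {},  # object: marks the slot
}
input_json = '{"city": "Paris"}'  # string: built from the deltas

block = fill_slot(start_block, input_json)
print(block["input"])  # {'city': 'Paris'}
```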

<CodeGroup exclude="shell">
  <CodeGroupItem language="cURL">
    Accumulating the input fragments of each `tool_use` block needs more logic than a single shell command. Use the [Anthropic SDK](https://platform.claude.com/docs/en/cli-sdks-libraries/overview) for this. To see the raw fragments as they stream, run the request in [How to use fine-grained tool streaming](https://platform.claude.com/docs/en/agents-and-tools/tool-use/fine-grained-tool-streaming#how-to-use-fine-grained-tool-streaming).
  </CodeGroupItem>

  <CodeGroupItem language="CLI">
    Accumulating the input fragments of each `tool_use` block needs more logic than a single shell command. Use the [Anthropic SDK](https://platform.claude.com/docs/en/cli-sdks-libraries/overview) for this. To see the raw fragments as they stream, run the request in [How to use fine-grained tool streaming](https://platform.claude.com/docs/en/agents-and-tools/tool-use/fine-grained-tool-streaming#how-to-use-fine-grained-tool-streaming).
  </CodeGroupItem>

  ```python Python
  import json

  import anthropic

  client = anthropic.Anthropic()

  tool_inputs: dict[int, str] = {}  # index -> accumulated JSON string

  with client.messages.stream(
      model="claude-opus-5-6",
      max_tokens=1024,
      tools=[
          {
              "name": "get_weather",
              "description": "Get current weather for a city",
              "eager_input_streaming": True,
              "input_schema": {
                  "type": "object",
                  "properties": {"city": {"type": "string"}},
                  "required": ["city"],
              },
          }
      ],
      messages=[{"role": "user", "content": "Weather in Paris?"}],
  ) as stream:
      for event in stream:
          match event.type:
              case "content_block_start" if event.content_block.type == "tool_use":
                  tool_inputs[event.index] = ""
              case "content_block_delta" if event.delta.type == "input_json_delta":
                  tool_inputs[event.index] += event.delta.partial_json
              case "content_block_stop" if event.index in tool_inputs:
                  raw_input = tool_inputs[event.index]
                  try:
                      parsed = json.loads(raw_input)
                  except json.JSONDecodeError:
                      # The accumulated string is not guaranteed to be valid JSON.
                      # See "Handling invalid JSON in tool responses" on this page.
                      print(f"Invalid tool input: {raw_input}")
                  else:
                      print(f"Tool input: {parsed}")
  ```

  ```typescript TypeScript
  import Anthropic from "@anthropic-ai/sdk";

  const client = new Anthropic();

  const toolInputs = new Map<number, string>();

  const stream = client.messages.stream({
    model: "claude-opus-5-6",
    max_tokens: 1024,
    tools: [
      {
        name: "get_weather",
        description: "Get current weather for a city",
        eager_input_streaming: true,
        input_schema: {
          type: "object",
          properties: { city: { type: "string" } },
          required: ["city"]
        }
      }
    ],
    messages: [{ role: "user", content: "Weather in Paris?" }]
  });

  for await (const event of stream) {
    switch (event.type) {
      case "content_block_start":
        if (event.content_block.type === "tool_use") {
          toolInputs.set(event.index, "");
        }
        break;
      case "content_block_delta":
        if (event.delta.type === "input_json_delta") {
          toolInputs.set(
            event.index,
            (toolInputs.get(event.index) ?? "") + event.delta.partial_json
          );
        }
        break;
      case "content_block_stop":
        if (toolInputs.has(event.index)) {
          const rawInput = toolInputs.get(event.index)!;
          try {
            console.log("Tool input:", JSON.parse(rawInput));
          } catch {
            // The accumulated string is not guaranteed to be valid JSON.
            // See "Handling invalid JSON in tool responses" on this page.
            console.log("Invalid tool input:", rawInput);
          }
        }
        break;
    }
  }
  ```

  ```csharp C#
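  using System;
  using System.Collections.Generic;
  using System.Text;
  using System.Text.Json;
  using Anthropic;
  using Anthropic.Models.Messages;

  AnthropicClient client = new();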

  MessageCreateParams parameters = new()
  {
      Model = Model.ClaudeOpus5_6,
      MaxTokens = 1024,
      Tools =
      [
          new Tool
          {
              Name = "get_weather",
              Description = "Get current weather for a city",
              EagerInputStreaming = true,
              InputSchema = new InputSchema
              {
                  Properties = new Dictionary<string, JsonElement>
                  {
                      ["city"] = JsonSerializer.SerializeToElement(new { type = "string" }),
                  },
                  Required = ["city"],
              },
          },
      ],
      Messages = [new UserMessageParam { Content = "Weather in Paris?" }],
  };

  // Block index -> accumulated JSON fragments
  // This example accumulates the deltas manually to show the raw stream;
  // the SDK's MessageContentAggregator can also accumulate tool input automatically.
  var toolInputs = new Dictionary<long, StringBuilder>();

  await foreach (var streamEvent in client.Messages.CreateStreaming(parameters))
  {
      if (
          streamEvent.TryPickContentBlockStart(out var start)
          && start.ContentBlock.TryPickToolUse(out _)
      )
      {
          toolInputs[start.Index] = new StringBuilder();
      }
      else if (
          streamEvent.TryPickContentBlockDelta(out var delta)
          && delta.Delta.TryPickInputJson(out var inputJson)
      )
      {
          toolInputs[delta.Index].Append(inputJson.PartialJson);
      }
      else if (
          streamEvent.TryPickContentBlockStop(out var stop)
          && toolInputs.TryGetValue(stop.Index, out var accumulated)
      )
      {
          try
          {
              using var parsed = JsonDocument.Parse(accumulated.ToString());
              Console.WriteLine($"Tool input: {parsed.RootElement}");
          }
          catch (JsonException)
          {
              // The accumulated string is not guaranteed to be valid JSON.
              // See "Handling invalid JSON in tool responses" on this page.
              Console.WriteLine($"Invalid tool input: {accumulated}");
          }
      }
  }
  ```

  ```go Go
  package main

  import (
  	"context"
  	"encoding/json"
  	"fmt"

  	"github.com/anthropics/anthropic-sdk-go/v2"
  )

  func main() {
  	client := anthropic.NewClient()

  	toolInputs := map[int64]string{} // content block index -> accumulated JSON

  	stream := client.Messages.NewStreaming(context.Background(), anthropic.MessageNewParams{
  		Model:     anthropic.ModelClaudeOpus5_6,
  		MaxTokens: 1024,
  		Tools: []anthropic.ToolUnionParam{{
  			OfTool: &anthropic.ToolParam{
  				Name:                "get_weather",
  				Description:         anthropic.String("Get current weather for a city"),
  				EagerInputStreaming: anthropic.Bool(true),
  				InputSchema: anthropic.ToolInputSchemaParam{
  					Properties: map[string]any{
  						"city": map[string]any{"type": "string"},
  					},
  					Required: []string{"city"},
  				},
  			},
  		}},
  		Messages: []anthropic.MessageParam{
  			anthropic.NewUserMessage(anthropic.NewTextBlock("Weather in Paris?")),
  		},
  	})

  	for stream.Next() {
  		switch event := stream.Current().AsAny().(type) {
  		case anthropic.ContentBlockStartEvent:
  			if _, ok := event.ContentBlock.AsAny().(anthropic.ToolUseBlock); ok {
  				toolInputs[event.Index] = ""
  			}
  		case anthropic.ContentBlockDeltaEvent:
  			if delta, ok := event.Delta.AsAny().(anthropic.InputJSONDelta); ok {
  				toolInputs[event.Index] += delta.PartialJSON
  			}
  		case anthropic.ContentBlockStopEvent:
  			if accumulated, ok := toolInputs[event.Index]; ok {
  				var parsed map[string]any
  				if err := json.Unmarshal([]byte(accumulated), &parsed); err != nil {
  					// The accumulated string is not guaranteed to be valid JSON.
  					// See "Handling invalid JSON in tool responses" on this page.
  					fmt.Println("Invalid tool input:", accumulated)
  				} else {
  					fmt.Println("Tool input:", parsed)
  				}
  			}
  		}
  	}
  	if err := stream.Err(); err != nil {
  		panic(err)
  	}
  }
  ```

  ```java Java
  import com.anthropic.client.AnthropicClient;
  import com.anthropic.client.okhttp.AnthropicOkHttpClient;
  import com.anthropic.core.JsonValue;
  import com.anthropic.core.http.StreamResponse;
  import com.anthropic.models.messages.MessageCreateParams;
  import com.anthropic.models.messages.Model;
  import com.anthropic.models.messages.RawMessageStreamEvent;
  import com.anthropic.models.messages.Tool;
  import com.fasterxml.jackson.core.JsonProcessingException;
  import com.fasterxml.jackson.databind.ObjectMapper;
  import java.util.HashMap;
  import java.util.Map;

  // Compact source file with an instance main method (Java 25).
  void main() {
      AnthropicClient client = AnthropicOkHttpClient.fromEnv();
      ObjectMapper objectMapper = new ObjectMapper();

      Tool weatherTool = Tool.builder()
          .name("get_weather")
          .description("Get current weather for a city")
          .eagerInputStreaming(true)
          .inputSchema(Tool.InputSchema.builder()
              .properties(Tool.InputSchema.Properties.builder()
                  .putAdditionalProperty("city", JsonValue.from(Map.of("type", "string")))
                  .build())
              .addRequired("city")
              .build())
          .build();

      MessageCreateParams createParams = MessageCreateParams.builder()
          .model(Model.CLAUDE_OPUS_5_6)
          .maxTokens(1024)
          .addTool(weatherTool)
          .addUserMessage("Weather in Paris?")
          .build();

      // Content block index -> accumulated tool input JSON
      Map<Long, StringBuilder> toolInputs = new HashMap<>();

      try (StreamResponse<RawMessageStreamEvent> streamResponse = client.messages().createStreaming(createParams)) {
          for (RawMessageStreamEvent event : streamResponse) {
              switch (event.type().value()) {
                  case CONTENT_BLOCK_START -> {
                      var blockStart = event.asContentBlockStart();
                      if (blockStart.contentBlock().isToolUse()) {
                          toolInputs.put(blockStart.index(), new StringBuilder());
                      }
                  }
                  case CONTENT_BLOCK_DELTA -> {
                      var blockDelta = event.asContentBlockDelta();
                      if (blockDelta.delta().isInputJson() && toolInputs.containsKey(blockDelta.index())) {
                          toolInputs.get(blockDelta.index()).append(blockDelta.delta().asInputJson().partialJson());
                      }
                  }
                  case CONTENT_BLOCK_STOP -> {
                      var blockStop = event.asContentBlockStop();
                      if (toolInputs.containsKey(blockStop.index())) {
                          String accumulated = toolInputs.get(blockStop.index()).toString();
                          try {
                              IO.println("Tool input: " + objectMapper.readTree(accumulated));
                          } catch (JsonProcessingException e) {
                              // The accumulated string is not guaranteed to be valid JSON.
                              // See "Handling invalid JSON in tool responses" on this page.
                              IO.println("Invalid tool input: " + accumulated);
                          }
                      }
                  }
              }
          }
      }
  }
  ```

  ```php PHP
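  <?php

  // Assumes the SDK was installed with Composer in this directory.
  require_once __DIR__ . '/vendor/autoload.php';

  use Anthropic\Client;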
  use Anthropic\Messages\InputJSONDelta;
  use Anthropic\Messages\Model;
  use Anthropic\Messages\RawContentBlockDeltaEvent;
  use Anthropic\Messages\RawContentBlockStartEvent;
  use Anthropic\Messages\RawContentBlockStopEvent;
  use Anthropic\Messages\ToolUseBlock;

  $client = new Client();

  // The PHP SDK does not provide a stream accumulator for tool input;
  // the manual pattern shown here is the supported approach.
  $toolInputs = []; // index => accumulated JSON string

  $stream = $client->messages->createStream(
      maxTokens: 1024,
      model: Model::CLAUDE_OPUS_5_6,
      tools: [
          [
              'name' => 'get_weather',
              'description' => 'Get current weather for a city',
              'eager_input_streaming' => true,
              'input_schema' => [
                  'type' => 'object',
                  'properties' => ['city' => ['type' => 'string']],
                  'required' => ['city'],
              ],
          ],
      ],
      messages: [['role' => 'user', 'content' => 'Weather in Paris?']],
  );

  foreach ($stream as $event) {
      switch (true) {
          case $event instanceof RawContentBlockStartEvent:
              if ($event->contentBlock instanceof ToolUseBlock) {
                  $toolInputs[$event->index] = '';
              }
              break;
          case $event instanceof RawContentBlockDeltaEvent:
              if ($event->delta instanceof InputJSONDelta) {
                  $toolInputs[$event->index] .= $event->delta->partialJSON;
              }
              break;
          case $event instanceof RawContentBlockStopEvent:
              if (isset($toolInputs[$event->index])) {
                  $accumulated = $toolInputs[$event->index];
                  try {
                      $parsed = json_decode($accumulated, associative: true, flags: JSON_THROW_ON_ERROR);
                      echo 'Tool input: ' . json_encode($parsed) . "\n";
                  } catch (\JsonException $e) {
                      // The accumulated string is not guaranteed to be valid JSON.
                      // See "Handling invalid JSON in tool responses" on this page.
                      echo "Invalid tool input: {$accumulated}\n";
                  }
              }
              break;
      }
  }
  ```

  ```ruby Ruby
  require "anthropic"
  require "json"

  client = Anthropic::Client.new

  tool_inputs = {} # index -> accumulated JSON string

  stream = client.messages.stream_raw(
    model: Anthropic::Models::Model::CLAUDE_OPUS_5_6,
    max_tokens: 1024,
    tools: [
      {
        name: "get_weather",
        description: "Get current weather for a city",
        eager_input_streaming: true,
        input_schema: {
          type: "object",
          properties: {city: {type: "string"}},
          required: ["city"]
        }
      }
    ],
    messages: [{role: "user", content: "Weather in Paris?"}]
  )

  stream.each do |event|
    case event
    when Anthropic::Models::RawContentBlockStartEvent
      tool_inputs[event.index] = +"" if event.content_block.type == :tool_use
    when Anthropic::Models::RawContentBlockDeltaEvent
      # Only append to blocks registered as tool_use at block start.
      if event.delta.is_a?(Anthropic::Models::InputJSONDelta) && tool_inputs.key?(event.index)
        tool_inputs[event.index] << event.delta.partial_json
      end
    when Anthropic::Models::RawContentBlockStopEvent
      if tool_inputs.key?(event.index)
        accumulated = tool_inputs[event.index]
        begin
          parsed = JSON.parse(accumulated)
          puts "Tool input: #{parsed}"
        rescue JSON::ParserError
          # The accumulated string is not guaranteed to be valid JSON.
          # See "Handling invalid JSON in tool responses" on this page.
          puts "Invalid tool input: #{accumulated}"
        end
      end
    end
  end
  ```

  ```rust Rust
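  // cargo add anthropic schemars serde_json tokio --features anthropic/schemars,tokio/macros,tokio/rt-multi-thread
  // The SDK types used below (Client, Tool, and so on) also need to be in scope.
  use std::collections::HashMap;

  use schemars::JsonSchema;
  use serde_json::Value;
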
  #[derive(JsonSchema)]
  struct GetWeather {
      city: String,
  }

  #[tokio::main]
  async fn main() -> anthropic::Result<()> {
      let client = Client::from_env()?;

      let get_weather = Tool::for_type::<GetWeather>("get_weather")
          .description("Get current weather for a city")
          .eager_input_streaming(true);

      let question = MessageParam::user("Weather in Paris?");
      let params = MessageCreateParams::builder()
          .model(Model::ClaudeOpus5_6)
          .max_tokens(1024)
          .messages([question])
          .add_tool(get_weather)
          .build();

      let mut tool_inputs = HashMap::new(); // index -> accumulated JSON string

      let mut stream = client.messages().create_stream(params).await?;
      while let Some(event) = stream.try_next().await? {
          match &event {
              MessageStreamEvent::ContentBlockStart(event)
                  if let ContentBlockStartEventContentBlock::ToolUse(_) = &event.content_block =>
              {
                  tool_inputs.insert(event.index, String::new());
              }
              MessageStreamEvent::ContentBlockDelta(event)
                  if let ContentBlockDelta::InputJson(delta) = &event.delta
                      && let Some(raw_input) = tool_inputs.get_mut(&event.index) =>
              {
                  raw_input.push_str(&delta.partial_json);
              }
              MessageStreamEvent::ContentBlockStop(event)
                  if let Some(raw_input) = tool_inputs.get(&event.index) =>
              {
                  match serde_json::from_str::<Value>(raw_input) {
                      Ok(parsed) => println!("Tool input: {parsed}"),
                      // The accumulated string is not guaranteed to be valid JSON.
                      // See "Handling invalid JSON in tool responses" on this page.
                      Err(_) => println!("Invalid tool input: {raw_input}"),
                  }
              }
              _ => {}
          }
      }
      Ok(())
  }
  ```
</CodeGroup>

<Tip>
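  Reacting to fragments and assembling them are separate concerns. The first example on this page reacts to each fragment as it arrives and, where it uses an accumulator helper, leaves assembly to the SDK. The examples above assemble the fragments manually and parse them only when the content block stops.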
</Tip>
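
One way to keep the two concerns apart is to hand each fragment to a callback and buffer it separately for parsing. The following is a minimal sketch that runs without an API call. It assumes events arrive as plain dictionaries shaped like the raw streaming events; `handle_events`, `on_fragment`, and the sample events are hypothetical and not part of any SDK.

```python
import json


def handle_events(events, on_fragment):
    """Hypothetical helper: react to fragments and assemble them separately."""
    buffers = {}  # content block index -> accumulated JSON string
    parsed = {}  # content block index -> parsed tool input
    invalid = {}  # content block index -> raw string that failed to parse

    for event in events:
        index = event.get("index")
        if event["type"] == "content_block_start":
            if event["content_block"]["type"] == "tool_use":
                buffers[index] = ""
        elif event["type"] == "content_block_delta":
            delta = event["delta"]
            if delta["type"] == "input_json_delta" and index in buffers:
                on_fragment(index, delta["partial_json"])  # React immediately.
                buffers[index] += delta["partial_json"]  # Keep for assembly.
        elif event["type"] == "content_block_stop" and index in buffers:
            # Parse only once the block is complete, and guard the parse.
            try:
                parsed[index] = json.loads(buffers[index])
            except json.JSONDecodeError:
                invalid[index] = buffers[index]

    return parsed, invalid


# Assumption: hand-written, simplified events standing in for a real stream.
sample_events = [
    {"type": "content_block_start", "index": 0, "content_block": {"type": "tool_use"}},
    {
        "type": "content_block_delta",
        "index": 0,
        "delta": {"type": "input_json_delta", "partial_json": '{"city": "Pa'},
    },
    {
        "type": "content_block_delta",
        "index": 0,
        "delta": {"type": "input_json_delta", "partial_json": 'ris"}'},
    },
    {"type": "content_block_stop", "index": 0},
]

seen = []
parsed, invalid = handle_events(sample_events, lambda index, text: seen.append(text))
print(seen)  # ['{"city": "Pa', 'ris"}']
print(parsed)  # {0: {'city': 'Paris'}}
```

The callback never parses anything, so it can update a progress display with low latency while the buffer decides whether the input is usable.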

## Handling invalid JSON in tool responses

With fine-grained tool streaming, the accumulated input for a tool call might be invalid or incomplete JSON. When it is, you cannot run the tool, so report the failure back to Claude instead. The `content` of a tool result does not have to be JSON. However, wrapping the raw string in a JSON object under a single key tells Claude unambiguously that you received invalid JSON and preserves the original input for debugging:

```json
{
  "INVALID_JSON": "<the unparseable input you received>"
}
```

Return the wrapper, serialized to a string, as the `content` of a [tool result](https://platform.claude.com/docs/en/agents-and-tools/tool-use/handle-tool-calls#handling-errors-with-is-error) content block with `is_error` set to `true`:

```json
{
  "type": "tool_result",
  "tool_use_id": "toolu_01A09q90qw90lq917835lq9",
  "is_error": true,
  "content": "{\"INVALID_JSON\": \"<the unparseable input you received>\"}"
}
```
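
The choice between running the tool and returning this error block can be sketched as a single function. This is a minimal sketch, assuming the tool returns a string; `build_tool_result`, `run_tool`, and `fake_weather` are hypothetical names used for illustration.

```python
import json


def build_tool_result(tool_use_id, raw_input, run_tool):
    """Hypothetical helper: run the tool, or report unparseable input."""
    try:
        tool_input = json.loads(raw_input)
    except json.JSONDecodeError:
        # The tool is not run; the raw input goes back to Claude as an error.
        return {
            "type": "tool_result",
            "tool_use_id": tool_use_id,
            "is_error": True,
            "content": json.dumps({"INVALID_JSON": raw_input}),
        }
    return {
        "type": "tool_result",
        "tool_use_id": tool_use_id,
        "content": run_tool(tool_input),
    }


def fake_weather(tool_input):
    """Hypothetical stand-in for a real get_weather implementation."""
    return f"Weather lookup for {tool_input['city']}"


# Input cut off midway, as can happen with a max_tokens stop reason.
result = build_tool_result("toolu_01A09q90qw90lq917835lq9", '{"city": "Par', fake_weather)
print(result["content"])  # {"INVALID_JSON": "{\"city\": \"Par"}
```

This sketch checks only that the input parses. Input that parses but does not match your `input_schema` needs its own validation before you run the tool.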

<Note>
  Build the wrapper with your JSON library rather than by concatenating strings, so quotes and other special characters in the invalid input are escaped correctly.
</Note>
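
A short comparison shows why escaping matters. This sketch uses a made-up truncated input and a hypothetical `is_valid_json` helper to check both ways of building the wrapper.

```python
import json


def is_valid_json(text):
    """Hypothetical helper: return True if text parses as JSON."""
    try:
        json.loads(text)
    except json.JSONDecodeError:
        return False
    return True


raw_input = '{"city": "Par'  # Assumption: sample input cut off midway.

# Concatenation leaves the inner quotes unescaped, which breaks the wrapper.
concatenated = '{"INVALID_JSON": "' + raw_input + '"}'

# The JSON library escapes the inner quotes, so the wrapper stays valid.
serialized = json.dumps({"INVALID_JSON": raw_input})

print(is_valid_json(concatenated))  # False
print(is_valid_json(serialized))  # True
```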

This section doesn’t apply to a [strict tool call whose block stays open](https://platform.claude.com/docs/en/agents-and-tools/tool-use/strict-tool-use#streaming-strict-tool-calls). Instead of returning an error result for that call, leave it out of your next request.
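
One possible way to leave such a call out is to filter the assistant content before you resend it. This minimal sketch assumes that a block "stays open" when no `content_block_stop` event arrives for its index, and that list positions in `content` match event indexes; confirm both against the linked page. `drop_open_tool_calls`, the tool use IDs, and the sample data are hypothetical.

```python
def drop_open_tool_calls(content, events):
    """Hypothetical helper: remove tool_use blocks that never closed."""
    # Assumption: an open block is one with no content_block_stop event.
    closed = {event["index"] for event in events if event["type"] == "content_block_stop"}
    return [
        block
        for index, block in enumerate(content)
        if block["type"] != "tool_use" or index in closed
    ]


# Assumption: simplified sample data in which block 2 never closes.
content = [
    {"type": "text", "text": "Checking the weather."},
    {"type": "tool_use", "id": "toolu_closed", "name": "get_weather", "input": {"city": "Paris"}},
    {"type": "tool_use", "id": "toolu_open", "name": "get_weather", "input": {}},
]
events = [
    {"type": "content_block_stop", "index": 0},
    {"type": "content_block_stop", "index": 1},
]

kept = drop_open_tool_calls(content, events)
print([block.get("id") for block in kept])  # [None, 'toolu_closed']
```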

## Next steps

<CardGroup cols={2}>
  <Card title="Context windows" icon="stack" href="https://platform.claude.com/docs/en/build-with-claude/context-windows">
    Understand how the context window works, how extended thinking and tool use count toward it, and how to manage context as conversations grow.
  </Card>

  <Card title="Streaming messages" icon="lightning" href="https://platform.claude.com/docs/en/build-with-claude/streaming">
    Stream Messages API responses incrementally with server-sent events, including text, tool use, and extended thinking deltas.
  </Card>

  <Card title="Handle tool calls" icon="arrows-left-right" href="https://platform.claude.com/docs/en/agents-and-tools/tool-use/handle-tool-calls">
    Parse `tool_use` blocks, format `tool_result` responses, and handle errors with `is_error`.
  </Card>

  <Card title="Tool reference" icon="book" href="https://platform.claude.com/docs/en/agents-and-tools/tool-use/tool-reference">
    Directory of Anthropic-provided tools and reference for optional tool definition properties.
  </Card>
</CardGroup>

## Availability

Fine-grained tool streaming is available on every model. It is eligible for zero data retention (with restrictions for Covered Models) and for HIPAA readiness.

### API support

Supported platforms:

* Claude API
* [Amazon Bedrock](https://platform.claude.com/docs/en/build-with-claude/claude-in-amazon-bedrock)
* [Amazon Bedrock (bedrock-runtime)](https://platform.claude.com/docs/en/build-with-claude/claude-on-amazon-bedrock-legacy)
* [Claude Platform on AWS](https://platform.claude.com/docs/en/build-with-claude/claude-platform-on-aws)
* [Claude Models on Google Cloud (Anthropic managed)](https://platform.claude.com/docs/en/build-with-claude/claude-models-on-google-cloud/anthropic-managed)
* [Claude Models on Google Cloud (Google managed)](https://platform.claude.com/docs/en/build-with-claude/claude-models-on-google-cloud/google-managed)
* [Microsoft Foundry](https://platform.claude.com/docs/en/build-with-claude/claude-in-microsoft-foundry)

| API | Status | Models |
| ----- | ----- | ----- |
| [Messages API](https://platform.claude.com/docs/en/build-with-claude/working-with-messages) | Available | [All models](https://platform.claude.com/docs/en/models/overview) |

### Data handling

[Data handling overview](https://platform.claude.com/docs/en/manage-claude/api-and-data-retention#feature-eligibility)

| Item | Zero data retention | HIPAA |
| ----- | ----- | ----- |
| Status | Eligible (restrictions apply to [Covered Models](https://platform.claude.com/docs/en/manage-claude/api-and-data-retention#model-specific-data-retention-requirements)) | Eligible |

Applicable endpoints:

* `/v1/messages`