---
title: Manage tool context
url: https://platform.claude.com/docs/en/agents-and-tools/tool-use/manage-tool-context
description: Choose among tool search, programmatic tool calling, prompt caching, and context editing to manage context bloat.
---

Tool definitions and accumulated `tool_result` blocks consume your context window. Long-running agents with many tools or many turns can exhaust available context before the task is complete. Four approaches address this at different points in the pipeline.

## The four approaches

Each approach targets a different source of context pressure. Pick the one that matches where your tokens are going.

| Approach | What it reduces | When it fits | Learn more |
| ----- | ----- | ----- | ----- |
| Tool search | Tool definitions loaded upfront | Many tools (10+), most of which aren’t needed every turn | [Tool search tool](https://platform.claude.com/docs/en/agents-and-tools/tool-use/tool-search-tool) |
| Programmatic tool calling | `tool_result` roundtrips | Chains of tool calls that can run as a single script | [Programmatic tool calling](https://platform.claude.com/docs/en/agents-and-tools/tool-use/programmatic-tool-calling) |
| Prompt caching | Token cost of repeated tool definitions | Stable tool definitions across many requests | [Tool use with prompt caching](https://platform.claude.com/docs/en/agents-and-tools/tool-use/tool-use-with-prompt-caching) |
| Context editing | Old `tool_result` blocks in history | Long conversations where early results are no longer relevant | [Context editing](https://platform.claude.com/docs/en/build-with-claude/context-editing) |

### Tool search

Tool search keeps tool definitions out of the context window until Claude asks for them. Instead of loading 50 tool schemas into context upfront, you mark them with `defer_loading: true`, add a tool search tool, and let Claude discover them on demand. This trades a small amount of latency (one extra turn to look up a tool) for a large reduction in baseline context usage.
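The following minimal sketch builds a `tools` list in which most definitions are deferred. The `defer_loading` field is described above. The search tool’s `type` and `name` strings are assumptions to check against the tool search reference, and `make_tool`, `search_docs`, and `report_*` are hypothetical names.

```python
def make_tool(name: str, description: str, deferred: bool = False) -> dict:
    """Hypothetical helper that builds one tool definition."""
    tool = {
        "name": name,
        "description": description,
        "input_schema": {
            "type": "object",
            "properties": {"query": {"type": "string"}},
            "required": ["query"],
        },
    }
    if deferred:
        # Keep this definition out of context until Claude discovers it.
        tool["defer_loading"] = True
    return tool


tools = [
    # Assumption: verify these type and name strings before use.
    {"type": "tool_search_tool_regex_20251119", "name": "tool_search_tool_regex"},
    # A hypothetical, frequently used tool that stays loaded.
    make_tool("search_docs", "Search the product documentation."),
    # Fifty hypothetical, rarely used tools that load on demand.
    *[make_tool(f"report_{i}", f"Run report {i}.", deferred=True) for i in range(50)],
]

loaded_upfront = [t["name"] for t in tools if not t.get("defer_loading")]
print(loaded_upfront)  # ['tool_search_tool_regex', 'search_docs']
```

Leaving the tools Claude needs on most turns non-deferred avoids paying the lookup latency for them.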

### Programmatic tool calling

Programmatic tool calling collapses a sequence of tool calls into a single code block that Claude writes and Anthropic’s code execution sandbox runs. Rather than making five roundtrips of `tool_use` and `tool_result` through the model, Claude emits one script that calls all five tools from within the sandbox. The script processes the intermediate results, and only its output enters Claude’s context window.
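This sketch shows the shape of the pattern locally: a tool opted in to being called from code, and the kind of script Claude might write against it. Adding `allowed_callers: ["code_execution_20260120"]` to a tool definition is what makes that tool callable from within code execution. The `get_region_sales` tool, its stub, and its data are hypothetical.

```python
import asyncio
import json

tools = [
    {"type": "code_execution_20260120", "name": "code_execution"},
    {
        "name": "get_region_sales",  # hypothetical tool
        "description": "Return a JSON list of sale amounts for one region.",
        "input_schema": {
            "type": "object",
            "properties": {"region": {"type": "string"}},
            "required": ["region"],
        },
        "allowed_callers": ["code_execution_20260120"],
    },
]


async def get_region_sales(args: dict) -> str:
    """Local stub with made-up data, standing in for the real tool call."""
    sample = {
        "north": [120, 80],
        "south": [90, 60],
        "east": [200, 40],
        "west": [70, 30],
        "central": [50, 50],
    }
    return json.dumps(sample[args["region"]])


async def script() -> str:
    """The kind of script Claude might write: five calls, one short result."""
    totals = {}
    for region in ["north", "south", "east", "west", "central"]:
        # Each raw result stays in a local variable.
        totals[region] = sum(json.loads(await get_region_sales({"region": region})))
    best = max(totals, key=totals.get)
    return f"Top region: {best} ({totals[best]})"


summary = asyncio.run(script())
print(summary)  # Top region: east (240)
```

The savings grow with the size of each raw result, because the one-line summary stands in for all five payloads.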

### Prompt caching

Prompt caching doesn’t reduce the number of tokens in context, but it reduces what you pay for them on subsequent requests. If your tool definitions are stable, cache them once and reuse the cached prefix across many requests, as long as those requests arrive before the cache entry expires. This is the right choice when your list of tools is large but fixed.
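A minimal sketch of marking tool definitions as a cacheable prefix, assuming a `cache_control` breakpoint of type `ephemeral` on the last tool covers every definition before it. The `with_cache_breakpoint` helper and both tools are hypothetical.

```python
import copy


def with_cache_breakpoint(tools: list[dict]) -> list[dict]:
    """Hypothetical helper: return a stably ordered copy with one breakpoint."""
    # Sort by name so the prefix is identical from one request to the next.
    ordered = sorted(copy.deepcopy(tools), key=lambda t: t["name"])
    # Assumption: a breakpoint on the last tool caches all preceding tools.
    ordered[-1]["cache_control"] = {"type": "ephemeral"}
    return ordered


schema = {"type": "object", "properties": {}}
base_tools = [  # hypothetical tools
    {"name": "get_weather", "description": "Get the weather.", "input_schema": schema},
    {"name": "get_time", "description": "Get the time.", "input_schema": schema},
]

cached_tools = with_cache_breakpoint(base_tools)
print([t["name"] for t in cached_tools if "cache_control" in t])  # ['get_weather']
```

A cache hit requires an exact prefix match, so reordering or editing a definition produces a new cache write. A list this short would likely fall below the model’s minimum cacheable length, so expect savings only with a realistically sized tool list.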

### Context editing

Context editing removes old `tool_result` blocks from the conversation history once they’ve served their purpose. A long agent loop might produce hundreds of intermediate results that were useful at the time but are no longer needed. Context editing lets you trim them without restarting the conversation.
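This sketch pairs a possible configuration with a local approximation of its effect on a history. The `context_management` shape and the `clear_tool_uses_20250919` type string are assumptions to confirm in the context editing reference. The thresholds, the `clear_old_results` helper, the `fetch_page` tool, and the placeholder text are hypothetical, and the helper illustrates the idea rather than reproducing the API’s behavior.

```python
import copy

# Assumption: field names and type string; the values are arbitrary examples.
context_management = {
    "edits": [
        {
            "type": "clear_tool_uses_20250919",
            "trigger": {"type": "input_tokens", "value": 30000},
            "keep": {"type": "tool_uses", "value": 3},
        }
    ]
}


def clear_old_results(messages: list[dict], keep: int) -> list[dict]:
    """Hypothetical local approximation: blank all but the newest results."""
    edited = copy.deepcopy(messages)
    results = [
        block
        for message in edited
        if isinstance(message["content"], list)
        for block in message["content"]
        if block["type"] == "tool_result"
    ]
    # Replace the content but keep the block so each tool_use keeps its match.
    for block in results[: max(len(results) - keep, 0)]:
        block["content"] = "[cleared]"
    return edited


history = []
for i in range(5):
    call = {"type": "tool_use", "id": f"t{i}", "name": "fetch_page", "input": {}}
    result = {"type": "tool_result", "tool_use_id": f"t{i}", "content": f"page {i}"}
    history.append({"role": "assistant", "content": [call]})
    history.append({"role": "user", "content": [result]})

trimmed = clear_old_results(history, keep=3)
contents = [m["content"][0]["content"] for m in trimmed if m["role"] == "user"]
print(contents)  # ['[cleared]', '[cleared]', 'page 2', 'page 3', 'page 4']
```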

## Combining approaches

You can use these approaches together, because each solves a different part of the problem. A long-running agent might use tool search to load fewer tool definitions, prompt caching to amortize the cost of the remaining definitions, and context editing to trim stale results as the conversation grows.
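As a rough sketch, a single request body for that agent might look like the following. The search tool strings, the `cache_control` placement, and the `context_management` shape are assumptions to verify in each feature’s reference, along with any beta headers they require. The model ID and tool names are hypothetical placeholders.

```python
import json

schema = {"type": "object", "properties": {}}

request = {
    "model": "YOUR_MODEL_ID",  # hypothetical placeholder
    "max_tokens": 1024,
    "tools": [
        # Tool search. Assumption: type and name strings.
        {"type": "tool_search_tool_regex_20251119", "name": "tool_search_tool_regex"},
        {
            "name": "read_file",  # hypothetical, needed on most turns
            "description": "Read a file.",
            "input_schema": schema,
            # Prompt caching. Assumption: place it on the last non-deferred tool.
            "cache_control": {"type": "ephemeral"},
        },
        {
            "name": "export_report",  # hypothetical, rarely needed
            "description": "Export a report.",
            "input_schema": schema,
            "defer_loading": True,
        },
    ],
    # Context editing. Assumption: field name and type string.
    "context_management": {"edits": [{"type": "clear_tool_uses_20250919"}]},
    "messages": [{"role": "user", "content": "Summarize the project files."}],
}

body = json.dumps(request, indent=2)
print(body)
```

The breakpoint sits on the tool definitions rather than in `messages`, so trimming old results later in the conversation shouldn’t disturb that part of the cached prefix.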

A reasonable starting point for a high-volume agent:

1. Enable prompt caching on your tool definitions from the start. Cache writes with the default 5-minute lifetime carry a 25 percent markup over base input pricing, which pays back on the second request (the first one that reads from the cache).
2. Add tool search once you have 10 or more tools or your baseline context usage becomes noticeable.
3. Add context editing once individual conversations start running long enough that early results become irrelevant.
4. Consider programmatic tool calling if you notice repetitive chains of small tool calls that could run as a single script.
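You can check the payback in step 1 with a little arithmetic. This sketch expresses costs as a percentage of the base input price for the same prefix. The 25 percent write markup comes from step 1. The cache read rate of 10 percent of base price is the standard rate; some models charge less, such as 5 percent on Claude Opus 5.6 and Claude Sonnet 5.6 and 2.5 percent on Claude Fable 5.2. The sketch assumes every request after the first hits the cache.

```python
from itertools import count

BASE = 100   # uncached input, as a percentage of base price
WRITE = 125  # first request writes the cache at a 25 percent markup
READ = 10    # standard cache read rate: 10 percent of base price (lower on some models)


def uncached_cost(requests: int) -> int:
    return BASE * requests


def cached_cost(requests: int) -> int:
    # One write, then a cache read for each remaining request.
    return WRITE + READ * (requests - 1)


# First request count at which caching is cheaper in total.
break_even = next(n for n in count(1) if cached_cost(n) < uncached_cost(n))
print(break_even, cached_cost(break_even), uncached_cost(break_even))  # 2 135 200
```

At these rates, caching costs more only when a prefix is written and never read again before it expires.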

## Next steps

<CardGroup cols={2}>
  <Card title="Tool search tool" icon="magnifying-glass" href="https://platform.claude.com/docs/en/agents-and-tools/tool-use/tool-search-tool">
    Load tool definitions on demand instead of upfront.
  </Card>

  <Card title="Programmatic tool calling" icon="code" href="https://platform.claude.com/docs/en/agents-and-tools/tool-use/programmatic-tool-calling">
    Collapse tool-call chains into a single executable script.
  </Card>

  <Card title="Tool use with prompt caching" icon="database" href="https://platform.claude.com/docs/en/agents-and-tools/tool-use/tool-use-with-prompt-caching">
    Cache tool definitions across requests to cut token costs.
  </Card>

  <Card title="Context editing" icon="scissors" href="https://platform.claude.com/docs/en/build-with-claude/context-editing">
    Trim stale tool results from long-running conversations.
  </Card>
</CardGroup>