---
title: Programmatic tool calling
url: https://platform.claude.com/docs/en/agents-and-tools/tool-use/programmatic-tool-calling
description: Let Claude call your tools from code in the code execution container, cutting model round trips and token use in multi-tool workflows.
featureMetadata:
  status: stable
  zdr:
    eligibility: not-eligible
    note: Built on code execution containers; data retained up to 30 days.
  supportedModels:
    - claude-fable-5-2
    - claude-mythos-5-2
    - claude-fable-5-1
    - claude-mythos-5-1
    - claude-fable-5
    - claude-mythos-5
    - claude-mythos-preview
    - claude-opus-5-6
    - claude-opus-5-5
    - claude-opus-5
    - claude-sonnet-5-6
    - claude-sonnet-5-5
    - claude-sonnet-5
    - claude-haiku-5-5
    - claude-opus-4-8
    - claude-opus-4-7
    - claude-opus-4-6
    - claude-sonnet-4-6
    - claude-opus-4-5-20251101
  supportedPlatforms:
    Claude API: stable
    Claude Platform on AWS: stable
    Claude Models on Google Cloud (Anthropic managed): stable
    Microsoft Foundry (hosted on Anthropic): stable
  details:
    - Programmatic tool calling requires the code execution tool with the `code_execution_20260120` or later [tool version](https://platform.claude.com/docs/en/agents-and-tools/tool-use/code-execution-tool#tool-versions).
---

Programmatic tool calling lets Claude write code that calls your tools from within a [code execution](https://platform.claude.com/docs/en/agents-and-tools/tool-use/code-execution-tool) container, rather than making a round trip through the model for each tool call. This reduces latency for multi-tool workflows, and it reduces token consumption because Claude can filter or process data before it reaches the model’s context window. On agentic search benchmarks such as [BrowseComp](https://arxiv.org/abs/2504.12516) and [DeepSearchQA](https://github.com/google-deepmind/deepsearchqa), which test multistep web research and complex information retrieval, adding programmatic tool calling on top of basic search tools improved performance by an average of 11 percent while using 24 percent fewer input tokens (see [Improved web search with dynamic filtering](https://claude.com/blog/improved-web-search-with-dynamic-filtering)).

Consider checking budget compliance across 20 employees. The traditional approach requires 20 separate model round trips and pulls thousands of expense line items into the context along the way. With programmatic tool calling, a single script runs all 20 lookups, filters the results, and returns only the employees who exceeded their limits. The data Claude needs to reason over shrinks from hundreds of kilobytes to a few lines.
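
The following is a minimal sketch of the kind of script Claude might write for that task. The `get_expenses` tool, the employee IDs, the amounts, and the flat `LIMIT` are all hypothetical, and the tool is stubbed locally so the sketch runs on its own.

```python
import asyncio
import json

# Hypothetical data standing in for your expense system.
EXPENSES = {f"emp_{i:02d}": [100 * i, 250] for i in range(1, 21)}
LIMIT = 2000  # Assumption: one flat limit applies to every employee.


async def get_expenses(args: dict) -> str:
    """Hypothetical tool stub: takes one dict, returns a JSON string."""
    return json.dumps([{"amount": a} for a in EXPENSES[args["employee_id"]]])


async def find_over_budget(employee_ids: list) -> dict:
    """Look up each employee and keep only those whose total exceeds LIMIT."""
    flagged = {}
    for employee_id in employee_ids:
        items = json.loads(await get_expenses({"employee_id": employee_id}))
        total = sum(item["amount"] for item in items)
        if total > LIMIT:
            flagged[employee_id] = total
    return flagged


flagged = asyncio.run(find_over_budget(sorted(EXPENSES)))
print(flagged)  # {'emp_18': 2050, 'emp_19': 2150, 'emp_20': 2250}
```

The line items stay in local variables, so only the printed summary would need to reach the model.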

<Tip>
  For a deeper look at the inference and context costs that programmatic tool calling addresses, see [Advanced tool use](https://www.anthropic.com/engineering/advanced-tool-use).
</Tip>

Programmatic tool calling requires the [code execution tool](https://platform.claude.com/docs/en/agents-and-tools/tool-use/code-execution-tool), version `code_execution_20260120` or later. Claude Haiku 4.5 accepts these tool versions but doesn’t support programmatic tool calling. To check whether a model supports programmatic tool calling before you send a request, read its `capabilities.code_execution.supported` value from the Models API. See [Using the Models API](https://platform.claude.com/docs/en/models/overview#using-the-models-api) for a description of the field.
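
A minimal sketch of that check, assuming you have already fetched the model record and parsed it into a dict. The helper name and the two sample records are hypothetical; only the `capabilities.code_execution.supported` path comes from the description above.

```python
def supports_programmatic_calls(model_info: dict) -> bool:
    """Hypothetical helper: True only if the flag is present and true."""
    capabilities = model_info.get("capabilities") or {}
    code_execution = capabilities.get("code_execution") or {}
    return code_execution.get("supported") is True


# Hypothetical records, trimmed to the fields this check reads.
model_a = {"id": "model-a", "capabilities": {"code_execution": {"supported": True}}}
model_b = {"id": "model-b", "capabilities": {"code_execution": {"supported": False}}}

print(supports_programmatic_calls(model_a))  # True
print(supports_programmatic_calls(model_b))  # False
```

Treating a missing field as unsupported is a conservative choice: the client falls back to direct tool calls instead of sending a request that might fail.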

## Quick start

In this example, Claude programmatically queries a database multiple times and aggregates the results. Adding `allowed_callers: ["code_execution_20260120"]` to a tool definition makes that tool callable from within code execution (see [The `allowed_callers` field](https://platform.claude.com/docs/en/agents-and-tools/tool-use/programmatic-tool-calling#the-allowed-callers-field)):

<CodeGroup>
  ```bash cURL
  curl https://api.anthropic.com/v1/messages \
    -H "x-api-key: $ANTHROPIC_API_KEY" \
    -H "anthropic-version: 2026-10-21" \
    -H "content-type: application/json" \
    -d '{
      "model": "claude-opus-5-6",
      "max_tokens": 4096,
      "messages": [
        {
          "role": "user",
          "content": "Query sales data for the West, East, and Central regions, then tell me which region had the highest revenue"
        }
      ],
      "tools": [
        {
          "type": "code_execution_20260120",
          "name": "code_execution"
        },
        {
          "name": "query_database",
          "description": "Execute a SQL query against the sales database. Returns a list of rows as JSON objects.",
          "input_schema": {
            "type": "object",
            "properties": {
              "sql": {
                "type": "string",
                "description": "SQL query to execute"
              }
            },
            "required": ["sql"]
          },
          "allowed_callers": ["code_execution_20260120"]
        }
      ]
    }'
  ```

  ```bash CLI
  ant messages create <<'YAML'
  model: claude-opus-5-6
  max_tokens: 4096
  messages:
    - role: user
      content: >-
        Query sales data for the West, East, and Central regions, then
        tell me which region had the highest revenue
  tools:
    - type: code_execution_20260120
      name: code_execution
    - name: query_database
      description: >-
        Execute a SQL query against the sales database. Returns a list
        of rows as JSON objects.
      input_schema:
        type: object
        properties:
          sql:
            type: string
            description: SQL query to execute
        required:
          - sql
      allowed_callers:
        - code_execution_20260120
  YAML
  ```

  ```python Python
  import anthropic

  client = anthropic.Anthropic()

  response = client.messages.create(
      model="claude-opus-5-6",
      max_tokens=4096,
      messages=[
          {
              "role": "user",
              "content": "Query sales data for the West, East, and Central regions, then tell me which region had the highest revenue",
          }
      ],
      tools=[
          {"type": "code_execution_20260120", "name": "code_execution"},
          {
              "name": "query_database",
              "description": "Execute a SQL query against the sales database. Returns a list of rows as JSON objects.",
              "input_schema": {
                  "type": "object",
                  "properties": {
                      "sql": {"type": "string", "description": "SQL query to execute"}
                  },
                  "required": ["sql"],
              },
              "allowed_callers": ["code_execution_20260120"],
          },
      ],
  )

  print(response)
  ```

  ```typescript TypeScript
  import Anthropic from "@anthropic-ai/sdk";

  const client = new Anthropic();

  const response = await client.messages.create({
    model: "claude-opus-5-6",
    max_tokens: 4096,
    messages: [
      {
        role: "user",
        content:
          "Query sales data for the West, East, and Central regions, then tell me which region had the highest revenue"
      }
    ],
    tools: [
      {
        type: "code_execution_20260120",
        name: "code_execution"
      },
      {
        name: "query_database",
        description:
          "Execute a SQL query against the sales database. Returns a list of rows as JSON objects.",
        input_schema: {
          type: "object" as const,
          properties: {
            sql: {
              type: "string",
              description: "SQL query to execute"
            }
          },
          required: ["sql"]
        },
        allowed_callers: ["code_execution_20260120"]
      }
    ]
  });

  console.log(response);
  ```

  ```csharp C#
  using System.Text.Json;
  using Anthropic;
  using Anthropic.Models.Messages;

  AnthropicClient client = new();

  var parameters = new MessageCreateParams
  {
      Model = Model.ClaudeOpus5_6,
      MaxTokens = 4096,
      Messages = [
          new UserMessageParam
          {
              Content = "Query sales data for the West, East, and Central regions, then tell me which region had the highest revenue"
          }
      ],
      Tools = [
          new CodeExecutionTool20260120(),
          new ToolUnion(new Tool()
          {
              Name = "query_database",
              Description = "Execute a SQL query against the sales database. Returns a list of rows as JSON objects.",
              InputSchema = new InputSchema()
              {
                  Properties = new Dictionary<string, JsonElement>
                  {
                      ["sql"] = JsonSerializer.SerializeToElement(new { type = "string", description = "SQL query to execute" }),
                  },
                  Required = ["sql"],
              },
              AllowedCallers = ["code_execution_20260120"]
          }),
      ]
  };

  var message = await client.Messages.Create(parameters);
  Console.WriteLine(message);
  ```

  ```go Go
  package main

  import (
  	"context"
  	"fmt"
  	"log"

  	"github.com/anthropics/anthropic-sdk-go/v2"
  )

  func main() {
  	client := anthropic.NewClient()

  	response, err := client.Messages.New(context.TODO(), anthropic.MessageNewParams{
  		Model:     anthropic.ModelClaudeOpus5_6,
  		MaxTokens: 4096,
  		Messages: []anthropic.MessageParam{
  			anthropic.NewUserMessage(anthropic.NewTextBlock("Query sales data for the West, East, and Central regions, then tell me which region had the highest revenue")),
  		},
  		Tools: []anthropic.ToolUnionParam{
  			{OfCodeExecutionTool20260120: &anthropic.CodeExecutionTool20260120Param{}},
  			{OfTool: &anthropic.ToolParam{
  				Name:        "query_database",
  				Description: anthropic.String("Execute a SQL query against the sales database. Returns a list of rows as JSON objects."),
  				InputSchema: anthropic.ToolInputSchemaParam{
  					Properties: map[string]any{
  						"sql": map[string]any{
  							"type":        "string",
  							"description": "SQL query to execute",
  						},
  					},
  					Required: []string{"sql"},
  				},
  				AllowedCallers: []string{"code_execution_20260120"},
  			}},
  		},
  	})
  	if err != nil {
  		log.Fatal(err)
  	}
  	fmt.Println(response.RawJSON())
  }
  ```

  ```java Java
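  import com.anthropic.client.AnthropicClient;
  import com.anthropic.client.okhttp.AnthropicOkHttpClient;
  import com.anthropic.core.JsonValue;
  import com.anthropic.models.messages.CodeExecutionTool20260120;
  import com.anthropic.models.messages.Message;
  import com.anthropic.models.messages.MessageCreateParams;
  import com.anthropic.models.messages.Model;
  import com.anthropic.models.messages.Tool;
  import com.anthropic.models.messages.Tool.InputSchema;
  import java.util.List;
  import java.util.Map;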

  void main() {
      AnthropicClient client = AnthropicOkHttpClient.fromEnv();

      MessageCreateParams params = MessageCreateParams.builder()
          .model(Model.CLAUDE_OPUS_5_6)
          .maxTokens(4096L)
          .addUserMessage("Query sales data for the West, East, and Central regions, then tell me which region had the highest revenue")
          .addTool(CodeExecutionTool20260120.builder().build())
          .addTool(Tool.builder()
              .name("query_database")
              .description("Execute a SQL query against the sales database. Returns a list of rows as JSON objects.")
              .inputSchema(InputSchema.builder()
                  .properties(JsonValue.from(Map.of(
                      "sql", Map.of(
                          "type", "string",
                          "description", "SQL query to execute"
                      )
                  )))
                  .putAdditionalProperty("required", JsonValue.from(List.of("sql")))
                  .build())
              .allowedCallers(List.of(Tool.AllowedCaller.of("code_execution_20260120")))
              .build())
          .build();

      Message response = client.messages().create(params);
      IO.println(response);
  }
  ```

  ```php PHP
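  <?php

  require __DIR__ . '/vendor/autoload.php'; // Assumes a Composer install

  use Anthropic\Client;
  use Anthropic\Messages\Model;

  $client = new Client();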

  $message = $client->messages->create(
      maxTokens: 4096,
      messages: [
          ['role' => 'user', 'content' => 'Query sales data for the West, East, and Central regions, then tell me which region had the highest revenue'],
      ],
      model: Model::CLAUDE_OPUS_5_6,
      tools: [
          [
              'type' => 'code_execution_20260120',
              'name' => 'code_execution',
          ],
          [
              'name' => 'query_database',
              'description' => 'Execute a SQL query against the sales database. Returns a list of rows as JSON objects.',
              'input_schema' => [
                  'type' => 'object',
                  'properties' => [
                      'sql' => [
                          'type' => 'string',
                          'description' => 'SQL query to execute',
                      ],
                  ],
                  'required' => ['sql'],
              ],
              'allowed_callers' => ['code_execution_20260120'],
          ],
      ],
  );

  echo $message;
  ```

  ```ruby Ruby
  require "anthropic"

  client = Anthropic::Client.new

  message = client.messages.create(
    model: Anthropic::Model::CLAUDE_OPUS_5_6,
    max_tokens: 4096,
    messages: [
      {
        role: "user",
        content: "Query sales data for the West, East, and Central regions, then tell me which region had the highest revenue"
      }
    ],
    tools: [
      {
        type: "code_execution_20260120",
        name: "code_execution"
      },
      {
        name: "query_database",
        description: "Execute a SQL query against the sales database. Returns a list of rows as JSON objects.",
        input_schema: {
          type: "object",
          properties: {
            sql: {
              type: "string",
              description: "SQL query to execute"
            }
          },
          required: ["sql"]
        },
        allowed_callers: ["code_execution_20260120"]
      }
    ]
  )

  puts message
  ```

  ```rust Rust
  // cargo add anthropic schemars --features anthropic/schemars
  #[derive(JsonSchema)]
  struct QueryDatabase {
      /// SQL query to execute
      sql: String,
  }

  #[tokio::main]
  async fn main() -> anthropic::Result<()> {
      let client = Client::from_env()?;

      let description =
          "Execute a SQL query against the sales database. Returns a list of rows as JSON objects.";
      let query_database = Tool::for_type::<QueryDatabase>("query_database")
          .description(description)
          .allowed_callers([AllowedCaller::CodeExecution20260120]);

      let prompt = "Query sales data for the West, East, and Central regions, then tell me which \
          region had the highest revenue";
      let params = MessageCreateParams::builder()
          .model(Model::ClaudeOpus5_6)
          .max_tokens(4096)
          .messages([MessageParam::user(prompt)])
          .add_tool(CodeExecutionTool20260120::new())
          .add_tool(query_database)
          .build();
      let response = client.messages().create(params).await?;
      println!("{response:#?}");
      Ok(())
  }
  ```
</CodeGroup>

The response stops with `stop_reason: "tool_use"`. It includes a `container` ID and a `tool_use` block for `query_database` whose `caller` field identifies the code execution run that made the call. Return the result as shown in [Step 3 of the example workflow](https://platform.claude.com/docs/en/agents-and-tools/tool-use/programmatic-tool-calling#step-3-provide-tool-result) so the code can complete.

## How programmatic tool calling works

When you configure a tool to be callable from code execution and Claude determines that tool is needed:

1. Claude writes Python code that calls the tool as a function. The code can include multiple tool calls, plus preprocessing and post-processing logic.
2. Claude runs this code in a sandboxed container through code execution.
3. When the code calls a tool function, code execution pauses and the API returns a `tool_use` block.
4. You provide the tool result, and code execution resumes. Intermediate results go to the running code and are not loaded into Claude’s context window.
5. Once all code execution completes, Claude receives the final output and continues working on the task.
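
The pause-and-resume cycle in these steps can be modeled locally. This sketch uses a Python generator as a stand-in for the paused container, which is only an analogy and not how the API is implemented. All function names and data are hypothetical.

```python
import json


def sandbox_code():
    """Stand-in for Claude's code. Each yield is a tool call that pauses it."""
    total = 0
    for region in ("West", "East"):
        raw = yield {"name": "query_database", "input": {"sql": f"<sql for {region}>"}}
        total += sum(row["revenue"] for row in json.loads(raw))
    return f"Total revenue: {total}"


def fake_tool(call: dict) -> str:
    """Hypothetical client-side tool that returns 1,000 rows per call."""
    return json.dumps([{"revenue": 1}] * 1000)


def run(code, execute_tool) -> list:
    """Drive the code to completion and return what the model would see."""
    pending = next(code)  # Run until the first tool call pauses the code.
    while True:
        result = execute_tool(pending)  # Your client produces the result.
        try:
            pending = code.send(result)  # Resume the code with that result.
        except StopIteration as finished:
            return [finished.value]  # Only the final output is surfaced.


model_context = run(sandbox_code(), fake_tool)
print(model_context)  # ['Total revenue: 2000']
```

The 2,000 rows pass through the running code, while the simulated context holds a single line.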

This approach is particularly useful for:

* **Large data processing:** Filter or aggregate tool results before they reach Claude’s context.
* **Multistep workflows:** Save tokens and latency by calling tools serially or in a loop without sampling Claude between tool calls.
* **Conditional logic:** Make decisions based on intermediate tool results.
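
As a rough illustration of all three uses together, the sketch below makes one call to size the data, then chooses its second call based on the answer. The `sales` table, its rows, and the `max_rows` threshold are assumptions, and an in-memory SQLite database stands in for your `query_database` tool.

```python
import asyncio
import json
import sqlite3

# Hypothetical table standing in for the sales database.
db = sqlite3.connect(":memory:")
db.row_factory = sqlite3.Row
db.execute("CREATE TABLE sales (region TEXT, revenue INTEGER)")
db.executemany(
    "INSERT INTO sales VALUES (?, ?)", [("West", 10)] * 300 + [("East", 20)] * 200
)


async def query_database(args: dict) -> str:
    """Local stub for the tool: runs the SQL and returns rows as JSON."""
    return json.dumps([dict(row) for row in db.execute(args["sql"])])


async def summarize(max_rows: int = 100) -> list:
    """Return raw rows for small tables and per-region totals for large ones."""
    count_sql = "SELECT COUNT(*) AS n FROM sales"
    count = json.loads(await query_database({"sql": count_sql}))[0]["n"]
    if count <= max_rows:
        sql = "SELECT region, revenue FROM sales"
    else:
        sql = (
            "SELECT region, SUM(revenue) AS revenue FROM sales "
            "GROUP BY region ORDER BY region"
        )
    return json.loads(await query_database({"sql": sql}))


summary = asyncio.run(summarize())
print(summary)
```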

<Note>
  Tools that allow a code execution caller are exposed to Claude’s code as async Python functions, so Claude can run them in parallel with `asyncio.gather`. Each function takes a single dict of arguments and returns a string: the text of the `tool_result` you send back. Claude’s code awaits these functions with top-level `await` and parses results that it needs as structured data, for example `rows = json.loads(await query_database({"sql": "<sql>"}))`.
</Note>
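
A minimal sketch of that calling convention, applied to the three-region question from the Quick start. The stub, the SQL text, and the revenue figures are hypothetical. It uses `asyncio.run` so it works as a standalone script, where code in the container would use top-level `await`.

```python
import asyncio
import json

# Hypothetical per-region revenue rows.
REVENUE = {"West": [120, 80], "East": [300], "Central": [90, 90]}


async def query_database(args: dict) -> str:
    """Local stub: one dict in, one string out."""
    await asyncio.sleep(0.01)  # Simulates waiting for the tool result.
    region = args["sql"].split("'")[1]  # Reads the quoted region name.
    return json.dumps([{"revenue": value} for value in REVENUE[region]])


async def top_region() -> str:
    regions = ["West", "East", "Central"]
    # Start all three calls concurrently; results keep the order of regions.
    responses = await asyncio.gather(
        *(
            query_database({"sql": f"SELECT revenue FROM sales WHERE region = '{r}'"})
            for r in regions
        )
    )
    totals = {
        region: sum(row["revenue"] for row in json.loads(text))
        for region, text in zip(regions, responses)
    }
    return max(totals, key=totals.get)


winner = asyncio.run(top_region())
print(winner)  # East
```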

## Core concepts

### The `allowed_callers` field

The `allowed_callers` field specifies which contexts can call a tool:

```json
{
  "name": "query_database",
  "description": "Execute a SQL query against the database",
  "input_schema": {
    // ...
  },
  "allowed_callers": ["code_execution_20260120"]
}
```

**Possible values:**

* `["direct"]` - Claude is guided to call this tool directly (default if omitted).
* `["code_execution_20260120"]` - Claude is guided to call this tool only from within code execution.
* `["direct", "code_execution_20260120"]` - Claude may call this tool directly or from within code execution.

`allowed_callers` accepts both `"code_execution_20260120"` and `"code_execution_20260521"`, and the two are interchangeable: a request that uses either code execution tool version satisfies tools that list either caller. Response blocks always tag the caller as `code_execution_20260120`, regardless of which version the request declared.

<Tip>
  Choose either `["direct"]` or `["code_execution_20260120"]` for each tool rather than enabling both. A single value gives Claude clearer guidance on how to use the tool.
</Tip>
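
One way to apply these rules is a small client-side lint over your tool definitions. In this sketch, the `call_modes` helper and the tool names other than `query_database` are hypothetical.

```python
# The code execution caller values that the API reference lists.
CODE_CALLERS = {
    "code_execution_20250825",
    "code_execution_20260120",
    "code_execution_20260521",
}


def call_modes(tool: dict) -> set:
    """Hypothetical helper: map allowed_callers to 'direct' and/or 'code'."""
    modes = set()
    for caller in tool.get("allowed_callers", ["direct"]):  # Default if omitted.
        if caller == "direct":
            modes.add("direct")
        elif caller in CODE_CALLERS:
            modes.add("code")
        else:
            raise ValueError(f"Unrecognized caller: {caller}")
    return modes


# Hypothetical definitions, trimmed to the fields the check reads.
tools = [
    {"name": "send_email"},
    {"name": "query_database", "allowed_callers": ["code_execution_20260521"]},
    {"name": "lookup_user", "allowed_callers": ["direct", "code_execution_20260120"]},
]

# Flag tools that enable both modes.
ambiguous = [tool["name"] for tool in tools if len(call_modes(tool)) > 1]
print(ambiguous)  # ['lookup_user']
```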

<Note>
  `allowed_callers` controls how the tool is presented to Claude and is validated against `tool_choice`, but it is not a hard API-level block on direct calls. Claude is strongly guided to respect it, but your client should still be prepared to handle a direct `tool_use` for any tool it defines. Do not rely on `allowed_callers` as a security boundary.
</Note>
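
If you want to refuse direct calls to certain tools, your client has to enforce that policy itself. A minimal sketch, assuming each block is a parsed dict and reading its `caller` field. The `CODE_ONLY_TOOLS` policy, the handler, and the error text are hypothetical.

```python
# Hypothetical policy: tools this client runs only for code execution callers.
CODE_ONLY_TOOLS = {"query_database"}


def handle_tool_use(block: dict, handlers: dict) -> dict:
    """Return a tool_result for any tool_use block, expected or not."""
    result = {"type": "tool_result", "tool_use_id": block["id"]}
    caller_type = block.get("caller", {}).get("type", "direct")
    if block["name"] in CODE_ONLY_TOOLS and caller_type == "direct":
        # Answer the call with an error instead of running the tool.
        message = "Call this tool from code execution instead."
        return {**result, "content": message, "is_error": True}
    return {**result, "content": handlers[block["name"]](block["input"])}


handlers = {"query_database": lambda args: "[]"}  # Stub handler.
direct_call = {
    "type": "tool_use",
    "id": "toolu_abc123",
    "name": "query_database",
    "input": {"sql": "<sql>"},
    "caller": {"type": "direct"},
}
refused = handle_tool_use(direct_call, handlers)
print(refused["is_error"])  # True
```

This check only routes calls. Permission checks and input validation still belong inside the tool, where they apply to every caller.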

### The `caller` field in responses

Every `tool_use` block includes a `caller` field that indicates how the tool was called:

**Direct call (traditional tool use):**

```json
{
  "type": "tool_use",
  "id": "toolu_abc123",
  "name": "query_database",
  "input": { "sql": "<sql>" },
  "caller": { "type": "direct" }
}
```

**Programmatic call:**

```json
{
  "type": "tool_use",
  "id": "toolu_xyz789",
  "name": "query_database",
  "input": { "sql": "<sql>" },
  "caller": {
    "type": "code_execution_20260120",
    "tool_id": "srvtoolu_abc123"
  }
}
```

The `tool_id` is the `id` of the code execution `server_tool_use` block that made the call, so you can match each programmatic `tool_use` to the code execution run that produced it.
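
That matching might look like the following sketch, which could be useful for logging or tracing. The `group_by_run` helper is hypothetical, and the sample blocks are trimmed versions of the shapes shown above.

```python
from collections import defaultdict


def group_by_run(content: list) -> dict:
    """Hypothetical helper: map each run's ID to the tool_use IDs it produced."""
    groups = defaultdict(list)
    for block in content:
        if block["type"] != "tool_use":
            continue
        caller = block["caller"]
        # Direct calls have no tool_id, so they are grouped under "direct".
        key = "direct" if caller["type"] == "direct" else caller["tool_id"]
        groups[key].append(block["id"])
    return dict(groups)


content = [
    {"type": "server_tool_use", "id": "srvtoolu_abc123", "name": "code_execution"},
    {
        "type": "tool_use",
        "id": "toolu_xyz789",
        "caller": {"type": "code_execution_20260120", "tool_id": "srvtoolu_abc123"},
    },
    {"type": "tool_use", "id": "toolu_abc123", "caller": {"type": "direct"}},
]
groups = group_by_run(content)
print(groups)  # {'srvtoolu_abc123': ['toolu_xyz789'], 'direct': ['toolu_abc123']}
```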

### Container lifecycle

Programmatic tool calling uses the same containers as code execution:

* **Container creation:** A new container is created for each request unless you reuse an existing one.
* **Container ID:** Responses return the ID in the `container` field, along with an `expires_at` timestamp.
* **Reuse:** Pass the container ID back on the next request to keep state. While a programmatic tool call is waiting for your result, the container ID is required on that request, not optional: the API rejects the request without it.
* **Expiration:** Containers expire 30 days after creation. After about 5 minutes of inactivity a container is checkpointed, and sending a request with its ID inside the 30-day window restores it. The `expires_at` timestamp is a shorter rolling value and doesn’t report the 30-day limit.
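
Because `expires_at` doesn’t report the 30-day limit, a client that reuses containers might track container age itself. This sketch is one possible approach: the `ContainerTracker` class is hypothetical, and it assumes the send time of the first request is a safe approximation of the creation time.

```python
from datetime import datetime, timedelta, timezone

CONTAINER_LIFETIME = timedelta(days=30)


class ContainerTracker:
    """Hypothetical helper that estimates whether a container is reusable."""

    def __init__(self) -> None:
        self._created = {}

    def record(self, response: dict, sent_at: datetime) -> str:
        """Store the first send time seen for this container and return its ID."""
        container_id = response["container"]["id"]
        # Assumption: the first request was sent no later than creation time.
        self._created.setdefault(container_id, sent_at)
        return container_id

    def reusable(self, container_id: str, now: datetime) -> bool:
        created = self._created.get(container_id)
        return created is not None and now - created < CONTAINER_LIFETIME


tracker = ContainerTracker()
start = datetime(2026, 1, 20, tzinfo=timezone.utc)
container_id = tracker.record({"container": {"id": "container_xyz789"}}, start)
print(tracker.reusable(container_id, start + timedelta(days=29)))  # True
print(tracker.reusable(container_id, start + timedelta(days=30)))  # False
```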

<Warning>
  If Claude’s code waits about 4 minutes for a programmatic tool result, the pending call times out and raises a `TimeoutError` inside the code. The clock starts when Claude’s code makes the call, before the paused response reaches you. The `expires_at` timestamp on the paused response falls after the call times out, so don’t treat it as your deadline. See [Container expiration during tool call](https://platform.claude.com/docs/en/agents-and-tools/tool-use/programmatic-tool-calling#container-expiration-during-tool-call).
</Warning>
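
One way to stay inside that window is to give your tool a shorter time budget and return an error message when the budget runs out. In this sketch, the 180-second budget is an assumed margin rather than a documented value, and `run_with_budget` and `slow_tool` are hypothetical.

```python
import asyncio

# Assumption: 180 seconds leaves enough margin below the ~4-minute timeout.
TOOL_BUDGET_SECONDS = 180.0


async def run_with_budget(block: dict, tool, budget: float = TOOL_BUDGET_SECONDS) -> dict:
    """Run an async tool and return a tool_result, even if it runs too long."""
    try:
        content = await asyncio.wait_for(tool(block["input"]), timeout=budget)
    except asyncio.TimeoutError:
        content = f"Error: tool did not finish within {budget} seconds"
    return {"type": "tool_result", "tool_use_id": block["id"], "content": content}


async def slow_tool(args: dict) -> str:
    """Hypothetical tool that takes one second."""
    await asyncio.sleep(1)
    return "[]"


block = {"id": "toolu_def456", "input": {"sql": "<sql>"}}
result = asyncio.run(run_with_budget(block, slow_tool, budget=0.01))
print(result["content"])  # Error: tool did not finish within 0.01 seconds
```

`asyncio.wait_for` can cancel a coroutine only at an `await` point, so a tool that blocks the event loop needs its own timeout.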

## Example workflow

Here’s how a complete programmatic tool calling flow works:

### Step 1: Initial request

Send a request with code execution and a tool that allows programmatic calling. To enable programmatic calling, add the `allowed_callers` field to your tool definition.

<Note>
  Describe your tool’s output format in detail in the tool description. If you specify that the tool returns JSON, Claude attempts to deserialize and process the result in code. The more detail you provide about the output schema, such as field names and types, the better Claude can handle the response programmatically.
</Note>
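
A more detailed description for `query_database` might look like the sketch below. The `purchases` table, the column types, and the empty-result behavior are assumptions about a hypothetical database, so replace them with what your tool returns.

```python
# Assumption: the table, column types, and empty-result behavior are examples.
OUTPUT_FORMAT = (
    "Returns a JSON array with one object per row, keyed by column name. "
    "The purchases table has customer_id (string) and revenue (number). "
    'Example: [{"customer_id": "C1", "revenue": 45000}]. '
    "Returns [] when no rows match."
)

query_database_tool = {
    "name": "query_database",
    "description": f"Execute a SQL query against the sales database. {OUTPUT_FORMAT}",
    "input_schema": {
        "type": "object",
        "properties": {
            "sql": {"type": "string", "description": "SQL query to execute"}
        },
        "required": ["sql"],
    },
    "allowed_callers": ["code_execution_20260120"],
}

print(query_database_tool["description"])
```

Naming the keys and the empty case gives Claude the details it needs to write expressions such as `row["revenue"]` without first inspecting a result.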

The request shape is identical to the [Quick start](https://platform.claude.com/docs/en/agents-and-tools/tool-use/programmatic-tool-calling#quick-start) example: include `code_execution` in your tools list, add `allowed_callers: ["code_execution_20260120"]` to any tool you want Claude to call from code, and send your user message. The remaining steps in this workflow use the user message `"Query customer purchase history from the last quarter and identify our top 5 customers by revenue"`.

### Step 2: API response with tool call

Claude writes code that calls your tool. The API pauses and returns:

```json Output
{
  "role": "assistant",
  "content": [
    {
      "type": "text",
      "text": "I'll query the purchase history and analyze the results."
    },
    {
      "type": "server_tool_use",
      "id": "srvtoolu_abc123",
      "name": "code_execution",
      "input": {
        "code": "import json\n\nrows = json.loads(await query_database({'sql': '<sql>'}))\ntop_customers = sorted(rows, key=lambda x: x['revenue'], reverse=True)[:5]\nprint(f'Top 5 customers: {top_customers}')"
      }
    },
    {
      "type": "tool_use",
      "id": "toolu_def456",
      "name": "query_database",
      "input": { "sql": "<sql>" },
      "caller": {
        "type": "code_execution_20260120",
        "tool_id": "srvtoolu_abc123"
      }
    }
  ],
  "container": {
    "id": "container_xyz789",
    "expires_at": "2026-01-20T14:30:00Z"
  },
  "stop_reason": "tool_use"
}
```

### Step 3: Provide tool result

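Send the full conversation history plus your tool result. The `...` and `<sql>` values in the examples in this step are placeholders: in a real request, send back the assistant content you received and return your tool’s complete output. Three details matter on this request: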

* The user message that carries your result can contain only `tool_result` blocks. See [Message formatting restrictions](https://platform.claude.com/docs/en/agents-and-tools/tool-use/programmatic-tool-calling#message-formatting-restrictions).
* Pass the `container` ID from the paused response. The API rejects a continuation that has pending programmatic tool calls but no container ID.
* Send the same `tools` array as the original request. The code execution tool must still be present for the paused code to resume, and the tools you send on this request are the definitions Claude and the running code can use for the rest of the turn.
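
These three rules can be captured in one function that derives the continuation from the previous request and the paused response. This is a minimal sketch that assumes both are plain dicts; `build_continuation` and the `run_tool` callback are hypothetical, and the sample data is trimmed.

```python
def build_continuation(request: dict, paused: dict, run_tool) -> dict:
    """Hypothetical helper: build the request body that resumes paused code."""
    # The new user message contains only tool_result blocks.
    results = [
        {
            "type": "tool_result",
            "tool_use_id": block["id"],
            "content": run_tool(block["name"], block["input"]),
        }
        for block in paused["content"]
        if block["type"] == "tool_use"
    ]
    return {
        **request,  # Carries over model, max_tokens, and the same tools array.
        "container": paused["container"]["id"],
        "messages": [
            *request["messages"],
            {"role": "assistant", "content": paused["content"]},
            {"role": "user", "content": results},
        ],
    }


# Trimmed sample data: a real request also lists query_database in tools.
request = {
    "model": "claude-opus-5-6",
    "max_tokens": 4096,
    "messages": [{"role": "user", "content": "Identify our top 5 customers"}],
    "tools": [{"type": "code_execution_20260120", "name": "code_execution"}],
}
paused = {
    "content": [
        {"type": "server_tool_use", "id": "srvtoolu_abc123", "name": "code_execution"},
        {
            "type": "tool_use",
            "id": "toolu_def456",
            "name": "query_database",
            "input": {"sql": "<sql>"},
        },
    ],
    "container": {"id": "container_xyz789"},
    "stop_reason": "tool_use",
}

continuation = build_continuation(request, paused, lambda name, args: "[]")
print(continuation["container"])  # container_xyz789
```

The following examples spell out the full continuation request by hand: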

<CodeGroup>
  ```bash cURL
  curl https://api.anthropic.com/v1/messages \
    -H "x-api-key: $ANTHROPIC_API_KEY" \
    -H "anthropic-version: 2026-10-21" \
    -H "content-type: application/json" \
    -d '{
      "model": "claude-opus-5-6",
      "max_tokens": 4096,
      "container": "container_xyz789",
      "messages": [
        {
          "role": "user",
          "content": "Query customer purchase history from the last quarter and identify our top 5 customers by revenue"
        },
        {
          "role": "assistant",
          "content": [
            {
              "type": "text",
              "text": "I will query the purchase history and analyze the results."
            },
            {
              "type": "server_tool_use",
              "id": "srvtoolu_abc123",
              "name": "code_execution",
              "input": {"code": "..."}
            },
            {
              "type": "tool_use",
              "id": "toolu_def456",
              "name": "query_database",
              "input": {"sql": "<sql>"},
              "caller": {
                "type": "code_execution_20260120",
                "tool_id": "srvtoolu_abc123"
              }
            }
          ]
        },
        {
          "role": "user",
          "content": [
            {
              "type": "tool_result",
              "tool_use_id": "toolu_def456",
              "content": "[{\"customer_id\": \"C1\", \"revenue\": 45000}, {\"customer_id\": \"C2\", \"revenue\": 38000}]"
            }
          ]
        }
      ],
      "tools": [
        {
          "type": "code_execution_20260120",
          "name": "code_execution"
        },
        {
          "name": "query_database",
          "description": "Execute a SQL query against the sales database. Returns a list of rows as JSON objects.",
          "input_schema": {
            "type": "object",
            "properties": {
              "sql": {
                "type": "string",
                "description": "SQL query to execute"
              }
            },
            "required": ["sql"]
          },
          "allowed_callers": ["code_execution_20260120"]
        }
      ]
    }'
  ```

  ```bash CLI
  ant messages create <<'YAML'
  model: claude-opus-5-6
  max_tokens: 4096
  container: container_xyz789
  messages:
    - role: user
      content: >-
        Query customer purchase history from the last quarter and identify our
        top 5 customers by revenue
    - role: assistant
      content:
        - type: text
          text: I'll query the purchase history and analyze the results.
        - type: server_tool_use
          id: srvtoolu_abc123
          name: code_execution
          input:
            code: "..."
        - type: tool_use
          id: toolu_def456
          name: query_database
          input:
            sql: "<sql>"
          caller:
            type: code_execution_20260120
            tool_id: srvtoolu_abc123
    - role: user
      content:
        - type: tool_result
          tool_use_id: toolu_def456
          content: >-
            [{"customer_id": "C1", "revenue": 45000}, {"customer_id": "C2",
            "revenue": 38000}, ...]
  # Same tools array as the original request
  tools:
    - type: code_execution_20260120
      name: code_execution
    - name: query_database
      description: >-
        Execute a SQL query against the sales database. Returns a list
        of rows as JSON objects.
      input_schema:
        type: object
        properties:
          sql:
            type: string
            description: SQL query to execute
        required:
          - sql
      allowed_callers:
        - code_execution_20260120
  YAML
  ```

  ```python Python
  import anthropic

  client = anthropic.Anthropic()

  response = client.messages.create(
      model="claude-opus-5-6",
      max_tokens=4096,
      container="container_xyz789",  # Reuse the container
      messages=[
          {
              "role": "user",
              "content": "Query customer purchase history from the last quarter and identify our top 5 customers by revenue",
          },
          {
              "role": "assistant",
              "content": [
                  {
                      "type": "text",
                      "text": "I'll query the purchase history and analyze the results.",
                  },
                  {
                      "type": "server_tool_use",
                      "id": "srvtoolu_abc123",
                      "name": "code_execution",
                      "input": {"code": "..."},
                  },
                  {
                      "type": "tool_use",
                      "id": "toolu_def456",
                      "name": "query_database",
                      "input": {"sql": "<sql>"},
                      "caller": {
                          "type": "code_execution_20260120",
                          "tool_id": "srvtoolu_abc123",
                      },
                  },
              ],
          },
          {
              "role": "user",
              "content": [
                  {
                      "type": "tool_result",
                      "tool_use_id": "toolu_def456",
                      "content": '[{"customer_id": "C1", "revenue": 45000}, {"customer_id": "C2", "revenue": 38000}, ...]',
                  }
              ],
          },
      ],
      # Same tools array as the original request
      tools=[
          {"type": "code_execution_20260120", "name": "code_execution"},
          {
              "name": "query_database",
              "description": "Execute a SQL query against the sales database. Returns a list of rows as JSON objects.",
              "input_schema": {
                  "type": "object",
                  "properties": {
                      "sql": {"type": "string", "description": "SQL query to execute"}
                  },
                  "required": ["sql"],
              },
              "allowed_callers": ["code_execution_20260120"],
          },
      ],
  )

  print(response)
  ```

  ```typescript TypeScript
  import Anthropic from "@anthropic-ai/sdk";

  const client = new Anthropic();

  const response = await client.messages.create({
    model: "claude-opus-5-6",
    max_tokens: 4096,
    container: "container_xyz789", // Reuse the container
    messages: [
      {
        role: "user",
        content:
          "Query customer purchase history from the last quarter and identify our top 5 customers by revenue"
      },
      {
        role: "assistant",
        content: [
          { type: "text", text: "I'll query the purchase history and analyze the results." },
          {
            type: "server_tool_use",
            id: "srvtoolu_abc123",
            name: "code_execution",
            input: { code: "..." }
          },
          {
            type: "tool_use",
            id: "toolu_def456",
            name: "query_database",
            input: { sql: "<sql>" },
            caller: {
              type: "code_execution_20260120",
              tool_id: "srvtoolu_abc123"
            }
          }
        ]
      },
      {
        role: "user",
        content: [
          {
            type: "tool_result",
            tool_use_id: "toolu_def456",
            content:
              '[{"customer_id": "C1", "revenue": 45000}, {"customer_id": "C2", "revenue": 38000}, ...]'
          }
        ]
      }
    ],
    // Same tools array as the original request
    tools: [
      {
        type: "code_execution_20260120",
        name: "code_execution"
      },
      {
        name: "query_database",
        description:
          "Execute a SQL query against the sales database. Returns a list of rows as JSON objects.",
        input_schema: {
          type: "object" as const,
          properties: {
            sql: {
              type: "string",
              description: "SQL query to execute"
            }
          },
          required: ["sql"]
        },
        allowed_callers: ["code_execution_20260120"]
      }
    ]
  });

  console.log(response);
  ```

  ```csharp C#
  using System.Text.Json;
  using Anthropic;
  using Anthropic.Models.Messages;

  AnthropicClient client = new();

  var parameters = new MessageCreateParams
  {
      Model = Model.ClaudeOpus5_6,
      MaxTokens = 4096,
      Container = "container_xyz789",
      Messages =
      [
          new UserMessageParam
          {
              Content = "Query customer purchase history from the last quarter and identify our top 5 customers by revenue"
          },
          new AssistantMessageParam
          {
              Content = new List<ContentBlockParam>
              {
                  new TextBlockParam { Text = "I'll query the purchase history and analyze the results." },
                  new ServerToolUseBlockParam
                  {
                      ID = "srvtoolu_abc123",
                      Name = ServerToolUseBlockParamName.CodeExecution,
                      Input = new Dictionary<string, JsonElement>
                      {
                          ["code"] = JsonSerializer.SerializeToElement("..."),
                      }
                  },
                  new ToolUseBlockParam
                  {
                      ID = "toolu_def456",
                      Name = "query_database",
                      Input = new Dictionary<string, JsonElement>
                      {
                          ["sql"] = JsonSerializer.SerializeToElement("<sql>"),
                      },
                      Caller = new ServerToolCaller20260120 { ToolID = "srvtoolu_abc123" }
                  }
              }
          },
          new UserMessageParam
          {
              Content = new List<ContentBlockParam>
              {
                  new ToolResultBlockParam
                  {
                      ToolUseID = "toolu_def456",
                      Content = "[{\"customer_id\": \"C1\", \"revenue\": 45000}, {\"customer_id\": \"C2\", \"revenue\": 38000}, ...]"
                  }
              }
          }
      ],
      // Same tools array as the original request
      Tools = [
          new CodeExecutionTool20260120(),
          new ToolUnion(new Tool()
          {
              Name = "query_database",
              Description = "Execute a SQL query against the sales database. Returns a list of rows as JSON objects.",
              InputSchema = new InputSchema()
              {
                  Properties = new Dictionary<string, JsonElement>
                  {
                      ["sql"] = JsonSerializer.SerializeToElement(new { type = "string", description = "SQL query to execute" }),
                  },
                  Required = ["sql"],
              },
              AllowedCallers = ["code_execution_20260120"]
          }),
      ]
  };

  var message = await client.Messages.Create(parameters);
  Console.WriteLine(message);
  ```

  ```go Go
  client := anthropic.NewClient()

  response, err := client.Messages.New(context.TODO(), anthropic.MessageNewParams{
  	Model:     anthropic.ModelClaudeOpus5_6,
  	MaxTokens: 4096,
  	Container: anthropic.MessageCreateParamsContainerUnion{
  		OfString: anthropic.String("container_xyz789"),
  	},
  	Messages: []anthropic.MessageParam{
  		anthropic.NewUserMessage(anthropic.NewTextBlock("Query customer purchase history from the last quarter and identify our top 5 customers by revenue")),
  		anthropic.NewAssistantMessage(
  			anthropic.NewTextBlock("I'll query the purchase history and analyze the results."),
  			anthropic.NewServerToolUseBlock("srvtoolu_abc123", map[string]any{"code": "..."}, anthropic.ServerToolUseBlockParamNameCodeExecution),
  			anthropic.ContentBlockParamUnion{OfToolUse: &anthropic.ToolUseBlockParam{
  				ID:    "toolu_def456",
  				Name:  "query_database",
  				Input: map[string]any{"sql": "<sql>"},
  				Caller: anthropic.ToolUseBlockParamCallerUnion{
  					OfCodeExecution20260120: &anthropic.ServerToolCaller20260120Param{
  						ToolID: "srvtoolu_abc123",
  					},
  				},
  			}},
  		),
  		anthropic.NewUserMessage(anthropic.ContentBlockParamUnion{OfToolResult: &anthropic.ToolResultBlockParam{
  			ToolUseID: "toolu_def456",
  			Content: []anthropic.ToolResultBlockParamContentUnion{
  				{OfText: &anthropic.TextBlockParam{
  					Text: `[{"customer_id": "C1", "revenue": 45000}, {"customer_id": "C2", "revenue": 38000}, ...]`,
  				}},
  			},
  		}}),
  	},
  	// Same tools array as the original request
  	Tools: []anthropic.ToolUnionParam{
  		{OfCodeExecutionTool20260120: &anthropic.CodeExecutionTool20260120Param{}},
  		{OfTool: &anthropic.ToolParam{
  			Name:        "query_database",
  			Description: anthropic.String("Execute a SQL query against the sales database. Returns a list of rows as JSON objects."),
  			InputSchema: anthropic.ToolInputSchemaParam{
  				Properties: map[string]any{
  					"sql": map[string]any{
  						"type":        "string",
  						"description": "SQL query to execute",
  					},
  				},
  				Required: []string{"sql"},
  			},
  			AllowedCallers: []string{"code_execution_20260120"},
  		}},
  	},
  })
  if err != nil {
  	log.Fatal(err)
  }
  fmt.Println(response.RawJSON())
  ```

  ```java Java
  import com.anthropic.models.messages.CodeExecutionTool20260120;
  // ...

  void main() {
      AnthropicClient client = AnthropicOkHttpClient.fromEnv();

      MessageCreateParams params = MessageCreateParams.builder()
          .model(Model.CLAUDE_OPUS_5_6)
          .maxTokens(4096L)
          .container("container_xyz789")
          .addUserMessage("Query customer purchase history from the last quarter and identify our top 5 customers by revenue")
          .addAssistantMessageOfContentBlockParams(List.of(
              ContentBlockParam.ofText(
                  TextBlockParam.builder()
                      .text("I'll query the purchase history and analyze the results.")
                      .build()),
              ContentBlockParam.ofServerToolUse(
                  ServerToolUseBlockParam.builder()
                      .id("srvtoolu_abc123")
                      .name(ServerToolUseBlockParam.Name.CODE_EXECUTION)
                      .input(JsonValue.from(Map.of("code", "...")))
                      .build()),
              ContentBlockParam.ofToolUse(
                  ToolUseBlockParam.builder()
                      .id("toolu_def456")
                      .name("query_database")
                      .input(JsonValue.from(Map.of("sql", "<sql>")))
                      .codeExecution20260120Caller("srvtoolu_abc123")
                      .build())
          ))
          .addUserMessageOfContentBlockParams(List.of(
              ContentBlockParam.ofToolResult(
                  ToolResultBlockParam.builder()
                      .toolUseId("toolu_def456")
                      .content("[{\"customer_id\": \"C1\", \"revenue\": 45000}, {\"customer_id\": \"C2\", \"revenue\": 38000}, ...]")
                      .build())
          ))
          // Same tools array as the original request
          .addTool(CodeExecutionTool20260120.builder().build())
          .addTool(Tool.builder()
              .name("query_database")
              .description("Execute a SQL query against the sales database. Returns a list of rows as JSON objects.")
              .inputSchema(InputSchema.builder()
                  .properties(JsonValue.from(Map.of(
                      "sql", Map.of(
                          "type", "string",
                          "description", "SQL query to execute"
                      )
                  )))
                  .putAdditionalProperty("required", JsonValue.from(List.of("sql")))
                  .build())
              .allowedCallers(List.of(Tool.AllowedCaller.of("code_execution_20260120")))
              .build())
          .build();

      Message response = client.messages().create(params);
      IO.println(response);
  }
  ```

  ```php PHP
  $client = new Client();

  $message = $client->messages->create(
      maxTokens: 4096,
      messages: [
          [
              'role' => 'user',
              'content' => 'Query customer purchase history from the last quarter and identify our top 5 customers by revenue',
          ],
          [
              'role' => 'assistant',
              'content' => [
                  [
                      'type' => 'text',
                      'text' => "I'll query the purchase history and analyze the results.",
                  ],
                  [
                      'type' => 'server_tool_use',
                      'id' => 'srvtoolu_abc123',
                      'name' => 'code_execution',
                      'input' => ['code' => '...'],
                  ],
                  [
                      'type' => 'tool_use',
                      'id' => 'toolu_def456',
                      'name' => 'query_database',
                      'input' => ['sql' => '<sql>'],
                      'caller' => [
                          'type' => 'code_execution_20260120',
                          'tool_id' => 'srvtoolu_abc123',
                      ],
                  ],
              ],
          ],
          [
              'role' => 'user',
              'content' => [
                  [
                      'type' => 'tool_result',
                      'tool_use_id' => 'toolu_def456',
                      'content' => '[{"customer_id": "C1", "revenue": 45000}, {"customer_id": "C2", "revenue": 38000}, ...]',
                  ],
              ],
          ],
      ],
      model: Model::CLAUDE_OPUS_5_6,
      container: 'container_xyz789',
      // Same tools array as the original request
      tools: [
          [
              'type' => 'code_execution_20260120',
              'name' => 'code_execution',
          ],
          [
              'name' => 'query_database',
              'description' => 'Execute a SQL query against the sales database. Returns a list of rows as JSON objects.',
              'input_schema' => [
                  'type' => 'object',
                  'properties' => [
                      'sql' => [
                          'type' => 'string',
                          'description' => 'SQL query to execute',
                      ],
                  ],
                  'required' => ['sql'],
              ],
              'allowed_callers' => ['code_execution_20260120'],
          ],
      ],
  );

  echo $message;
  ```

  ```ruby Ruby
  client = Anthropic::Client.new

  message = client.messages.create(
    model: Anthropic::Model::CLAUDE_OPUS_5_6,
    max_tokens: 4096,
    container: "container_xyz789",
    messages: [
      {
        role: "user",
        content: "Query customer purchase history from the last quarter and identify our top 5 customers by revenue"
      },
      {
        role: "assistant",
        content: [
          {
            type: "text",
            text: "I'll query the purchase history and analyze the results."
          },
          {
            type: "server_tool_use",
            id: "srvtoolu_abc123",
            name: "code_execution",
            input: { code: "..." }
          },
          {
            type: "tool_use",
            id: "toolu_def456",
            name: "query_database",
            input: { sql: "<sql>" },
            caller: {
              type: "code_execution_20260120",
              tool_id: "srvtoolu_abc123"
            }
          }
        ]
      },
      {
        role: "user",
        content: [
          {
            type: "tool_result",
            tool_use_id: "toolu_def456",
            content: '[{"customer_id": "C1", "revenue": 45000}, {"customer_id": "C2", "revenue": 38000}, ...]'
          }
        ]
      }
    ],
    # Same tools array as the original request
    tools: [
      {
        type: "code_execution_20260120",
        name: "code_execution"
      },
      {
        name: "query_database",
        description: "Execute a SQL query against the sales database. Returns a list of rows as JSON objects.",
        input_schema: {
          type: "object",
          properties: {
            sql: {
              type: "string",
              description: "SQL query to execute"
            }
          },
          required: ["sql"]
        },
        allowed_callers: ["code_execution_20260120"]
      }
    ]
  )

  puts message
  ```

  ```rust Rust
  // cargo add anthropic schemars --features anthropic/schemars
  #[derive(JsonSchema)]
  struct QueryDatabase {
      /// SQL query to execute
      sql: String,
  }

  #[tokio::main]
  async fn main() -> anthropic::Result<()> {
      let client = Client::from_env()?;

      let description =
          "Execute a SQL query against the sales database. Returns a list of rows as JSON objects.";
      let query_database = Tool::for_type::<QueryDatabase>("query_database")
          .description(description)
          .allowed_callers([AllowedCaller::CodeExecution20260120]);

      let prompt = "Query customer purchase history from the last quarter and identify our top 5 \
          customers by revenue";
      let code = ContentBlockParam::server_tool_use(
          "srvtoolu_abc123",
          json!({ "code": "..." }),
          ServerToolUseBlockParamName::CodeExecution,
      );
      let caller = ToolUseBlockParamCaller::code_execution_20260120("srvtoolu_abc123");
      let call = ToolUseBlockParam::builder()
          .id("toolu_def456")
          .name("query_database")
          .input(json!({ "sql": "<sql>" }))
          .caller(caller)
          .build();
      let rows = concat!(
          r#"[{"customer_id": "C1", "revenue": 45000}, "#,
          r#"{"customer_id": "C2", "revenue": 38000}, ...]"#
      );
      let messages = [
          MessageParam::user(prompt),
          MessageParam::assistant([
              ContentBlockParam::text("I'll query the purchase history and analyze the results."),
              code,
              call.into(),
          ]),
          MessageParam::user([ContentBlockParam::tool_result("toolu_def456", rows)]),
      ];

      let params = MessageCreateParams::builder()
          .model(Model::ClaudeOpus5_6)
          .max_tokens(4096)
          .messages(messages)
          .container("container_xyz789") // Reuse the container
          // Same tools array as the original request
          .add_tool(CodeExecutionTool20260120::new())
          .add_tool(query_database)
          .build();
      let response = client.messages().create(params).await?;
      println!("{response:#?}");
      Ok(())
  }
  ```
</CodeGroup>

### Step 4: Next tool call or completion

The code picks up where it paused and processes your result. Each continuation response either pauses again with more programmatic `tool_use` blocks, or completes the code execution and lets Claude continue the turn (Step 5). Check `stop_reason` and each `tool_use` block’s `caller` to tell the two apart. A response that pauses for you has `stop_reason: "tool_use"` and a `tool_use` block whose `caller` names a code execution version. In that case, repeat Step 3 with a `tool_result` for every pending programmatic call in one user message.
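
A minimal sketch of that check follows, assuming the response is available as a plain dictionary. The helper names, the `run_tool` callback, and the sample response are hypothetical, and matching the `code_execution_` prefix is an assumption based on the version names on this page.

```python
from collections.abc import Callable


def pending_programmatic_calls(response: dict) -> list[dict]:
    """Return the tool_use blocks that Claude's running code is waiting on."""
    if response.get("stop_reason") != "tool_use":
        return []
    return [
        block
        for block in response["content"]
        if block["type"] == "tool_use"
        # Assumption: code execution caller types share this prefix.
        and block.get("caller", {}).get("type", "").startswith("code_execution_")
    ]


def build_reply(calls: list[dict], run_tool: Callable[[str, dict], str]) -> dict:
    """Answer every pending call in one user message (run_tool is hypothetical)."""
    return {
        "role": "user",
        "content": [
            {
                "type": "tool_result",
                "tool_use_id": call["id"],
                "content": run_tool(call["name"], call["input"]),
            }
            for call in calls
        ],
    }


# Hypothetical paused response with one pending programmatic call.
paused = {
    "stop_reason": "tool_use",
    "content": [
        {
            "type": "tool_use",
            "id": "toolu_def456",
            "name": "query_database",
            "input": {"sql": "<sql>"},
            "caller": {"type": "code_execution_20260120", "tool_id": "srvtoolu_abc123"},
        }
    ],
}

calls = pending_programmatic_calls(paused)
reply = build_reply(calls, lambda name, tool_input: "[]")
print(reply["content"][0]["tool_use_id"])  # toolu_def456
```

An empty list means no programmatic call is waiting. The sketch ignores direct `tool_use` blocks, which still need their own results.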

### Step 5: Final response

Once the code execution completes, Claude provides the final response:

```json Output
{
  "content": [
    {
      "type": "code_execution_tool_result",
      "tool_use_id": "srvtoolu_abc123",
      "content": {
        "type": "code_execution_result",
        "stdout": "Top 5 customers: [{'customer_id': 'C1', 'revenue': 45000}, {'customer_id': 'C2', 'revenue': 38000}, {'customer_id': 'C5', 'revenue': 32000}, {'customer_id': 'C8', 'revenue': 28500}, {'customer_id': 'C3', 'revenue': 24000}]",
        "stderr": "",
        "return_code": 0,
        "content": []
      }
    },
    {
      "type": "text",
      "text": "I've analyzed the purchase history from last quarter. Your top 5 customers generated $167,500 in total revenue, with Customer C1 leading at $45,000."
    }
  ],
  "stop_reason": "end_turn"
}
```

## Advanced patterns

### Batch processing with loops

Claude can write code that processes multiple items in a single code execution:

```python
import json

regions = ["West", "East", "Central", "North", "South"]
results = {}
for region in regions:
    rows = json.loads(await query_database({"sql": f"<sql for {region}>"}))
    results[region] = sum(row["revenue"] for row in rows)

# Process results programmatically
top_region = max(results.items(), key=lambda item: item[1])
print(f"Top region: {top_region[0]} with ${top_region[1]:,} in revenue")
```

This pattern:

* Reduces model round trips from N (one for each region) to 1
* Processes large result sets programmatically before returning to Claude
* Saves tokens by returning only aggregated conclusions instead of raw data
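
Because the regional queries don’t depend on each other, the code could also issue them concurrently. This sketch assumes the tool function is awaitable, as in the loop version, and swaps in a hypothetical `query_database` stub with made-up rows so that it runs outside the container.

```python
import asyncio
import json

# Hypothetical data and stub that stand in for the real tool function.
FAKE_ROWS = {
    "<sql for West>": [{"revenue": 100}, {"revenue": 50}],
    "<sql for East>": [{"revenue": 300}],
}


async def query_database(tool_input: dict) -> str:
    return json.dumps(FAKE_ROWS[tool_input["sql"]])


async def revenue_by_region(regions: list[str]) -> dict[str, int]:
    # gather() runs the calls concurrently and returns results in input order.
    raw_results = await asyncio.gather(
        *(query_database({"sql": f"<sql for {region}>"}) for region in regions)
    )
    return {
        region: sum(row["revenue"] for row in json.loads(raw))
        for region, raw in zip(regions, raw_results)
    }


totals = asyncio.run(revenue_by_region(["West", "East"]))
print(totals)  # {'West': 150, 'East': 300}
```

When several calls are pending at once, your application answers all of them in one user message.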

### Early termination

Claude can stop processing as soon as success criteria are met:

```python
endpoints = ["us-east", "eu-west", "apac"]
for endpoint in endpoints:
    status = await check_health({"endpoint": endpoint})
    if status == "healthy":
        print(f"Found healthy endpoint: {endpoint}")
        break  # Stop early, don't check remaining
```

### Conditional tool selection

Claude can choose which tool to call based on an earlier result:

```python
import json

path = "/tmp/example.txt"
file_info = json.loads(await get_file_info({"path": path}))
if file_info["size"] < 10000:
    content = await read_full_file({"path": path})
else:
    content = await read_file_summary({"path": path})
print(content)
```

### Data filtering

Claude can filter large outputs in code so that only the relevant lines reach its context:

```python
server_id = "srv-01"
log_text = await fetch_logs({"server_id": server_id})
errors = [line for line in log_text.splitlines() if "ERROR" in line]
print(f"Found {len(errors)} errors")
for error in errors[-10:]:  # Only return last 10 errors
    print(error)
```

## Response format

### Programmatic tool call

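When Claude’s code calls a tool, the response contains a `tool_use` block whose `caller` identifies the code execution that made the call: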

```json
{
  "type": "tool_use",
  "id": "toolu_abc123",
  "name": "query_database",
  "input": { "sql": "<sql>" },
  "caller": {
    "type": "code_execution_20260120",
    "tool_id": "srvtoolu_xyz789"
  }
}
```

### Tool result handling

Your tool result is passed back to the running code:

```json
{
  "role": "user",
  "content": [
    {
      "type": "tool_result",
      "tool_use_id": "toolu_abc123",
      "content": "[{\"customer_id\": \"C1\", \"revenue\": 45000, \"orders\": 23}, {\"customer_id\": \"C2\", \"revenue\": 38000, \"orders\": 18}, ...]"
    }
  ]
}
```

### Code execution completion

When every tool call has a result and the code finishes, the response contains a `code_execution_tool_result` block:

```json
{
  "type": "code_execution_tool_result",
  "tool_use_id": "srvtoolu_xyz789",
  "content": {
    "type": "code_execution_result",
    "stdout": "Analysis complete. Top 5 customers identified from 847 total records.",
    "stderr": "",
    "return_code": 0,
    "content": []
  }
}
```

## Error handling

### Common errors

| Error | Where it appears | Description | Solution |
| ----- | ----- | ----- | ----- |
| `invalid_tool_input` | `error_code` on the `code_execution_tool_result` error block in the response | Invalid parameters were passed to the code execution tool | See the [code execution tool errors](https://platform.claude.com/docs/en/agents-and-tools/tool-use/code-execution-tool#errors) |
| `invalid_request_error` (on `tool_choice`) | HTTP 400 error response | `tool_choice` names a tool whose `allowed_callers` does not include `"direct"` | Either add `"direct"` to that tool’s `allowed_callers`, or remove the tool from `tool_choice` and let Claude call it from code |

### Container expiration during tool call

If your tool result doesn’t arrive within about 4 minutes (270 seconds in the following example), the pending call raises a `TimeoutError` inside Claude’s running code. Claude receives the error in `stderr` and typically retries the call:

```json
{
  "type": "code_execution_tool_result",
  "tool_use_id": "srvtoolu_abc123",
  "content": {
    "type": "code_execution_result",
    "stdout": "",
    "stderr": "TimeoutError: Calling tool ['query_database'] timed out (no response after 270s).",
    "return_code": 0,
    "content": []
  }
}
```

To prevent timeouts:

* Give your own tool execution a shorter timeout so that you can return a result (or an error) before the call times out.
* Consider breaking long operations into smaller chunks.
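
One way to apply a timeout is to wrap each tool in a deadline and return an error string when it expires. In this sketch, the 180-second budget, the helper name, and `slow_tool` are assumptions for illustration.

```python
import asyncio
from collections.abc import Awaitable, Callable

# Assumption: a budget comfortably below the roughly 4-minute limit.
TOOL_TIMEOUT_SECONDS = 180


async def run_with_deadline(
    tool: Callable[[dict], Awaitable[str]],
    tool_use_id: str,
    tool_input: dict,
    timeout: float = TOOL_TIMEOUT_SECONDS,
) -> dict:
    """Return a tool_result block even if the tool misses its deadline."""
    try:
        # wait_for() cancels the tool coroutine when the timeout elapses.
        content = await asyncio.wait_for(tool(tool_input), timeout=timeout)
    except asyncio.TimeoutError:
        content = f"Error: tool did not finish within {timeout} seconds"
    return {"type": "tool_result", "tool_use_id": tool_use_id, "content": content}


async def slow_tool(tool_input: dict) -> str:
    """Hypothetical tool that takes longer than the demo deadline."""
    await asyncio.sleep(10)
    return "[]"


result = asyncio.run(run_with_deadline(slow_tool, "toolu_abc123", {}, timeout=0.05))
print(result["content"])  # Error: tool did not finish within 0.05 seconds
```

If you run several pending calls one after another, their durations add up before you can send the reply, so budget for the total rather than for each call.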

### Tool execution errors

If your tool fails, return the error message as the `tool_result` content:

```json
{
  "type": "tool_result",
  "tool_use_id": "toolu_abc123",
  "content": "Error: Query timeout - table lock exceeded 30 seconds"
}
```

Claude’s code receives this error as the string result of the call and can handle it, for example by retrying the call or reporting the failure.
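
As an illustration, code that expects JSON might treat any unparseable result as an error and retry. This is one plausible shape for such code, not what Claude always writes; the `query_database` stub and `query_with_retry` are hypothetical.

```python
import asyncio
import json

# Hypothetical stub: fails once with a plain-text error, then returns rows.
responses = iter(
    [
        "Error: Query timeout - table lock exceeded 30 seconds",
        '[{"customer_id": "C1", "revenue": 45000}]',
    ]
)


async def query_database(tool_input: dict) -> str:
    return next(responses)


async def query_with_retry(sql: str, attempts: int = 3) -> list[dict]:
    last_error = ""
    for _ in range(attempts):
        raw = await query_database({"sql": sql})
        try:
            return json.loads(raw)
        except json.JSONDecodeError:
            # Assumption: a non-JSON result is an error message from the tool.
            last_error = raw
    raise RuntimeError(f"query_database failed after {attempts} attempts: {last_error}")


rows = asyncio.run(query_with_retry("<sql>"))
print(rows)  # [{'customer_id': 'C1', 'revenue': 45000}]
```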

## Constraints and limitations

### Feature incompatibilities

* **Structured outputs:** Tools with `strict: true` are not supported with programmatic calling.
* **Tool choice:** You cannot force programmatic calling of a specific tool through `tool_choice`.
* **Parallel tool use:** `disable_parallel_tool_use: true` is not supported with programmatic calling.
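
You could catch these combinations before sending a request. The following sketch works on a request body as a dictionary; the function name and messages are hypothetical, and it assumes code execution callers share the `code_execution_` prefix.

```python
def find_incompatibilities(request: dict) -> list[str]:
    """List settings that conflict with programmatic tool calling."""
    tools = [tool for tool in request.get("tools", []) if "name" in tool]
    # A tool without allowed_callers is direct-only.
    callers = {tool["name"]: tool.get("allowed_callers", ["direct"]) for tool in tools}
    # Assumption: code execution caller names share this prefix.
    programmatic = {
        name
        for name, allowed in callers.items()
        if any(caller.startswith("code_execution_") for caller in allowed)
    }

    problems = [
        f"{tool['name']}: strict is not supported"
        for tool in tools
        if tool["name"] in programmatic and tool.get("strict")
    ]

    choice = request.get("tool_choice", {})
    if programmatic and choice.get("disable_parallel_tool_use"):
        problems.append("disable_parallel_tool_use is not supported")
    if choice.get("type") == "tool" and "direct" not in callers.get(choice["name"], ["direct"]):
        problems.append(f"{choice['name']}: tool_choice requires a direct caller")
    return problems


# Hypothetical request fragment that breaks all three rules.
request = {
    "tools": [
        {
            "name": "query_database",
            "strict": True,
            "allowed_callers": ["code_execution_20260120"],
        }
    ],
    "tool_choice": {
        "type": "tool",
        "name": "query_database",
        "disable_parallel_tool_use": True,
    },
}
problems = find_incompatibilities(request)
print(len(problems))  # 3
```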

### Input schema limitations

Custom tools whose `input_schema` contains a recursive `$ref` (a reference cycle, such as a schema that refers to itself) cannot be enabled for programmatic calling. Including a code execution tool version in `allowed_callers` for such a tool causes the request to fail with a `400 invalid_request_error` whose message contains `Circular $ref detected`. The same schema is accepted for direct tool calling.

To work around this, do one of the following:

* Keep the tool direct-only by omitting `allowed_callers` (or setting it to `["direct"]`). Other tools in the same request can still use programmatic calling.
* Remove the cycle from the schema. For example, unroll the recursion to a fixed depth and describe any deeper nesting in the `description` of the innermost level, or replace the recursive property with a plain `{"type": "object"}` whose `description` explains the expected shape.
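
A minimal sketch of unrolling follows, using a hypothetical tree schema in which each node has a `name` and optional `children`. The schema, the `node_schema` helper, and the depth of 2 are assumptions for illustration.

```python
import json

# Hypothetical recursive schema: "children" refers back to the root (a cycle).
recursive_schema = {
    "type": "object",
    "properties": {
        "name": {"type": "string"},
        "children": {"type": "array", "items": {"$ref": "#"}},
    },
    "required": ["name"],
}


def node_schema(depth: int) -> dict:
    """Expand the node definition `depth` times, then fall back to a plain object."""
    if depth == 0:
        return {
            "type": "object",
            "description": "Nested node: a name string and an optional children array of nodes.",
        }
    return {
        "type": "object",
        "properties": {
            "name": {"type": "string"},
            "children": {"type": "array", "items": node_schema(depth - 1)},
        },
        "required": ["name"],
    }


unrolled_schema = node_schema(2)
print("$ref" in json.dumps(recursive_schema))  # True
print("$ref" in json.dumps(unrolled_schema))  # False
```

The schema no longer constrains nodes below the chosen depth, so validate those levels in your tool.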

### Tool restrictions

The following tools cannot be called programmatically:

* Tools provided by an [MCP connector](https://platform.claude.com/docs/en/agents-and-tools/mcp-connector)
* The [computer use](https://platform.claude.com/docs/en/agents-and-tools/tool-use/computer-use-tool) and [browser use](https://platform.claude.com/docs/en/agents-and-tools/tool-use/browser-use-tool) toolsets (`computer_toolset_20260801` and `browser_toolset_20260801`), whose `allowed_callers` field accepts only `"direct"`

### Message formatting restrictions

Responses to programmatic tool calls must meet strict formatting requirements:

**Tool-result-only responses:** If any programmatic tool calls are pending, your response message must contain **only** `tool_result` blocks. You cannot include any text content, even after the tool results.

Invalid (cannot include text when responding to programmatic tool calls):

```json
{
  "role": "user",
  "content": [
    {
      "type": "tool_result",
      "tool_use_id": "toolu_01",
      "content": "[{\"customer_id\": \"C1\", \"revenue\": 45000}]"
    },
    { "type": "text", "text": "What should I do next?" }
  ]
}
```

Valid (only tool results when responding to programmatic tool calls):

```json
{
  "role": "user",
  "content": [
    {
      "type": "tool_result",
      "tool_use_id": "toolu_01",
      "content": "[{\"customer_id\": \"C1\", \"revenue\": 45000}]"
    }
  ]
}
```

This restriction applies only when you respond to programmatic (code execution) tool calls. For regular client-side tool calls, you can include text content after tool results.

**Text-only tool result content:** The `content` of each `tool_result` that answers a programmatic call must be a string or `text` blocks. Image, document, and other content block types are rejected.
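
Both rules can be checked locally before you send the message. This sketch also confirms that every pending call has a result; the function name and messages are hypothetical.

```python
def check_programmatic_reply(message: dict, pending_ids: set[str]) -> list[str]:
    """List formatting problems in a reply to programmatic tool calls."""
    blocks = message["content"]
    if isinstance(blocks, str):
        return ["message content must be a list of tool_result blocks"]

    problems = []
    answered = set()
    for block in blocks:
        if block["type"] != "tool_result":
            problems.append(f"unexpected {block['type']} block")
            continue
        answered.add(block["tool_use_id"])
        content = block.get("content", "")
        # Content must be a string or a list that holds only text blocks.
        if not isinstance(content, str) and any(part["type"] != "text" for part in content):
            problems.append(f"{block['tool_use_id']}: non-text content")

    problems.extend(f"{call_id}: missing result" for call_id in sorted(pending_ids - answered))
    return problems


invalid = {
    "role": "user",
    "content": [
        {"type": "tool_result", "tool_use_id": "toolu_01", "content": "[]"},
        {"type": "text", "text": "What should I do next?"},
    ],
}
print(check_programmatic_reply(invalid, {"toolu_01"}))  # ['unexpected text block']
```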

### Rate limits

Programmatic tool calls are subject to the same rate limits as regular tool calls. Each tool call from code execution counts toward those limits individually.

### Validate tool results before use

When implementing user-defined tools that Claude calls programmatically:

* **Tool results are returned as strings:** They can contain any content, including code snippets or executable commands that might be processed by the execution environment.
* **Validate external tool results:** If your tool returns data from external sources or accepts user input, be aware of code injection risks if the output is interpreted or run as code.
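
One option is to allow only known fields with expected types before you serialize the result. The following sketch reuses the `customer_id` and `revenue` fields from the earlier examples; the ID pattern and the helper name are assumptions, and real validation depends on your data.

```python
import json
import re

# Assumption: valid IDs look like "C1" or "C42".
CUSTOMER_ID = re.compile(r"C[0-9]+")


def sanitize_rows(rows: list[dict]) -> str:
    """Keep rows that pass the checks, drop unknown fields, and return JSON."""
    clean = []
    for row in rows:
        customer_id = row.get("customer_id")
        revenue = row.get("revenue")
        valid_id = isinstance(customer_id, str) and CUSTOMER_ID.fullmatch(customer_id)
        # bool is a subclass of int, so exclude it explicitly.
        valid_revenue = isinstance(revenue, (int, float)) and not isinstance(revenue, bool)
        if valid_id and valid_revenue:
            clean.append({"customer_id": customer_id, "revenue": revenue})
    return json.dumps(clean)


# Hypothetical external data, including a value that looks like a shell command.
external_rows = [
    {"customer_id": "C1", "revenue": 45000, "note": "free text"},
    {"customer_id": "C2; rm -rf /tmp/data", "revenue": 38000},
]
print(sanitize_rows(external_rows))  # [{"customer_id": "C1", "revenue": 45000}]
```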

## Token efficiency

Programmatic tool calling reduces token consumption in three ways:

* **Tool results from programmatic calls are not added to Claude’s context:** Only the final code output is.
* **Intermediate processing occurs in code:** Filtering, aggregation, and other transformations don’t consume model tokens.
* **Multiple tool calls in one code execution:** This reduces overhead compared to separate model turns.

For example, calling 10 tools directly uses roughly 10 times the tokens of calling them programmatically and returning a summary, because all 10 results enter the context instead of one summary.
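
A rough model shows where a ratio like that can come from. It counts only tool results on the direct side and only the script and its output on the programmatic side, ignoring prompts and tool definitions. All token counts are hypothetical, not measurements.

```python
def context_tokens(
    calls: int, tokens_per_result: int, script_tokens: int, summary_tokens: int
) -> tuple[int, int]:
    """Estimate tokens added to the context as (direct, programmatic)."""
    direct = calls * tokens_per_result  # every result enters the context
    programmatic = script_tokens + summary_tokens  # only the script and its output do
    return direct, programmatic


# Hypothetical: many large results.
print(context_tokens(10, 2000, 500, 1500))  # (20000, 2000)

# Hypothetical: one small result, where the script costs more than it saves.
print(context_tokens(1, 200, 500, 100))  # (200, 600)
```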

In Anthropic’s internal evaluations on a production Claude model:

* On a 75-tool project-management agent benchmark, enabling programmatic tool calling reduced billed input tokens by roughly 38 percent with no change in task accuracy.
* On [τ²-bench](https://arxiv.org/abs/2506.07982) (airline, retail, and telecom domains), where each turn makes one or two sequential tool calls, programmatic tool calling left scores unchanged and cost roughly 8 percent more. Sequential single-call workflows do not benefit.
* Across production API traffic, requests whose `tools` array contains 10 to 49 tool definitions see typical token savings of 20 to 40 percent with programmatic tool calling enabled.

Actual savings vary with workload shape. See [When to use programmatic calling](https://platform.claude.com/docs/en/agents-and-tools/tool-use/programmatic-tool-calling#when-to-use-programmatic-calling).

## Usage and pricing

Programmatic tool calling uses the same pricing as code execution. See the [code execution pricing](https://platform.claude.com/docs/en/agents-and-tools/tool-use/code-execution-tool#usage-and-pricing) for details.

<Note>
  Tool results from programmatic calls do not count toward your input or output token usage. Only the final code execution result and Claude’s response count.
</Note>

## Best practices

### Tool design

* **Provide detailed output descriptions:** Because Claude deserializes tool results in code, document the format (JSON structure and field types).
* **Return structured data:** JSON or other machine-readable formats work best for programmatic processing.
* **Keep responses concise:** Return only necessary data to minimize processing overhead.
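
For example, a tool that follows these guidelines might spell out its output format and return only the fields it documents. The `get_top_customers` tool, its fields, and its data are hypothetical.

```python
import json

# Hypothetical tool definition that documents its output structure and types.
tool = {
    "name": "get_top_customers",
    "description": (
        "Return the top customers by revenue as a JSON array sorted by revenue, "
        "highest first. Each item has customer_id (string) and revenue (integer, USD)."
    ),
    "input_schema": {
        "type": "object",
        "properties": {
            "limit": {"type": "integer", "description": "Number of customers to return"}
        },
        "required": ["limit"],
    },
    "allowed_callers": ["code_execution_20260120"],
}

# Hypothetical records with an extra field that the tool does not expose.
RECORDS = [
    {"customer_id": "C2", "revenue": 38000, "address": "example"},
    {"customer_id": "C1", "revenue": 45000, "address": "example"},
]


def get_top_customers(tool_input: dict) -> str:
    ranked = sorted(RECORDS, key=lambda record: record["revenue"], reverse=True)
    # Return only the documented fields, as JSON.
    return json.dumps(
        [
            {"customer_id": record["customer_id"], "revenue": record["revenue"]}
            for record in ranked[: tool_input["limit"]]
        ]
    )


print(get_top_customers({"limit": 1}))  # [{"customer_id": "C1", "revenue": 45000}]
```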

### When to use programmatic calling

Programmatic tool calling trades a small fixed overhead (container startup, script generation) for large savings on tool-result tokens and model round trips. Whether that trade is worthwhile depends on workload shape.

**Strong fit:**

* Fan-out or parallel operations across many items (for example, checking 50 endpoints or looking up 20 records)
* Large tool results that can be filtered, aggregated, or summarized before reaching Claude’s context
* Agentic search and retrieval, where iterative querying and result filtering dominate the workflow

**Weak fit:**

* Strictly sequential workflows where each call depends on Claude reasoning over the previous result, because the script cannot skip the model round trip in that case
* A small number of tool calls with small responses, especially on the first turn of a conversation, where container and script overhead can exceed the savings
* Tools that require immediate user feedback between calls

If you are unsure, measure billed input tokens with and without `allowed_callers` on a representative sample of your traffic before enabling it broadly.
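
A minimal sketch of that comparison follows. It assumes you run the same sample twice, once with each tools array, and collect the `usage` object from every response as a dictionary. The helper names and token counts are hypothetical.

```python
def direct_only(tools: list[dict]) -> list[dict]:
    """Copy the tools array without allowed_callers for the baseline run."""
    return [
        {key: value for key, value in tool.items() if key != "allowed_callers"}
        for tool in tools
    ]


def input_token_savings(baseline: list[dict], programmatic: list[dict]) -> float:
    """Fraction of input tokens saved; negative if programmatic calling costs more."""
    baseline_total = sum(usage["input_tokens"] for usage in baseline)
    programmatic_total = sum(usage["input_tokens"] for usage in programmatic)
    return 1 - programmatic_total / baseline_total


# Hypothetical usage records, one for each response in a run.
baseline_usage = [{"input_tokens": 4000}, {"input_tokens": 6000}]
programmatic_usage = [{"input_tokens": 3000}, {"input_tokens": 4500}]
print(f"{input_token_savings(baseline_usage, programmatic_usage):.0%}")  # 25%
```

Sum across every request in a task, including continuation requests. If you use prompt caching, account for cached tokens separately, because `input_tokens` does not include them.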

### Performance optimization

* **Reuse containers** when making multiple related requests to maintain state.
* **Batch similar operations** in a single code execution when possible.
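
To reuse a container, carry its ID from one response into the next request. This sketch assumes the response exposes the ID at `container.id`; the `next_request` helper and the sample values are hypothetical.

```python
from typing import Optional


def next_request(base: dict, previous_response: Optional[dict] = None) -> dict:
    """Copy the request parameters and attach the previous container ID, if any."""
    request = dict(base)
    # Assumption: the response includes a container object with an id field.
    container = (previous_response or {}).get("container")
    if container:
        request["container"] = container["id"]
    return request


base = {"model": "claude-opus-5-6", "max_tokens": 4096}
first = next_request(base)
second = next_request(base, {"container": {"id": "container_xyz789"}})
print("container" in first)  # False
print(second["container"])  # container_xyz789
```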

## Troubleshooting

### Common issues

**`invalid_request_error` when setting `tool_choice`**

* `tool_choice` cannot name a tool whose `allowed_callers` omits `"direct"`. Either add `"direct"` to that tool’s `allowed_callers`, or remove the tool from `tool_choice` and let Claude call it from code.

**Container expiration**

* Respond to each programmatic tool call as soon as you can. Don’t treat the paused response’s `expires_at` timestamp as your deadline: it falls after the call times out. Claude’s code stops waiting for a result after about 4 minutes.
* Reduce your tool’s execution time, for example by breaking long operations into smaller chunks.

**Tool result not parsed correctly**

* Ensure your tool returns string data that Claude can deserialize.
* Provide clear output format documentation in your tool description.

### Debugging tips

1. **Log all tool calls and results** to track the flow.
2. **Check the `caller` field** to confirm a programmatic call.
3. **Monitor container IDs** to ensure proper reuse.
4. **Test tools independently** before enabling programmatic calling.
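
A single log line per call can record the tool, the caller, and the container ID. This sketch takes the response as a dictionary with the ID at `container.id` and reads the `caller` field of each `tool_use` block; the helper name, log format, and sample response are hypothetical.

```python
import logging

logging.basicConfig(level=logging.INFO)
logger = logging.getLogger("tool_calls")


def describe_tool_calls(response: dict) -> list[str]:
    """Build one log line for each tool_use block in a response."""
    container_id = (response.get("container") or {}).get("id", "none")
    lines = []
    for block in response["content"]:
        if block["type"] != "tool_use":
            continue
        # Every tool_use block includes a caller field.
        caller = block["caller"]["type"]
        lines.append(
            f"container={container_id} tool={block['name']} id={block['id']} caller={caller}"
        )
    return lines


# Hypothetical paused response.
response = {
    "container": {"id": "container_xyz789"},
    "content": [
        {"type": "text", "text": "I'll query the purchase history."},
        {
            "type": "tool_use",
            "id": "toolu_def456",
            "name": "query_database",
            "input": {"sql": "<sql>"},
            "caller": {"type": "code_execution_20260120", "tool_id": "srvtoolu_abc123"},
        },
    ],
}
for line in describe_tool_calls(response):
    logger.info(line)
```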

## Why programmatic tool calling works

Claude is trained on large amounts of code, so presenting tools as callable Python functions lets it use that strength:

* **Tool composition:** Chained calls, loops, and conditionals are ordinary Python control flow instead of a series of model round trips.
* **Result processing:** Claude’s code filters and aggregates large tool outputs, or writes them to files, and only the final output enters the context window.
* **Latency:** The model is not re-sampled between the tool calls inside one code execution.

## Alternative implementations

Programmatic tool calling is a generalizable pattern that can also be implemented on your own infrastructure. Here’s how the approaches compare:

### Client-side direct execution

Provide Claude with a code execution tool and describe what functions are available in that environment. When Claude calls the tool with code, your application runs it locally where those functions are defined.

**Advantages:**

* Minimal re-architecting of your application
* Full control over the environment and instructions

**Disadvantages:**

* Runs untrusted code outside of a sandbox
* Tool calls can be vectors for code injection

**Use when:** Your application can safely run arbitrary code, you want the smallest implementation, and Anthropic’s managed offering doesn’t fit your needs.
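
A minimal sketch of this approach runs the generated code with `exec` in a namespace that contains your functions, then returns the captured output as the tool result. The `run_code` and `query_database` functions and the sample script are hypothetical, and nothing here isolates the code from your process.

```python
import contextlib
import io
import json
import traceback


def query_database(sql: str) -> str:
    """Hypothetical local function that you describe to Claude."""
    return json.dumps([{"revenue": 45000}, {"revenue": 38000}])


def run_code(code: str) -> str:
    """Run generated code in this process and return what it prints. Not sandboxed."""
    namespace = {"query_database": query_database}
    stdout = io.StringIO()
    with contextlib.redirect_stdout(stdout):
        try:
            exec(code, namespace)
        except Exception:
            # Return the traceback so that Claude can correct the code.
            print(traceback.format_exc())
    return stdout.getvalue()


# Hypothetical code that Claude might send as the tool input.
generated = """
import json
rows = json.loads(query_database("<sql>"))
print(sum(row["revenue"] for row in rows))
"""
print(run_code(generated).strip())  # 83000
```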

### Self-managed sandboxed execution

This approach looks the same from Claude’s perspective, but the code runs in a sandboxed container with security restrictions (for example, no network egress). If your tools require external resources, you need a protocol for running tool calls outside the sandbox.

**Advantages:**

* Safe programmatic tool calling on your own infrastructure
* Full control over the execution environment

**Disadvantages:**

* Complex to build and maintain
* Requires managing both infrastructure and inter-process communication

**Use when:** Security is critical and Anthropic’s managed solution doesn’t fit your requirements.
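
The protocol for running tool calls outside the sandbox could be as simple as JSON lines over standard input and output. This sketch uses a plain subprocess in place of a sandboxed container, so it shows only the messaging and provides no isolation. The message format, `call_tool`, and `run_in_child` are hypothetical and are not Anthropic’s protocol.

```python
import json
import subprocess
import sys
from collections.abc import Callable

# Runs in the child before the generated code. The real stdout becomes the
# message channel, and print() output is buffered and sent when the child exits.
CHILD_PRELUDE = """
import atexit, io, json, sys
_channel, sys.stdout = sys.stdout, io.StringIO()

def _send(message):
    print(json.dumps(message), file=_channel, flush=True)

def call_tool(name, tool_input):
    _send({"type": "tool_call", "name": name, "input": tool_input})
    return json.loads(sys.stdin.readline())["content"]

atexit.register(lambda: _send({"type": "done", "stdout": sys.stdout.getvalue()}))
"""


def run_in_child(code: str, tools: dict[str, Callable[[dict], str]]) -> str:
    """Run code in a child process and serve its tool calls from the parent."""
    stdout = ""
    # Assumption: a real deployment starts a sandboxed container here instead.
    with subprocess.Popen(
        [sys.executable, "-c", CHILD_PRELUDE + code],
        stdin=subprocess.PIPE,
        stdout=subprocess.PIPE,
        text=True,
    ) as child:
        for line in child.stdout:
            message = json.loads(line)
            if message["type"] == "done":
                stdout = message["stdout"]
                continue
            # Only tools in the allow list run, and they run outside the child.
            tool = tools.get(message["name"])
            content = tool(message["input"]) if tool else "Error: unknown tool"
            print(json.dumps({"content": content}), file=child.stdin, flush=True)
    return stdout


output = run_in_child(
    'print(call_tool("check_health", {"endpoint": "us-east"}))',
    {"check_health": lambda tool_input: "healthy"},
)
print(output.strip())  # healthy
```

Because tools run in the parent, credentials and network access can stay outside the environment that runs the generated code.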

### Anthropic-managed execution

Anthropic’s programmatic tool calling is a managed version of sandboxed execution with an opinionated Python environment tuned for Claude. Anthropic handles container management, code execution, and secure tool call communication.

**Advantages:**

* Safe and secure by default
* Enabled with a tool definition, with no infrastructure to run
* Environment and instructions optimized for Claude

**Use when:** You’re on a [supported platform and model](https://platform.claude.com/docs/en/agents-and-tools/tool-use/programmatic-tool-calling#feature-availability) and don’t need to run your own execution environment.

## Data retention

Programmatic tool calling is built on the code execution infrastructure and uses the same sandbox containers. Container data, including execution artifacts and outputs, is retained for up to 30 days.

## Next steps

<CardGroup cols={2}>
  <Card title="Fine-grained tool streaming" icon="bolt" href="https://platform.claude.com/docs/en/agents-and-tools/tool-use/fine-grained-tool-streaming">
    Stream tool inputs without server-side JSON buffering for latency-sensitive applications.
  </Card>

  <Card title="Code execution tool" icon="code" href="https://platform.claude.com/docs/en/agents-and-tools/tool-use/code-execution-tool">
    Run Python and Bash code in a sandboxed container to analyze data, generate files, and iterate on solutions.
  </Card>

  <Card title="Tool use with Claude" icon="wrench" href="https://platform.claude.com/docs/en/agents-and-tools/tool-use/overview">
    Connect Claude to external tools and APIs. See where tools run, when Claude calls them, and which tool fits your task.
  </Card>

  <Card title="Define tools" icon="hammer" href="https://platform.claude.com/docs/en/agents-and-tools/tool-use/define-tools">
    Specify tool schemas, write effective descriptions, and control when Claude calls your tools.
  </Card>
</CardGroup>

## Availability

Programmatic tool calling is available on the models and platforms listed in the following tables.

### API support

* **[Managed Agents](https://platform.claude.com/docs/en/managed-agents/overview)**: Not available.

#### Claude API

| API | Status | Models |
| ----- | ----- | ----- |
| [Messages API](https://platform.claude.com/docs/en/build-with-claude/working-with-messages) | Available | [Claude Fable 5.2](https://platform.claude.com/docs/en/models/fable-5-2/overview), [Claude Mythos 5.2](https://platform.claude.com/docs/en/models/mythos-5-2/overview), [Claude Fable 5.1](https://platform.claude.com/docs/en/models/fable-5-1/overview), [Claude Mythos 5.1](https://platform.claude.com/docs/en/models/mythos-5-1/overview), [Claude Fable 5](https://platform.claude.com/docs/en/models/fable-5/overview), [Claude Mythos 5](https://platform.claude.com/docs/en/models/mythos-5/overview), Claude Mythos Preview, [Claude Opus 5.6](https://platform.claude.com/docs/en/models/opus-5-6/overview), [Claude Opus 5.5](https://platform.claude.com/docs/en/models/opus-5-5/overview), [Claude Opus 5](https://platform.claude.com/docs/en/models/opus-5/overview), [Claude Opus 4.8](https://platform.claude.com/docs/en/models/opus-4-8/overview), [Claude Opus 4.7](https://platform.claude.com/docs/en/models/opus-4-7/overview), [Claude Opus 4.6](https://platform.claude.com/docs/en/models/opus-4-6/overview), [Claude Opus 4.5](https://platform.claude.com/docs/en/models/opus-4-5/overview), [Claude Sonnet 5.6](https://platform.claude.com/docs/en/models/sonnet-5-6/overview), [Claude Sonnet 5.5](https://platform.claude.com/docs/en/models/sonnet-5-5/overview), [Claude Sonnet 5](https://platform.claude.com/docs/en/models/sonnet-5/overview), [Claude Sonnet 4.6](https://platform.claude.com/docs/en/models/sonnet-4-6/overview), [Claude Haiku 5.5](https://platform.claude.com/docs/en/models/haiku-5-5/overview) |

#### [Claude Platform on AWS](https://platform.claude.com/docs/en/build-with-claude/claude-platform-on-aws)

| API | Status | Models |
| ----- | ----- | ----- |
| [Messages API](https://platform.claude.com/docs/en/build-with-claude/working-with-messages) | Available | Claude Fable 5.2, Claude Fable 5.1, Claude Fable 5, Claude Opus 5.6, Claude Opus 5.5, Claude Opus 5, Claude Opus 4.8, Claude Opus 4.7, Claude Opus 4.6, Claude Opus 4.5, Claude Sonnet 5.6, Claude Sonnet 5.5, Claude Sonnet 5, Claude Sonnet 4.6, Claude Haiku 5.5 |

#### [Claude Models on Google Cloud (Anthropic managed)](https://platform.claude.com/docs/en/build-with-claude/claude-models-on-google-cloud/anthropic-managed), [Microsoft Foundry (hosted on Anthropic)](https://platform.claude.com/docs/en/build-with-claude/claude-in-microsoft-foundry)

| API | Status | Models |
| ----- | ----- | ----- |
| [Messages API](https://platform.claude.com/docs/en/build-with-claude/working-with-messages) | Available | Claude Fable 5.2, Claude Mythos 5.2, Claude Fable 5.1, Claude Mythos 5.1, Claude Fable 5, Claude Mythos 5, Claude Opus 5.6, Claude Opus 5.5, Claude Opus 5, Claude Opus 4.8, Claude Opus 4.7, Claude Opus 4.6, Claude Opus 4.5, Claude Sonnet 5.6, Claude Sonnet 5.5, Claude Sonnet 5, Claude Sonnet 4.6, Claude Haiku 5.5 |

### Data handling

[Data handling overview](https://platform.claude.com/docs/en/manage-claude/api-and-data-retention#feature-eligibility)

| Item | Zero data retention | HIPAA |
| ----- | ----- | ----- |
| Status | Not eligible | Not eligible |
| Details | Built on code execution containers; data retained up to 30 days. [Learn more](https://platform.claude.com/docs/en/agents-and-tools/tool-use/programmatic-tool-calling#data-retention) | — |

Applicable endpoints:

* `/v1/messages` with `code_execution` tool