---
title: Tool combinations
url: https://platform.claude.com/docs/en/agents-and-tools/tool-use/tool-combinations
description: Common Anthropic tool pairings for research agents, coding agents, and long-running agents.
---

Anthropic-provided tools are designed to work together. Common agent patterns pair tools that cover complementary stages of a workflow: one tool gathers or discovers, another processes or acts. The following combinations are starting points, not prescriptions. Mix them to fit your task.

Each snippet shows only the `tools` array. See [Handle tool calls](https://platform.claude.com/docs/en/agents-and-tools/tool-use/handle-tool-calls) for the full request shape.
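
As a minimal sketch of where that array sits, the following wraps one in a Messages API request body. The `build_request` helper, the `YOUR_MODEL_ID` placeholder, and the `max_tokens` value are assumptions for illustration. Some tools may also need extra headers or settings, so check each tool's page.

```python
import json


def build_request(tools: list[dict], prompt: str) -> dict:
    """Hypothetical helper: wrap a tools array in a minimal request body."""
    return {
        "model": "YOUR_MODEL_ID",  # Placeholder: use a model that supports these tools
        "max_tokens": 1024,  # Assumed value: size it for your task
        "tools": tools,
        "messages": [{"role": "user", "content": prompt}],
    }


request = build_request(
    [
        {"type": "web_search_20260209", "name": "web_search"},
        {"type": "code_execution_20260521", "name": "code_execution"},
    ],
    "Compare this quarter's earnings across the top five cloud providers.",
)
print(json.dumps(request, indent=2))
```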

## Research agent: web\_search + code\_execution

Search finds sources; code execution analyzes and synthesizes. Claude searches for data, then writes Python to process, tabulate, or visualize it. This pairing is a good fit for questions that require both up-to-date information and nontrivial computation over that information, such as “compare this quarter’s earnings across the top five cloud providers.”

```json
{
  "tools": [
    { "type": "web_search_20260209", "name": "web_search" },
    { "type": "code_execution_20260521", "name": "code_execution" }
  ]
}
```

A typical flow is to search, run code, and then search again if the first pass surfaced a gap. Code execution runs server-side, so there’s no client-side sandbox to manage.
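
One way to observe that flow is to list the server tool calls in a response. This sketch assumes they appear as `server_tool_use` content blocks with a `name` field. The `tool_phases` helper and the sample content are hypothetical, and the names reported for code execution may differ by tool version.

```python
from itertools import groupby


def tool_phases(content: list[dict]) -> list[str]:
    """Hypothetical helper: server tool names in call order, consecutive repeats merged."""
    names = [block["name"] for block in content if block["type"] == "server_tool_use"]
    return [name for name, _ in groupby(names)]


# Hypothetical, simplified response content (ids, inputs, and result blocks omitted).
sample_content = [
    {"type": "server_tool_use", "name": "web_search"},
    {"type": "server_tool_use", "name": "web_search"},
    {"type": "text", "text": "Tabulating the figures."},
    {"type": "server_tool_use", "name": "code_execution"},
    {"type": "server_tool_use", "name": "web_search"},
    {"type": "text", "text": "Here is the comparison."},
]

print(tool_phases(sample_content))  # ['web_search', 'code_execution', 'web_search']
```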

## Coding agent: text\_editor + bash

The text editor reads and modifies files; bash runs tests and build commands. This is the canonical software-development loop: inspect the code, make an edit, run the tests, repeat. Both tools are client-executed, so your application controls which files and commands are accessible.

```json
{
  "tools": [
    { "type": "text_editor_20250728", "name": "str_replace_based_edit_tool" },
    { "type": "bash_20250124", "name": "bash" }
  ]
}
```

If the agent operates on untrusted code, restrict these tools to a constrained working directory and a command allowlist. See [Text editor tool](https://platform.claude.com/docs/en/agents-and-tools/tool-use/text-editor-tool) and [Bash tool](https://platform.claude.com/docs/en/agents-and-tools/tool-use/bash-tool) for the execution contracts.
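
The following is a minimal sketch of those two checks, run by your application before it executes a tool call. The function names, the `/srv/project` directory, the allowlist, and the set of rejected shell characters are all assumptions; adapt them to your project.

```python
import shlex
from pathlib import Path

ALLOWED_COMMANDS = {"ls", "pytest", "make"}  # Assumed allowlist
SHELL_CHARS = set(";&|<>`$()\n")  # Assumed: characters used to chain, redirect, or substitute


def is_path_allowed(workdir: Path, requested: str) -> bool:
    """Hypothetical check: True if the path resolves to a location inside workdir."""
    root = workdir.resolve()
    # resolve() collapses ".." segments and follows symlinks before the comparison.
    return (root / requested).resolve().is_relative_to(root)


def is_command_allowed(command: str) -> bool:
    """Hypothetical check: True for a single allowlisted program with no shell operators."""
    if SHELL_CHARS & set(command):
        return False
    try:
        argv = shlex.split(command)
    except ValueError:  # For example, unbalanced quotes
        return False
    return bool(argv) and argv[0] in ALLOWED_COMMANDS


workdir = Path("/srv/project")  # Hypothetical working directory
print(is_path_allowed(workdir, "src/app.py"))  # True
print(is_path_allowed(workdir, "../../etc/passwd"))  # False
print(is_command_allowed("pytest -q"))  # True
print(is_command_allowed("pytest; rm -rf ."))  # False
```

Allowlisted programs such as `pytest` and `make` still run code from the repository, so treat these checks as one layer alongside process or container isolation.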

## Cite-then-fetch: web\_search + web\_fetch

Search surfaces candidate URLs; fetch retrieves full page content for the relevant ones. Searching first avoids fetching every page upfront: Claude runs a search, inspects the snippets, picks the two or three results that look most relevant, and fetches only those.

```json
{
  "tools": [
    { "type": "web_search_20260209", "name": "web_search" },
    { "type": "web_fetch_20260209", "name": "web_fetch" }
  ]
}
```

This pairing is useful when the answer lives in long-form content (documentation pages, articles, specifications) that a search snippet can’t fully capture. Fetch pulls the complete page so Claude can cite specific passages.
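
To keep the number of fetches small and ask for passage-level citations, you can add options to each entry. This sketch assumes these tool versions accept `max_uses` and that web fetch accepts a `citations` setting; confirm both on the tool pages. The helper name and the limits are illustrative.

```python
import json


def search_and_fetch_tools(max_searches: int, max_fetches: int) -> list[dict]:
    """Hypothetical helper: build the pairing with per-request usage caps."""
    return [
        {
            "type": "web_search_20260209",
            "name": "web_search",
            "max_uses": max_searches,  # Assumed option: caps searches per request
        },
        {
            "type": "web_fetch_20260209",
            "name": "web_fetch",
            "max_uses": max_fetches,  # Assumed option: caps fetches per request
            "citations": {"enabled": True},  # Assumed option: cite fetched passages
        },
    ]


tools = search_and_fetch_tools(max_searches=2, max_fetches=3)
print(json.dumps({"tools": tools}, indent=2))
```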

## Long-running agent: memory + any other tools

Memory persists state across conversations; the other tools do the work. Add memory to any agent that needs to remember prior sessions, such as a support agent that recalls a customer’s earlier issues or a project assistant that tracks decisions made last week.

```json
{
  "tools": [{ "type": "memory_20250818", "name": "memory" }]
}
```

Add your other tools alongside `memory` in the same array.
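
For example, a coding agent that remembers prior sessions could combine the arrays as in this sketch. The `with_memory` helper is hypothetical; the type strings and names are the ones used on this page.

```python
MEMORY_TOOL = {"type": "memory_20250818", "name": "memory"}


def with_memory(tools: list[dict]) -> list[dict]:
    """Hypothetical helper: return a new array that includes memory exactly once."""
    # .get() because toolset entries have no "name" field.
    if any(tool.get("name") == "memory" for tool in tools):
        return list(tools)
    return [*tools, MEMORY_TOOL]


coding_tools = [
    {"type": "text_editor_20250728", "name": "str_replace_based_edit_tool"},
    {"type": "bash_20250124", "name": "bash"},
]
tools = with_memory(coding_tools)
print([tool["name"] for tool in tools])
# ['str_replace_based_edit_tool', 'bash', 'memory']
```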

Memory is orthogonal to your other tools. It doesn’t change how they behave; it gives Claude a place to write down and later retrieve facts that would otherwise be lost when the context window resets. See [Memory tool](https://platform.claude.com/docs/en/agents-and-tools/tool-use/memory-tool) for the storage model.
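
The write-then-retrieve cycle can be sketched with a file-backed handler. This assumes your application executes memory commands, that paths start with `/memories`, and that `create` and `view` take the fields shown. The `MemoryStore` class, the sample note, and the simplified return strings are hypothetical, and the other commands are omitted.

```python
import tempfile
from pathlib import Path

PREFIX = "/memories"  # Assumed virtual root for memory paths


class MemoryStore:
    """Hypothetical handler that maps /memories paths onto a local directory."""

    def __init__(self, root: Path):
        self.root = root.resolve()

    def _resolve(self, path: str) -> Path:
        if path != PREFIX and not path.startswith(PREFIX + "/"):
            raise ValueError(f"path must start with {PREFIX}")
        target = (self.root / path[len(PREFIX):].lstrip("/")).resolve()
        if not target.is_relative_to(self.root):  # Block ".." traversal
            raise ValueError("path escapes the memory directory")
        return target

    def handle(self, tool_input: dict) -> str:
        target = self._resolve(tool_input["path"])
        if tool_input["command"] == "create":
            target.parent.mkdir(parents=True, exist_ok=True)
            target.write_text(tool_input["file_text"], encoding="utf-8")
            return f"Created {tool_input['path']}"
        if tool_input["command"] == "view":
            if target.is_dir():
                return "\n".join(sorted(entry.name for entry in target.iterdir()))
            return target.read_text(encoding="utf-8")
        raise ValueError(f"unsupported command: {tool_input['command']}")


storage = Path(tempfile.mkdtemp())  # Use durable storage in a real deployment

# First conversation: record a decision.
MemoryStore(storage).handle(
    {"command": "create", "path": "/memories/decisions.md", "file_text": "Use Postgres."}
)

# Later conversation: a new handler over the same directory reads it back.
recalled = MemoryStore(storage).handle({"command": "view", "path": "/memories/decisions.md"})
print(recalled)  # Use Postgres.
```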

## All-in-one: computer\_use

The computer use tool covers most of what the other tools do by operating a full desktop. Claude receives screenshots and issues mouse and keyboard actions, so it can drive any application a person can operate on screen. Use it when the task requires GUI interaction that more specific tools can’t reach: legacy software without an API, visual verification steps, or workflows that span multiple desktop apps.

```json
{
  "tools": [{ "type": "computer_toolset_20260801" }]
}
```

The toolset entry takes no `name` or display dimensions: coordinates are expressed in the pixel space of the screenshots you return, and you can turn individual actions off through the entry’s `configs` field.
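
Because coordinates refer to the screenshot, an application that downscales screenshots before returning them has to map coordinates back to the real display. A minimal sketch, assuming the screenshot is a resized copy of the whole screen; the `to_screen` helper and both resolutions are hypothetical.

```python
def to_screen(
    x: int,
    y: int,
    screenshot_size: tuple[int, int],
    screen_size: tuple[int, int],
) -> tuple[int, int]:
    """Hypothetical helper: convert screenshot pixels to display pixels."""
    shot_w, shot_h = screenshot_size
    screen_w, screen_h = screen_size
    # Scale each axis by the ratio of display size to screenshot size.
    return round(x * screen_w / shot_w), round(y * screen_h / shot_h)


# Assumed sizes: a 2560x1440 display downscaled to a 1280x720 screenshot.
print(to_screen(300, 200, (1280, 720), (2560, 1440)))  # (600, 400)
```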

Computer use is the most general option and also the slowest, because Claude typically needs a fresh screenshot after each batch of actions. Prefer narrower tools when they cover your use case, and reach for computer use when nothing else fits. If the task stays inside a web browser, use the browser agent pattern in the next section. See [Computer use tool](https://platform.claude.com/docs/en/agents-and-tools/tool-use/computer-use-tool) for the sandbox setup.

## Browser agent: browser\_use

When the whole task stays inside webpages (filling forms, reading page content, working across tabs), the browser use tool is a closer fit than computer use. Your application drives a browser it controls and returns screenshots or page state. Claude calls page-aware member tools such as `read_page`, `find`, `form_input`, and `get_page_text` alongside clicks and typing, so it can act on element references as well as pixel coordinates.

```json
{
  "tools": [{ "type": "browser_toolset_20260801" }]
}
```

Like the computer use toolset, the entry takes no `name`, and you turn individual member tools off through its `configs` field. See [Browser use tool](https://platform.claude.com/docs/en/agents-and-tools/tool-use/browser-use-tool) for the execution contract.
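
On the client side, one possible design is a dispatch table keyed by member tool name. This sketch assumes each call arrives as a `tool_use` block whose `name` is the member tool. The in-memory page and the result text are hypothetical stand-ins for a real browser driver and the documented contract.

```python
# Hypothetical page state standing in for a real browser session.
PAGE = {
    "text": "Sign up for updates",
}


def get_page_text(tool_input: dict) -> str:
    return PAGE["text"]


HANDLERS = {"get_page_text": get_page_text}


def run_member_tool(block: dict) -> dict:
    """Hypothetical dispatcher: turn a tool_use block into a tool_result block."""
    result = {"type": "tool_result", "tool_use_id": block["id"]}
    handler = HANDLERS.get(block["name"])
    if handler is None:
        # Report unimplemented member tools as errors instead of crashing the loop.
        return {**result, "content": f"Unsupported tool: {block['name']}", "is_error": True}
    return {**result, "content": handler(block["input"])}


call = {"type": "tool_use", "id": "call_1", "name": "get_page_text", "input": {}}
print(run_member_tool(call)["content"])  # Sign up for updates
```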

## Next steps

<CardGroup cols={2}>
  <Card title="Tool reference" icon="book" href="https://platform.claude.com/docs/en/agents-and-tools/tool-use/tool-reference">
    Full catalog of Anthropic-provided tools with type strings and parameters.
  </Card>

  <Card title="Tool use overview" icon="map" href="https://platform.claude.com/docs/en/agents-and-tools/tool-use/overview">
    How tool use works and when to use Anthropic tools versus defining your own.
  </Card>
</CardGroup>