---
title: Tool reference
url: https://platform.claude.com/docs/en/agents-and-tools/tool-use/tool-reference
description: Directory of Anthropic-provided server tools, client tools, and client toolsets, plus reference for optional tool definition properties.
---

This page is a reference for the tools Anthropic provides and the optional properties you can set on any tool definition. For a conceptual introduction to tool use, see [Tool use with Claude](https://platform.claude.com/docs/en/agents-and-tools/tool-use/overview). For guidance on implementing tool use in your application, see [Define tools](https://platform.claude.com/docs/en/agents-and-tools/tool-use/define-tools).

## Anthropic-provided tools

Anthropic provides two kinds of tools: **server tools** that run on Anthropic’s infrastructure, and **client tools** where Anthropic defines the schema but your application handles execution. Both kinds appear in your request’s `tools` array alongside any user-defined tools.

| Tool | `type` | Execution | [Beta header](https://platform.claude.com/docs/en/api/beta-headers) |
| ----- | ----- | ----- | ----- |
| [Web search tool](https://platform.claude.com/docs/en/agents-and-tools/tool-use/web-search-tool) | `web_search_20260318`<br />`web_search_20260209`<br />`web_search_20250305` | Server | None |
| [Web fetch tool](https://platform.claude.com/docs/en/agents-and-tools/tool-use/web-fetch-tool) | `web_fetch_20260318`<br />`web_fetch_20260309`<br />`web_fetch_20260209`<br />`web_fetch_20250910` | Server | None |
| [Code execution tool](https://platform.claude.com/docs/en/agents-and-tools/tool-use/code-execution-tool) | `code_execution_20260521`<br />`code_execution_20260120`<br />`code_execution_20250825` | Server | None |
| [Advisor tool](https://platform.claude.com/docs/en/agents-and-tools/tool-use/advisor-tool) | `advisor_20260301` | Server | `advisor-tool-2026-03-01` |
| [Tool search tool](https://platform.claude.com/docs/en/agents-and-tools/tool-use/tool-search-tool) | `tool_search_tool_regex_20251119`<br />`tool_search_tool_bm25_20251119` | Server | None |
| [MCP connector](https://platform.claude.com/docs/en/agents-and-tools/mcp-connector) | `mcp_toolset` | Server | One that [your platform accepts](https://platform.claude.com/docs/en/agents-and-tools/mcp-connector#feature-availability):<br />`mcp-client-2026-11-21`<br />`mcp-client-2026-09-15`<br />`mcp-client-2025-11-20` |
| [Memory tool](https://platform.claude.com/docs/en/agents-and-tools/tool-use/memory-tool) | `memory_20250818` | Client | None |
| [Bash tool](https://platform.claude.com/docs/en/agents-and-tools/tool-use/bash-tool) | `bash_20250124` | Client | None |
| [Text editor tool](https://platform.claude.com/docs/en/agents-and-tools/tool-use/text-editor-tool) | `text_editor_20250728`<br />`text_editor_20250124` | Client | None |
| [Computer use tool](https://platform.claude.com/docs/en/agents-and-tools/tool-use/computer-use-tool) | `computer_toolset_20260801`<br />`computer_20251124`<br />`computer_20250124` | Client | None<br />`computer-use-2025-11-24`<br />`computer-use-2025-01-24` |
| [Browser use tool](https://platform.claude.com/docs/en/agents-and-tools/tool-use/browser-use-tool) | `browser_toolset_20260801` | Client | None |
| [Wait tool](https://platform.claude.com/docs/en/agents-and-tools/tool-use/make-tool-calls-async#declare-the-wait-tool) | `wait_20261101` | Client | None |

For model compatibility, see each tool’s page. Supported models vary by tool and by tool version. To check from your code whether a model accepts web search or code execution, see [Using the Models API](https://platform.claude.com/docs/en/models/overview#using-the-models-api).

The wait tool is part of [async tools](https://platform.claude.com/docs/en/agents-and-tools/tool-use/async-tools). That page lists its models, and [Make tool calls async](https://platform.claude.com/docs/en/agents-and-tools/tool-use/make-tool-calls-async) covers its use.
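
The following minimal sketch shows a `tools` array that mixes a server tool, a client tool, and a user-defined tool, then works out which calls your application has to run. The `name` values for the Anthropic-provided tools are assumptions (confirm them on each tool’s page), and `get_order_status` and `runs_on_server` are hypothetical.

```python
tools = [
    # Server tool. Assumption: "web_search" is the name this tool expects.
    {"type": "web_search_20260318", "name": "web_search"},
    # Client tool. Assumption: "bash" is the name this tool expects.
    {"type": "bash_20250124", "name": "bash"},
    # Hypothetical user-defined tool: you supply the schema and run the call.
    {
        "name": "get_order_status",
        "description": "Look up the status of an order by ID.",
        "input_schema": {
            "type": "object",
            "properties": {"order_id": {"type": "string"}},
            "required": ["order_id"],
        },
    },
]

# Prefixes of the `type` values marked "Server" in the table.
SERVER_TYPE_PREFIXES = (
    "web_search_",
    "web_fetch_",
    "code_execution_",
    "advisor_",
    "tool_search_tool_",
    "mcp_toolset",
)


def runs_on_server(tool):
    """Hypothetical helper: True if Anthropic's infrastructure runs the tool."""
    return tool.get("type", "").startswith(SERVER_TYPE_PREFIXES)


# Names of the tools your application must execute itself.
client_side = [tool["name"] for tool in tools if not runs_on_server(tool)]
print(client_side)  # ['bash', 'get_order_status']
```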

<Note>
  The tool search `type` values also accept undated aliases: `tool_search_tool_regex` and `tool_search_tool_bm25`. These resolve to the latest dated version.
</Note>

### Tool versioning

Most Anthropic-provided tools carry a `_YYYYMMDD` suffix in the `type` string. A new version is released when the tool’s behavior, schema, or model support changes. Older versions remain available so that existing integrations continue to work.

When a tool has multiple active versions, the relationship between them varies:

* **Capability-keyed:** Both the new and old versions are current; which one you use depends on whether you need the new capability.
  * `web_search_20260209` and `web_fetch_20260209` add dynamic content filtering over their predecessors.
  * `web_fetch_20260309` adds a cache-bypass option.
  * `web_search_20260318` and `web_fetch_20260318` add response-inclusion control.
  * `code_execution_20260120` adds [programmatic tool calling](https://platform.claude.com/docs/en/agents-and-tools/tool-use/programmatic-tool-calling) from within the sandbox.
  * `code_execution_20260521` discloses the per-cell time limit in the tool description.
* **Model-keyed:** `text_editor_20250728` is for Claude 4 and later models and `text_editor_20250124` is for earlier models. The version you use depends on the model you target.
* **Variant, not version:** `tool_search_tool_regex_20251119` and `tool_search_tool_bm25_20251119` are two search algorithms released together. Neither supersedes the other.
* **Legacy:** `code_execution_20250522` supports only Python. `code_execution_20250825` adds Bash and file operations.
* **Successor:** `computer_toolset_20260801` is the stable successor to the beta `computer_20251124` and `computer_20250124` versions, which are available on the models listed for them under [Earlier tool versions](https://platform.claude.com/docs/en/agents-and-tools/tool-use/computer-use-tool#earlier-tool-versions). `browser_toolset_20260801` is the first version of the browser use tool. Both are [client toolsets](https://platform.claude.com/docs/en/agents-and-tools/tool-use/tool-reference#client-toolsets).

The `mcp_toolset` type is not date-versioned; versioning is carried in the `anthropic-beta` header instead.
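
If you log or audit which tool versions your requests use, you can split a `type` string at its `_YYYYMMDD` suffix. This is a minimal sketch; `split_tool_type` is a hypothetical helper, not part of any SDK.

```python
import re
from datetime import date, datetime
from typing import Optional, Tuple

# Matches a `type` string that ends in an eight-digit date suffix.
VERSIONED = re.compile(r"^(?P<family>.+)_(?P<stamp>\d{8})$")


def split_tool_type(tool_type: str) -> Tuple[str, Optional[date]]:
    """Hypothetical helper: return (family, version date), with None if undated."""
    match = VERSIONED.match(tool_type)
    if match is None:
        # Undated types, such as mcp_toolset or the tool search aliases.
        return tool_type, None
    version = datetime.strptime(match["stamp"], "%Y%m%d").date()
    return match["family"], version


print(split_tool_type("web_fetch_20260309"))  # ('web_fetch', datetime.date(2026, 3, 9))
print(split_tool_type("mcp_toolset"))  # ('mcp_toolset', None)
```

The date alone doesn’t tell you which version to send: for a model-keyed tool such as the text editor, the right version depends on the model you target.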

### Client toolsets

The [computer use tool](https://platform.claude.com/docs/en/agents-and-tools/tool-use/computer-use-tool) and [browser use tool](https://platform.claude.com/docs/en/agents-and-tools/tool-use/browser-use-tool) are Anthropic-defined client toolsets. One entry in `tools` declares a fixed set of member tools: Anthropic defines their names, descriptions, and input schemas, and your application runs every call. The entry takes no `name`, because the dated `type` fixes the member names. The optional fields are `configs`, `cache_control`, and `allowed_callers` (which accepts only `["direct"]`).

Client toolsets are Messages API tools. They aren’t currently available as agent tools in [Claude Managed Agents](https://platform.claude.com/docs/en/managed-agents/tools), which provides its own built-in agent toolset, MCP toolsets, and custom tools.

```json
{
  "type": "browser_toolset_20260801",
  "configs": {
    "javascript_exec": { "enabled": true }
  },
  "cache_control": { "type": "ephemeral" }
}
```

`configs` adjusts individual members:

* Keys are member names, and each value accepts only `enabled` and `defer_loading`.
* A member you omit keeps its defaults. An absent value, `{}`, and a restated default are equivalent.
* An unknown member name or any other field in a member’s value is rejected, as is a `configs` that disables every member (omit the entry instead).
* A disabled member is removed from the tools Claude receives. If Claude still names it, return an error `tool_result`.
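
These rules can be mirrored on the client to catch a bad `configs` before you send it. In this sketch, the two-member table and its default values are placeholders (each tool’s page has the real member list and defaults), and `enabled_members` is a hypothetical helper.

```python
# The only fields a member's value may contain.
ALLOWED_FIELDS = {"enabled", "defer_loading"}

# Placeholder: not the full member list, and the defaults are assumptions.
ENABLED_BY_DEFAULT = {"screenshot": True, "javascript_exec": False}


def enabled_members(configs, defaults):
    """Hypothetical helper: validate `configs` and return the enabled member names."""
    for member, value in configs.items():
        if member not in defaults:
            raise ValueError(f"unknown member: {member}")
        extra = set(value) - ALLOWED_FIELDS
        if extra:
            raise ValueError(f"unsupported fields on {member}: {sorted(extra)}")

    # An omitted member, or one set to {}, falls back to its default.
    enabled = {
        member
        for member, default in defaults.items()
        if configs.get(member, {}).get("enabled", default)
    }
    if not enabled:
        raise ValueError("every member is disabled; omit the entry instead")
    return enabled


members = enabled_members({"javascript_exec": {"enabled": True}}, ENABLED_BY_DEFAULT)
print(sorted(members))  # ['javascript_exec', 'screenshot']
```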

Set `defer_loading` for each member, never on the entry, and give every enabled member the same value: under [tool search](https://platform.claude.com/docs/en/agents-and-tools/tool-use/tool-search-tool#deferred-tool-loading) the toolset loads and expands as one definition. When every enabled member defers, only a [tool search tool](https://platform.claude.com/docs/en/agents-and-tools/tool-use/tool-search-tool) that isn’t itself deferred can surface the toolset, so declare one in the same request. Don’t put `cache_control` on a toolset entry whose members defer; set the breakpoint on a non-deferred tool instead, because deferred definitions are not part of the cached prefix.
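
A deferred toolset might be declared as in this sketch. The member list is a placeholder that you would replace with every enabled member, the tool search `name` is an assumption, and `get_order_status` and `deferred_toolset` are hypothetical.

```python
# Placeholder: a real request must cover every enabled member of the toolset.
ENABLED_MEMBERS = ["screenshot", "javascript_exec"]


def deferred_toolset(toolset_type, members):
    """Hypothetical helper: defer each member, leaving the entry itself unmarked."""
    return {
        "type": toolset_type,
        "configs": {
            member: {"enabled": True, "defer_loading": True} for member in members
        },
    }


tools = [
    # Not deferred, so it can surface the toolset. The name is an assumption.
    {"type": "tool_search_tool_regex_20251119", "name": "tool_search_tool_regex"},
    # Hypothetical non-deferred tool that carries the cache breakpoint.
    {
        "name": "get_order_status",
        "description": "Look up the status of an order by ID.",
        "input_schema": {
            "type": "object",
            "properties": {"order_id": {"type": "string"}},
            "required": ["order_id"],
        },
        "cache_control": {"type": "ephemeral"},
    },
    # No `defer_loading` or `cache_control` on this entry.
    deferred_toolset("browser_toolset_20260801", ENABLED_MEMBERS),
]
```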

`cache_control` goes on the entry only; to learn where the breakpoint lands, including markers inside a batch action, see [Tool use with prompt caching](https://platform.claude.com/docs/en/agents-and-tools/tool-use/tool-use-with-prompt-caching#cache-control-on-tool-definitions).

**Handle member tool calls.** Claude calls a member with a `tool_use` block whose `name` is the member name and whose `toolset_name` is `computer` or `browser`; `input` holds that member’s parameters and no `action` field. Dispatch on the `toolset_name` and `name` pair, because a custom tool might share a member’s name and the two toolsets share names such as `screenshot`. Only results for member calls echo `toolset_name`. Several member calls in one turn form a batch action that you run in order ([computer use](https://platform.claude.com/docs/en/agents-and-tools/tool-use/computer-use-tool#batch-actions), [browser use](https://platform.claude.com/docs/en/agents-and-tools/tool-use/browser-use-tool#batch-actions)). New members are added only with a new dated `type`.
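
One way to dispatch on that pair is a lookup table keyed by `(toolset_name, name)`. This sketch assumes blocks arrive as plain dictionaries and that `toolset_name` is echoed as a top-level field of the `tool_result`; the handlers, block IDs, and `run_tool_use` are hypothetical stand-ins.

```python
# Hypothetical handlers. None is the key for a custom tool outside any toolset.
HANDLERS = {
    ("computer", "screenshot"): lambda tool_input: "desktop capture",
    ("browser", "screenshot"): lambda tool_input: "page capture",
    (None, "screenshot"): lambda tool_input: "custom capture",
}


def run_tool_use(block):
    """Hypothetical helper: run one tool_use block and build its tool_result."""
    toolset = block.get("toolset_name")
    result = {"type": "tool_result", "tool_use_id": block["id"]}
    if toolset is not None:
        # Assumption: member results echo toolset_name as a top-level field.
        result["toolset_name"] = toolset

    handler = HANDLERS.get((toolset, block["name"]))
    if handler is None:
        # Covers a disabled or unknown member.
        result["content"] = f"Tool not available: {block['name']}"
        result["is_error"] = True
    else:
        result["content"] = handler(block["input"])
    return result


# Two calls with the same name but different toolsets (IDs are made up).
blocks = [
    {"type": "tool_use", "id": "id_1", "toolset_name": "browser", "name": "screenshot", "input": {}},
    {"type": "tool_use", "id": "id_2", "toolset_name": "computer", "name": "screenshot", "input": {}},
]

# A list comprehension runs the calls one at a time, in order.
results = [run_tool_use(block) for block in blocks]
print([r["content"] for r in results])  # ['page capture', 'desktop capture']
```

The sketch keeps going after an error; see the batch action pages for how to handle a failure partway through a batch.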

**Not supported on toolset entries.** The API rejects each of these with an `invalid_request_error`:

* `strict: true` or `input_examples`.
* `defer_loading` on the entry, or enabled members whose `defer_loading` values differ (set it for each member in `configs`, all to the same value).
* A code execution caller in `allowed_callers` (no [programmatic tool calling](https://platform.claude.com/docs/en/agents-and-tools/tool-use/programmatic-tool-calling)).
* The `fine-grained-tool-streaming-2025-05-14` beta header. When you stream, each member’s `input` arrives as one complete `input_json_delta`.
* A `tool_choice` of type `tool` that names the toolset or a member (use `auto`, `any`, or `none`).
* Two entries of the same toolset, or another tool that carries that toolset’s name: a tool named `computer` alongside `computer_toolset_20260801`, or a tool named `browser` alongside `browser_toolset_20260801`. The two toolsets can be declared together.
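
The entry-level restrictions can be checked before you send a request. This partial sketch uses a hypothetical `toolset_problems` helper and skips the checks that need the full member list (mismatched member `defer_loading` values and a `tool_choice` that names a member).

```python
TOOLSET_NAMES = {
    "computer_toolset_20260801": "computer",
    "browser_toolset_20260801": "browser",
}
STREAMING_BETA = "fine-grained-tool-streaming-2025-05-14"


def toolset_problems(tools, betas=(), tool_choice=None):
    """Hypothetical helper: list entry-level problems. Not a complete validator."""
    problems = []
    entries = [tool for tool in tools if tool.get("type") in TOOLSET_NAMES]
    tool_names = {tool.get("name") for tool in tools}
    choice = tool_choice or {}
    seen = set()

    for entry in entries:
        kind = entry["type"]
        name = TOOLSET_NAMES[kind]
        if entry.get("strict") is True or "input_examples" in entry:
            problems.append(f"{kind}: strict or input_examples")
        if "defer_loading" in entry:
            problems.append(f"{kind}: defer_loading on the entry")
        if entry.get("allowed_callers", ["direct"]) != ["direct"]:
            problems.append(f"{kind}: caller other than direct")
        if kind in seen:
            problems.append(f"{kind}: duplicate entry")
        seen.add(kind)
        if name in tool_names:
            problems.append(f"{kind}: another tool is named {name}")
        if choice.get("type") == "tool" and choice.get("name") == name:
            problems.append(f"{kind}: tool_choice names the toolset")

    if entries and STREAMING_BETA in betas:
        problems.append("fine-grained streaming beta header")
    return problems


# Declaring both toolsets together is allowed.
print(toolset_problems([{"type": kind} for kind in TOOLSET_NAMES]))  # []
```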

## Tool definition properties

Tools in the `tools` array, including user-defined tools, accept optional properties that control how the tool is loaded, who can call it, and how its inputs are validated. Not every tool accepts every property; the **Available on** column lists where each one applies. You can combine these properties, with two exceptions: a tool with `defer_loading: true` can’t also carry `cache_control`, and a user-defined tool with `strict: true` can’t list a code execution caller in `allowed_callers`.

| Property | Purpose | Available on |
| ----- | ----- | ----- |
| `cache_control` | Set a prompt-cache breakpoint at this tool definition. See [Prompt caching](https://platform.claude.com/docs/en/build-with-claude/prompt-caching). | All tools (on `computer_toolset_20260801` and `browser_toolset_20260801`, set it on the toolset entry itself, not inside member `configs`) |
| `strict` | Make tool names and inputs follow your tool definitions. See [Strict tool use](https://platform.claude.com/docs/en/agents-and-tools/tool-use/strict-tool-use). | All tools except `mcp_toolset`, `computer_toolset_20260801`, and `browser_toolset_20260801` |
| `defer_loading` | Exclude the tool from the initial system prompt; load it on demand when tool search returns a `tool_reference` for it. See [Tool search tool](https://platform.claude.com/docs/en/agents-and-tools/tool-use/tool-search-tool). | All tools (for `mcp_toolset`, see [MCP toolset configuration](https://platform.claude.com/docs/en/agents-and-tools/mcp-connector#mcp-toolset-configuration)). On the computer use and browser use toolsets, set it per member inside `configs`; see [Client toolsets](https://platform.claude.com/docs/en/agents-and-tools/tool-use/tool-reference#client-toolsets). |
| `allowed_callers` | Restrict which callers can call the tool. See [Programmatic tool calling](https://platform.claude.com/docs/en/agents-and-tools/tool-use/programmatic-tool-calling#the-allowed-callers-field). | All tools except `mcp_toolset` (on `computer_toolset_20260801` and `browser_toolset_20260801`, only `["direct"]` is accepted; see [Client toolsets](https://platform.claude.com/docs/en/agents-and-tools/tool-use/tool-reference#client-toolsets)) |
| `input_examples` | Provide example input objects to show Claude how to call the tool. See [Define tools](https://platform.claude.com/docs/en/agents-and-tools/tool-use/define-tools#providing-tool-use-examples). | User-defined and Anthropic-schema client tools, except `computer_toolset_20260801` and `browser_toolset_20260801`. Not available on server tools. |
| `eager_input_streaming` | Enable fine-grained input streaming (`true`) or keep standard buffered streaming (`false`) for this tool. See [Fine-grained tool streaming](https://platform.claude.com/docs/en/agents-and-tools/tool-use/fine-grained-tool-streaming). | User-defined tools only |

The wait tool is an exception to this table. Of the properties in it, the wait tool accepts only `cache_control`, and the API returns a 400 error for any of the others.

### `allowed_callers` values

`allowed_callers` is an array that accepts any combination of these values:

| Value | Meaning |
| ----- | ----- |
| `"direct"` | The model can call this tool directly in a `tool_use` block. This is the default if `allowed_callers` is omitted. |
| `"code_execution_20260120"` | Code running inside a `code_execution_20260120` or later sandbox can call this tool. |

Both `"code_execution_20260120"` and `"code_execution_20260521"` are accepted in `allowed_callers` and are interchangeable: a request using either code-execution tool version satisfies tools that list either caller. Response blocks always tag the caller as `code_execution_20260120` regardless of which version the request declared.

Omitting `"direct"` from the array (for example, `"allowed_callers": ["code_execution_20260120"]`) guides Claude to call the tool only from within code execution. The response’s `tool_use` block includes a `caller` field that identifies where the call came from. For details, including the `caller` response shape and error behavior, see [Programmatic tool calling](https://platform.claude.com/docs/en/agents-and-tools/tool-use/programmatic-tool-calling#the-allowed-callers-field).
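
The following sketch declares a tool meant for code execution only and models how the two code execution caller values match each other. The `code_execution` name is an assumption, and `query_inventory` and both helper functions are hypothetical illustrations rather than the API’s own logic.

```python
tools = [
    # Assumption: "code_execution" is the name this tool expects.
    {"type": "code_execution_20260521", "name": "code_execution"},
    # Hypothetical tool that omits "direct" from allowed_callers.
    {
        "name": "query_inventory",
        "description": "Return the stock count for a SKU.",
        "input_schema": {
            "type": "object",
            "properties": {"sku": {"type": "string"}},
            "required": ["sku"],
        },
        "allowed_callers": ["code_execution_20260120"],
    },
]

CODE_CALLERS = {"code_execution_20260120", "code_execution_20260521"}


def normalize(caller):
    """Hypothetical helper: map both code execution values to the one responses use."""
    return "code_execution_20260120" if caller in CODE_CALLERS else caller


def caller_listed(tool, caller):
    """Hypothetical helper: True if the tool's allowed_callers covers this caller."""
    allowed = tool.get("allowed_callers", ["direct"])  # "direct" is the default
    return normalize(caller) in {normalize(value) for value in allowed}


print(caller_listed(tools[1], "code_execution_20260521"))  # True
print(caller_listed(tools[1], "direct"))  # False
```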

### `defer_loading` and prompt caching

`defer_loading: true` preserves your prompt cache: tool search can load a deferred tool during a conversation without invalidating an existing cache entry. Put `cache_control` breakpoints on non-deferred tools. To learn how deferred tools keep the cache valid, see [`defer_loading` and cache preservation](https://platform.claude.com/docs/en/agents-and-tools/tool-use/tool-use-with-prompt-caching#defer-loading-and-cache-preservation).
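
One possible approach is to put the breakpoint on the last non-deferred tool. In this sketch, that placement is a design choice rather than a requirement, the helpers and tool names are hypothetical, the definitions are trimmed to the relevant fields, and `mcp_toolset` configuration isn’t covered.

```python
def is_deferred(tool):
    """Hypothetical helper: check the entry and, for client toolsets, its members."""
    if tool.get("defer_loading"):
        return True
    return any(member.get("defer_loading") for member in tool.get("configs", {}).values())


def with_cache_breakpoint(tools):
    """Return a copy of `tools` with cache_control on the last non-deferred tool."""
    result = [dict(tool) for tool in tools]  # shallow copies keep the input unchanged
    for tool in reversed(result):
        if not is_deferred(tool):
            tool["cache_control"] = {"type": "ephemeral"}
            return result
    raise ValueError("no non-deferred tool can carry the breakpoint")


# Hypothetical, trimmed definitions: real ones need an input_schema.
tools = [
    {"name": "get_order_status"},
    {"name": "cancel_order"},
    {"name": "export_report", "defer_loading": True},
]

cached = with_cache_breakpoint(tools)
print([tool["name"] for tool in cached if "cache_control" in tool])  # ['cancel_order']
```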