---
title: Tool use with prompt caching
url: https://platform.claude.com/docs/en/agents-and-tools/tool-use/tool-use-with-prompt-caching
description: Cache tool definitions across turns and understand what invalidates your cache.
---

This page covers prompt caching for tool definitions: where to place `cache_control` breakpoints, how `defer_loading` preserves your cache, and what invalidates it. For general prompt caching, see [Prompt caching](https://platform.claude.com/docs/en/build-with-claude/prompt-caching).

## cache\_control on tool definitions

Place `cache_control: {"type": "ephemeral"}` on the last tool in your `tools` array. This caches the entire tool-definitions prefix, from the first tool through the marked breakpoint:

```json
{
  "tools": [
    {
      "name": "get_weather",
      "description": "Get the current weather in a given location",
      "input_schema": {
        "type": "object",
        "properties": {
          "location": { "type": "string" }
        },
        "required": ["location"]
      }
    },
    {
      "name": "get_time",
      "description": "Get the current time in a given time zone",
      "input_schema": {
        "type": "object",
        "properties": {
          "timezone": { "type": "string" }
        },
        "required": ["timezone"]
      },
      "cache_control": { "type": "ephemeral" }
    }
  ]
}
```
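
If you assemble the `tools` array in code, the last entry can change as you add tools. The following is a minimal sketch of one way to keep a single breakpoint on the final entry. The helper name `with_tools_breakpoint` is hypothetical and not part of any SDK, and the schemas are trimmed placeholders.

```python
import copy


def with_tools_breakpoint(tools):
    """Hypothetical helper: copy tools and put one breakpoint on the last entry."""
    marked = copy.deepcopy(tools)
    for tool in marked:
        # Drop stale markers so they don't use up extra breakpoints.
        tool.pop("cache_control", None)
    if marked:
        marked[-1]["cache_control"] = {"type": "ephemeral"}
    return marked


# Placeholder definitions with trimmed schemas, for illustration only.
tools = [
    {"name": "get_weather", "input_schema": {"type": "object"}},
    {"name": "get_time", "input_schema": {"type": "object"}},
]

marked = with_tools_breakpoint(tools)
print([tool["name"] for tool in marked if "cache_control" in tool])  # ['get_time']
```

Copying the list leaves your original definitions unchanged, so you can reuse them across requests.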

For `mcp_toolset`, the breakpoint lands on the last tool in the set. Because you don’t control tool order within an MCP toolset, place `cache_control` on the `mcp_toolset` entry itself, and the API applies it to the final expanded tool.
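
A minimal sketch of that placement follows. It assumes the toolset entry names its server in an `mcp_server_name` field, and `example-server` is a hypothetical server name.

```python
import json

tools = [
    {
        "name": "get_weather",
        "description": "Get the current weather in a given location",
        "input_schema": {
            "type": "object",
            "properties": {"location": {"type": "string"}},
            "required": ["location"],
        },
    },
    {
        "type": "mcp_toolset",
        # Assumption: field name. "example-server" is a hypothetical server.
        "mcp_server_name": "example-server",
        # The marker goes on the toolset entry, not on an individual MCP tool.
        "cache_control": {"type": "ephemeral"},
    },
]

print(json.dumps({"tools": tools}, indent=2))
```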

The [computer use](https://platform.claude.com/docs/en/agents-and-tools/tool-use/computer-use-tool) and [browser use](https://platform.claude.com/docs/en/agents-and-tools/tool-use/browser-use-tool) toolset entries follow the same rule: place `cache_control` on the toolset entry itself, and the breakpoint lands after the toolset’s definition. It isn’t accepted inside a member’s `configs` entry, because the toolset’s members load as one definition.

Within a [batch action](https://platform.claude.com/docs/en/agents-and-tools/tool-use/computer-use-tool#batch-actions), a `cache_control` marker on any of the turn’s member `tool_use` or `tool_result` blocks is accepted and takes effect at the end of that batch, so several markers in one batch act as a single breakpoint. Each marker still counts toward the request’s limit of [four breakpoints](https://platform.claude.com/docs/en/build-with-claude/prompt-caching#when-to-use-multiple-breakpoints), so use at most one in any turn.
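
To avoid spending several breakpoints on one batch, you can strip the extra markers before sending the request. This sketch assumes that every block passed in belongs to the same batch. The helper name, the tool use IDs, and the result text are hypothetical.

```python
def keep_one_marker(blocks):
    """Hypothetical helper: keep only the last cache_control marker in one batch."""
    marked = [i for i, block in enumerate(blocks) if "cache_control" in block]
    extra = set(marked[:-1])
    return [
        {k: v for k, v in block.items() if not (k == "cache_control" and i in extra)}
        for i, block in enumerate(blocks)
    ]


# Assumption: these three results come from a single batch. IDs are placeholders.
batch_results = [
    {
        "type": "tool_result",
        "tool_use_id": f"toolu_example_{n}",
        "content": "ok",
        "cache_control": {"type": "ephemeral"},
    }
    for n in range(3)
]

trimmed = keep_one_marker(batch_results)
print(sum("cache_control" in block for block in batch_results))  # 3
print(sum("cache_control" in block for block in trimmed))  # 1
```

Both versions produce one breakpoint at the end of the batch, but the trimmed version uses one of the four markers instead of three.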

## defer\_loading and cache preservation

Deferred tools are not included in the system-prompt prefix. When the model discovers a deferred tool through [tool search](https://platform.claude.com/docs/en/agents-and-tools/tool-use/tool-search-tool), the definition is appended inline as a `tool_reference` block in the conversation history. The prefix is untouched, so prompt caching is preserved.

You can start a conversation with a small, cached set of always-loaded tools, let the model discover additional tools as needed, and keep hitting the same cached prefix on every turn.
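
The sketch below shows one possible `tools` array for that pattern and lists the entries that would form the prefix. The tool search `type` and `name` values are assumptions, so check them against the tool search page. The schemas are trimmed placeholders, and the prefix calculation is a local approximation rather than an API call.

```python
tools = [
    # Assumption: type and name of the tool search entry.
    {"type": "tool_search_tool_regex_20251119", "name": "tool_search_tool_regex"},
    {
        "name": "get_time",
        "description": "Get the current time in a given time zone",
        "input_schema": {"type": "object"},  # Trimmed placeholder schema.
        "defer_loading": True,  # Left out of the prefix and loaded on discovery.
    },
    {
        "name": "get_weather",
        "description": "Get the current weather in a given location",
        "input_schema": {"type": "object"},  # Trimmed placeholder schema.
        "cache_control": {"type": "ephemeral"},
    },
]

# Local approximation: only tools that are not deferred appear in the prefix.
prefix_names = [tool["name"] for tool in tools if not tool.get("defer_loading")]
print(prefix_names)  # ['tool_search_tool_regex', 'get_weather']
```

The breakpoint sits on an always-loaded tool because a deferred tool has no position in the prefix. When the model discovers `get_time`, the `tools` array stays the same and only the conversation history grows.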

On [Claude 5.5 and earlier models](https://platform.claude.com/docs/en/build-with-claude/structured-outputs/earlier-models#grammar-compilation-and-caching), `defer_loading` is independent of grammar construction for [strict mode](https://platform.claude.com/docs/en/agents-and-tools/tool-use/strict-tool-use). The grammar is built from the full list of tools regardless of which ones are deferred, so grammar caching is also preserved when tools load dynamically.

## What invalidates your cache

The cache follows a prefix hierarchy (`tools` → `system` → `messages`), so a change at one level invalidates that level and everything after it:

| Change | Invalidates |
| ----- | ----- |
| Modifying tool definitions | Entire cache (tools, system, messages) |
| Toggling web search or citations | System and messages caches |
| Changing `tool_choice` | Messages cache |
| Changing `disable_parallel_tool_use` | Messages cache |
| Toggling whether images are present | Messages cache |
| Changing thinking parameters | Messages cache always; tool and system caches too on models that render the thinking configuration ahead of them (see [Thinking context and caching](https://platform.claude.com/docs/en/build-with-claude/thinking/reference/context-and-caching#prompt-caching)) |
| Changing `output_config.effort` | Can invalidate the messages cache, and on some models the tool and system caches too (see [Thinking context and caching](https://platform.claude.com/docs/en/build-with-claude/thinking/reference/context-and-caching#prompt-caching)); sending the default value explicitly is the same as omitting it |
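
The hierarchy can be sketched as a small lookup: find the earliest level that any change touches, and treat that level and everything after it as invalidated. The change labels and function name are hypothetical, and the model-dependent rows (thinking parameters and effort) are left out.

```python
LEVELS = ("tools", "system", "messages")

# Hypothetical labels for the table rows that don't depend on the model.
FIRST_LEVEL = {
    "tool_definitions": "tools",
    "web_search_or_citations": "system",
    "tool_choice": "messages",
    "disable_parallel_tool_use": "messages",
    "images": "messages",
}


def invalidated(changes):
    """Hypothetical helper: return the cache levels that a set of changes invalidates."""
    if not changes:
        return ()
    # The earliest affected level determines how much of the prefix is lost.
    start = min(LEVELS.index(FIRST_LEVEL[change]) for change in changes)
    return LEVELS[start:]


print(invalidated(["tool_choice"]))  # ('messages',)
print(invalidated(["tool_choice", "web_search_or_citations"]))  # ('system', 'messages')
```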

<Note>
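  If you need to vary `tool_choice` mid-conversation, consider placing cache breakpoints on your tools or system prompt. A `tool_choice` change invalidates only the messages cache, so those earlier levels can still be read from cache.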
</Note>
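
As a minimal sketch, the two partial request bodies below differ only in `tool_choice` and carry breakpoints at the tools and system levels. The helper name, system text, and user message are hypothetical, and required fields such as `model` and `max_tokens` are omitted.

```python
def build_request(tool_choice):
    """Hypothetical helper: partial request body with breakpoints ahead of messages."""
    return {
        "tools": [
            {
                "name": "get_weather",
                "input_schema": {"type": "object"},  # Trimmed placeholder schema.
                "cache_control": {"type": "ephemeral"},
            }
        ],
        "system": [
            {
                "type": "text",
                "text": "You are a weather assistant.",  # Placeholder text.
                "cache_control": {"type": "ephemeral"},
            }
        ],
        "tool_choice": tool_choice,
        "messages": [{"role": "user", "content": "What's the weather in Paris?"}],
    }


first = build_request({"type": "auto"})
second = build_request({"type": "none"})

# List the top-level fields that differ between the two requests.
changed = [key for key in first if first[key] != second[key]]
print(changed)  # ['tool_choice']
```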

### Changes that can also cause a 400 error

On [models with preserved thinking](https://platform.claude.com/docs/en/build-with-claude/preserved-thinking/prefix-checks#outcomes), editing the tools, the system prompt, or an earlier message also invalidates the thinking blocks after the edit. For example, if you modify a tool definition or add the web search tool, a request that sends those blocks back can get a 400 error. To avoid the error, [change tools or instructions by appending a message](https://platform.claude.com/docs/en/build-with-claude/preserved-thinking/change-tools-or-instructions).

Changing `tool_choice` (`toolChoice` in Java and PHP, `ToolChoice` in C# and Go) or the effort level [leaves thinking blocks valid](https://platform.claude.com/docs/en/build-with-claude/preserved-thinking/prefix-checks#what-doesnt-count), even when it invalidates the cache.
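
One way to catch risky edits before sending is to compare each request with the previous one. This is a rough client-side sketch, not the API’s own prefix check: the helper name and sample requests are hypothetical, and it assumes that plain equality is a close enough test for an edit.

```python
def edits_prefix(previous, current):
    """Hypothetical helper: True if current edits tools, system, or an earlier message."""
    if previous.get("tools") != current.get("tools"):
        return True
    if previous.get("system") != current.get("system"):
        return True
    # Appending is safe: the earlier messages must be an unchanged prefix.
    earlier = previous["messages"]
    return current["messages"][: len(earlier)] != earlier


# Placeholder requests, for illustration only.
previous = {
    "tools": [{"name": "get_weather"}],
    "system": "You are a weather assistant.",
    "messages": [{"role": "user", "content": "Hello"}],
}
reply = {"role": "assistant", "content": "Hi, how can I help?"}

appended = {**previous, "messages": previous["messages"] + [reply]}
new_choice = {**appended, "tool_choice": {"type": "auto"}}
edited_tools = {**appended, "tools": [{"name": "get_time"}]}

print(edits_prefix(previous, appended))  # False
print(edits_prefix(previous, new_choice))  # False
print(edits_prefix(previous, edited_tools))  # True
```

The check ignores `tool_choice` on purpose, because changing it affects the cache but not the thinking blocks.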

## Server tool results are cached automatically

When your request has prompt caching enabled and Claude uses a [server tool](https://platform.claude.com/docs/en/agents-and-tools/tool-use/server-tools) such as web search, web fetch, or code execution, the API automatically places a cache breakpoint on the server tool result before running the next iteration of the agentic loop. This lets later iterations within the same request read the growing prefix from cache instead of reprocessing it.

This automatic breakpoint always uses the default 5-minute TTL, independent of any TTL you set on your own `cache_control` markers. In the response `usage`, these writes appear under `cache_creation.ephemeral_5m_input_tokens`, so you might see 5-minute cache writes even when every `cache_control` you set uses a 1-hour TTL.
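
A minimal sketch of reading those fields follows. It assumes that 1-hour writes appear under a matching `ephemeral_1h_input_tokens` field. The helper name is hypothetical, and the token counts are made-up values, not real output.

```python
def cache_writes_by_ttl(usage):
    """Hypothetical helper: split cache-write tokens by TTL."""
    creation = usage.get("cache_creation") or {}
    return {
        "5m": creation.get("ephemeral_5m_input_tokens", 0),
        # Assumption: field name for 1-hour writes.
        "1h": creation.get("ephemeral_1h_input_tokens", 0),
    }


# Made-up counts for a request whose own markers all use a 1-hour TTL.
usage = {
    "cache_creation": {
        "ephemeral_5m_input_tokens": 1200,
        "ephemeral_1h_input_tokens": 3000,
    }
}

writes = cache_writes_by_ttl(usage)
print(writes)  # {'5m': 1200, '1h': 3000}
```

In this scenario, the 5-minute writes would come from the automatic breakpoints on server tool results, because none of the request’s own markers use that TTL.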

This behavior applies only when your request already has at least one `cache_control` marker. Requests without a marker do not receive the automatic breakpoint.
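
To confirm that a request meets this condition, you can search its body for a marker. In this sketch, the helper name and prompt text are hypothetical, the web search `type` value is an assumption, and required fields such as `model` and `max_tokens` are omitted.

```python
def has_cache_marker(value):
    """Hypothetical helper: True if any nested object has a cache_control key."""
    if isinstance(value, dict):
        return "cache_control" in value or any(map(has_cache_marker, value.values()))
    if isinstance(value, list):
        return any(map(has_cache_marker, value))
    return False


uncached = {
    # Assumption: type value for the web search server tool.
    "tools": [{"type": "web_search_20250305", "name": "web_search"}],
    "messages": [{"role": "user", "content": "Summarize today's weather news."}],
}
cached = {
    **uncached,
    "system": [
        {
            "type": "text",
            "text": "You are a research assistant.",  # Placeholder text.
            "cache_control": {"type": "ephemeral"},
        }
    ],
}

print(has_cache_marker(uncached))  # False
print(has_cache_marker(cached))  # True
```

The search matches any key named `cache_control`, so a tool schema with a property of that name would also return `True`.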

## Per-tool interaction table

| Tool | Caching considerations |
| ----- | ----- |
| [Web search](https://platform.claude.com/docs/en/agents-and-tools/tool-use/web-search-tool) | Enabling or disabling invalidates the system and messages caches |
| [Web fetch](https://platform.claude.com/docs/en/agents-and-tools/tool-use/web-fetch-tool) | Enabling or disabling invalidates the system and messages caches |
| [Code execution](https://platform.claude.com/docs/en/agents-and-tools/tool-use/code-execution-tool) | Container state is independent of the prompt cache |
| [Tool search](https://platform.claude.com/docs/en/agents-and-tools/tool-use/tool-search-tool) | Discovered tools load as `tool_reference` blocks, which preserves the cached prefix |
| [Computer use](https://platform.claude.com/docs/en/agents-and-tools/tool-use/computer-use-tool) | Whether screenshots are present affects the messages cache; `cache_control` goes on the toolset entry (see [cache\_control on tool definitions](https://platform.claude.com/docs/en/agents-and-tools/tool-use/tool-use-with-prompt-caching#cache-control-on-tool-definitions)) |
| [Browser use](https://platform.claude.com/docs/en/agents-and-tools/tool-use/browser-use-tool) | Whether screenshots are present affects the messages cache; `cache_control` goes on the toolset entry (see [cache\_control on tool definitions](https://platform.claude.com/docs/en/agents-and-tools/tool-use/tool-use-with-prompt-caching#cache-control-on-tool-definitions)) |
| [Text editor](https://platform.claude.com/docs/en/agents-and-tools/tool-use/text-editor-tool) | Standard client tool, no special caching interaction |
| [Bash](https://platform.claude.com/docs/en/agents-and-tools/tool-use/bash-tool) | Standard client tool, no special caching interaction |
| [Memory](https://platform.claude.com/docs/en/agents-and-tools/tool-use/memory-tool) | Standard client tool, no special caching interaction |

## Next steps

<CardGroup cols={3}>
  <Card title="Prompt caching" icon="database" href="https://platform.claude.com/docs/en/build-with-claude/prompt-caching">
    Learn the full prompt caching model, including TTLs and pricing.
  </Card>

  <Card title="Tool search tool" icon="magnifying-glass" href="https://platform.claude.com/docs/en/agents-and-tools/tool-use/tool-search-tool">
    Load tools on demand without breaking your cache.
  </Card>

  <Card title="Tool reference" icon="book" href="https://platform.claude.com/docs/en/agents-and-tools/tool-use/tool-reference">
    Browse all available tools and their parameters.
  </Card>
</CardGroup>
